# Plugin Development Toolkit

A toolkit for developing Claude Code plugins, with guidance on hooks, MCP integration, plugin structure, settings, commands, agents, skills, and marketplace publishing.

## Overview

The plugin-dev toolkit provides seven specialized skills to help you build high-quality Claude Code plugins:

1. **hook-development** - Advanced hooks API and event-driven automation
2. **mcp-integration** - Model Context Protocol server integration
3. **plugin-structure** - Plugin organization and manifest configuration
4. **plugin-settings** - Configuration patterns using `.claude/plugin-name.local.md` files
5. **command-development** - Creating slash commands with frontmatter and arguments
6. **agent-development** - Creating autonomous agents with AI-assisted generation
7. **skill-development** - Creating skills with progressive disclosure and strong triggers

Each skill uses progressive disclosure: lean core documentation loads first, backed by detailed references, working examples, and (for some skills) utility scripts.

## Guided Workflow Command

### /plugin-dev:create-plugin

An end-to-end workflow command for creating plugins from scratch, similar to the feature-dev workflow.

**8-Phase Process:**
1. **Discovery** - Understand plugin purpose and requirements
2. **Component Planning** - Determine needed skills, commands, agents, hooks, MCP
3. **Detailed Design** - Specify each component and resolve ambiguities
4. **Structure Creation** - Set up directories and manifest
5. **Component Implementation** - Create each component using AI-assisted agents
6. **Validation** - Run plugin-validator and component-specific checks
7. **Testing** - Verify plugin works in Claude Code
8. **Documentation** - Finalize README and prepare for distribution

**Features:**
- Asks clarifying questions at each phase
- Loads relevant skills automatically
- Uses agent-creator for AI-assisted agent generation
- Runs validation utilities (validate-agent.sh, validate-hook-schema.sh, etc.)
- Follows plugin-dev's own proven patterns
- Guides you through testing and verification

**Usage** (run inside a Claude Code session):
```bash
/plugin-dev:create-plugin [optional description]

# Examples:
/plugin-dev:create-plugin
/plugin-dev:create-plugin A plugin for managing database migrations
```

Use this workflow for structured, high-quality plugin development from concept to completion.

## Skills

### 1. hook-development

**Trigger phrases:** "create a hook", "add a PreToolUse hook", "validate tool use", "implement prompt-based hooks", "${CLAUDE_PLUGIN_ROOT}", "block dangerous commands"

**What it covers:**
- Prompt-based hooks (recommended) with LLM decision-making
- Command hooks for deterministic validation
- All hook events: PreToolUse, PostToolUse, Stop, SubagentStop, SessionStart, SessionEnd, UserPromptSubmit, PreCompact, Notification
- Hook output formats and JSON schemas
- Security best practices and input validation
- `${CLAUDE_PLUGIN_ROOT}` for portable paths

**Resources:**
- Core SKILL.md (1,619 words)
- 3 example hook scripts (validate-write, validate-bash, load-context)
- 3 reference docs: patterns, migration, advanced techniques
- 3 utility scripts: validate-hook-schema.sh, test-hook.sh, hook-linter.sh

**Use when:** Creating event-driven automation, validating operations, or enforcing policies in your plugin.
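
A minimal sketch of a command hook that blocks a dangerous Bash call. The plugin name `my-plugin`, the script `block-rm.sh`, and its pattern are hypothetical. The sketch assumes the hook receives the event as JSON on stdin and that exit code 2 blocks the tool call.

```bash
set -eu

# Hypothetical plugin location; a temp directory keeps the demo self-contained.
plugin_dir="$(mktemp -d)/my-plugin"
mkdir -p "$plugin_dir/hooks" "$plugin_dir/scripts"

# Register the script for Bash tool calls. The quoted heredoc keeps
# ${CLAUDE_PLUGIN_ROOT} literal so Claude Code can resolve it later.
cat > "$plugin_dir/hooks/hooks.json" <<'EOF'
{
  "hooks": {
    "PreToolUse": [
      {
        "matcher": "Bash",
        "hooks": [
          {
            "type": "command",
            "command": "bash \"${CLAUDE_PLUGIN_ROOT}/scripts/block-rm.sh\""
          }
        ]
      }
    ]
  }
}
EOF

# Hypothetical hook script. Assumption: event JSON on stdin, exit 2 blocks.
cat > "$plugin_dir/scripts/block-rm.sh" <<'EOF'
#!/usr/bin/env bash
set -eu
input=$(cat)
# Crude match against the raw JSON text, for illustration only.
if printf '%s' "$input" | grep -Eq 'rm[[:space:]]+-(rf|fr)'; then
  echo "Blocked: recursive force delete" >&2
  exit 2
fi
exit 0
EOF

# Feed the script a sample event and record its exit code.
rc=0
echo '{"tool_name":"Bash","tool_input":{"command":"rm -rf build"}}' |
  bash "$plugin_dir/scripts/block-rm.sh" || rc=$?
echo "exit code: $rc"  # exit code: 2
```

A single regex is easy to bypass (for example with `rm -r -f`), so a real hook would parse the JSON and check the command more carefully.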

### 2. mcp-integration

**Trigger phrases:** "add MCP server", "integrate MCP", "configure .mcp.json", "Model Context Protocol", "stdio/SSE/HTTP server", "connect external service"

**What it covers:**
- MCP server configuration (`.mcp.json` vs `plugin.json`)
- All server types: stdio (local), SSE (hosted/OAuth), HTTP (REST), WebSocket (real-time)
- Environment variable expansion (`${CLAUDE_PLUGIN_ROOT}`, user variables)
- MCP tool naming and usage in commands/agents
- Authentication patterns: OAuth, tokens, env vars
- Integration patterns and performance optimization

**Resources:**
- Core SKILL.md (1,666 words)
- 3 example configurations (stdio, SSE, HTTP)
- 3 reference docs: server-types (~3,200 words), authentication (~2,800 words), tool-usage (~2,600 words)

**Use when:** Integrating external services, APIs, databases, or tools into your plugin.
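
A minimal sketch of a `.mcp.json` with one stdio server and one HTTP server. The server names, the `db-server` binary, its `--read-only` flag, the URL, and the `DB_URL` and `API_TOKEN` variables are all hypothetical. The `mcpServers` wrapper is an assumption to confirm against the skill's example configurations.

```bash
set -eu

# Hypothetical plugin location.
plugin_dir="$(mktemp -d)/my-plugin"
mkdir -p "$plugin_dir"

# Assumption: servers are nested under "mcpServers". All names are hypothetical.
# The quoted heredoc leaves ${...} references unexpanded in the file.
cat > "$plugin_dir/.mcp.json" <<'EOF'
{
  "mcpServers": {
    "local-db": {
      "command": "${CLAUDE_PLUGIN_ROOT}/servers/db-server",
      "args": ["--read-only"],
      "env": { "DB_URL": "${DB_URL}" }
    },
    "remote-api": {
      "type": "http",
      "url": "https://mcp.example.com/mcp",
      "headers": { "Authorization": "Bearer ${API_TOKEN}" }
    }
  }
}
EOF

# List each distinct variable the config references.
vars=$(grep -o '[$]{[A-Z_]*}' "$plugin_dir/.mcp.json" | sort -u)
echo "$vars"
```

Keeping credentials as variable references means the file can be committed, and the printed list shows which variables the plugin's README should document.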

### 3. plugin-structure

**Trigger phrases:** "plugin structure", "plugin.json manifest", "auto-discovery", "component organization", "plugin directory layout"

**What it covers:**
- Standard plugin directory structure and auto-discovery
- `plugin.json` manifest format and all fields
- Component organization (commands, agents, skills, hooks)
- `${CLAUDE_PLUGIN_ROOT}` usage throughout
- File naming conventions and best practices
- Minimal, standard, and advanced plugin patterns

**Resources:**
- Core SKILL.md (1,619 words)
- 3 example structures (minimal, standard, advanced)
- 2 reference docs: component-patterns, manifest-reference

**Use when:** Starting a new plugin, organizing components, or configuring the plugin manifest.
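
A minimal sketch of scaffolding a standard layout. The `scaffold_plugin` helper and the name `my-plugin` are hypothetical. It assumes the manifest lives in `.claude-plugin/` while component directories sit at the plugin root, where auto-discovery looks for them.

```bash
set -eu

# Hypothetical helper: scaffold_plugin <directory> <plugin-name>
scaffold_plugin() {
  root=$1
  name=$2
  # Assumption: only the manifest goes in .claude-plugin/;
  # component directories are created at the plugin root.
  mkdir -p "$root/.claude-plugin" "$root/commands" "$root/agents" \
    "$root/skills" "$root/hooks"
  cat > "$root/.claude-plugin/plugin.json" <<EOF
{
  "name": "$name",
  "version": "0.1.0",
  "description": "TODO: describe the plugin"
}
EOF
}

plugin_dir="$(mktemp -d)/my-plugin"
scaffold_plugin "$plugin_dir" my-plugin

# Show the resulting tree.
(cd "$plugin_dir" && find . | sort)
```

Directories for components the plugin does not use can be left out.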

### 4. plugin-settings

**Trigger phrases:** "plugin settings", "store plugin configuration", ".local.md files", "plugin state files", "read YAML frontmatter", "per-project plugin settings"

**What it covers:**
- `.claude/plugin-name.local.md` pattern for configuration
- YAML frontmatter + markdown body structure
- Parsing techniques for bash scripts (sed, awk, grep patterns)
- Temporarily active hooks (flag files and quick-exit)
- Real-world examples from multi-agent-swarm and ralph-loop plugins
- Atomic file updates and validation
- Gitignore and lifecycle management

**Resources:**
- Core SKILL.md (1,623 words)
- 3 examples (read-settings hook, create-settings command, templates)
- 2 reference docs: parsing-techniques, real-world-examples
- 2 utility scripts: validate-settings.sh, parse-frontmatter.sh

**Use when:** Making plugins configurable, storing per-project state, or implementing user preferences.
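
A minimal sketch combining frontmatter parsing, an atomic update, and a quick-exit check. The keys `enabled` and `mode` and the helpers `get_setting`, `set_setting`, and `hook_is_active` are hypothetical and are not the bundled `parse-frontmatter.sh`. The parsing assumes flat `key: value` pairs rather than full YAML.

```bash
set -eu

# Hypothetical settings file: YAML frontmatter plus a markdown body.
settings_file="$(mktemp -d)/.claude/my-plugin.local.md"
mkdir -p "$(dirname "$settings_file")"
cat > "$settings_file" <<'EOF'
---
enabled: true
mode: "strict"
---
Free-form notes for this project.
EOF

# Hypothetical: print a key's value from between the first two --- lines,
# trimming surrounding spaces and quotes. Assumes flat key: value pairs.
get_setting() {
  awk -v key="$2" '
    /^---$/ { fence++; next }
    fence == 1 && index($0, key ":") == 1 {
      value = substr($0, length(key) + 2)
      gsub(/^[ \t"]+|[ \t"]+$/, "", value)
      print value
      exit
    }' "$1"
}

# Hypothetical: rewrite an existing key via a temp file in the same directory,
# then rename it so readers never see a half-written file.
set_setting() {
  tmp="$1.tmp.$$"
  awk -v key="$2" -v val="$3" '
    /^---$/ { fence++ }
    fence == 1 && index($0, key ":") == 1 { print key ": " val; next }
    { print }' "$1" > "$tmp" && mv "$tmp" "$1"
}

# Hypothetical: succeeds only if the file exists and enabled is true.
hook_is_active() {
  [ -f "$1" ] && [ "$(get_setting "$1" enabled)" = "true" ]
}

get_setting "$settings_file" mode  # strict
set_setting "$settings_file" enabled false
hook_is_active "$settings_file" || echo "hook disabled"  # hook disabled
```

In a hook script, `hook_is_active "$settings_file" || exit 0` near the top would give the quick-exit behavior.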

### 5. command-development

**Trigger phrases:** "create a slash command", "add a command", "command frontmatter", "define command arguments", "organize commands"

**What it covers:**
- Slash command structure and markdown format
- YAML frontmatter fields (description, argument-hint, allowed-tools)
- Dynamic arguments and file references
- Bash execution for context
- Command organization and namespacing
- Best practices for command development

**Resources:**
- Core SKILL.md (1,535 words)
- Examples and reference documentation
- Command organization patterns

**Use when:** Creating slash commands, defining command arguments, or organizing plugin commands.
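
A minimal sketch of a command file that uses the three frontmatter fields, an argument, a file reference, and Bash output for context. The `review` command and `my-plugin` are hypothetical. The `$ARGUMENTS`, `@file`, and `!` syntax and the `allowed-tools` pattern are assumptions to check against the skill's reference.

```bash
set -eu

# Hypothetical plugin location.
plugin_dir="$(mktemp -d)/my-plugin"
mkdir -p "$plugin_dir/commands"

# Hypothetical command. Assumed syntax: $ARGUMENTS for user input,
# @path for a file reference, and !`cmd` for inlined shell output.
# The quoted heredoc stops the shell from expanding any of them here.
cat > "$plugin_dir/commands/review.md" <<'EOF'
---
description: Review uncommitted work with a chosen focus
argument-hint: "[focus]"
allowed-tools: Read, Bash(git status:*)
---

Working tree status: !`git status --short`

Project conventions: @README.md

Review the changed files with a focus on: $ARGUMENTS
EOF

cat "$plugin_dir/commands/review.md"
```

If namespacing works as it does for `/plugin-dev:create-plugin`, this command would be invoked as `/my-plugin:review error handling`.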

### 6. agent-development

**Trigger phrases:** "create an agent", "add an agent", "write a subagent", "agent frontmatter", "when to use description", "agent examples", "autonomous agent"

**What it covers:**
- Agent file structure (YAML frontmatter + system prompt)
- All frontmatter fields (name, description, model, color, tools)
- Description format with `<example>` blocks for reliable triggering
- System prompt design patterns (analysis, generation, validation, orchestration)
- AI-assisted agent generation using Claude Code's proven prompt
- Validation rules and best practices
- Complete production-ready agent examples

**Resources:**
- Core SKILL.md (1,438 words)
- 2 examples: agent-creation-prompt (AI-assisted workflow), complete-agent-examples (4 full agents)
- 3 reference docs: agent-creation-system-prompt (from Claude Code), system-prompt-design (~4,000 words), triggering-examples (~2,500 words)
- 1 utility script: validate-agent.sh

**Use when:** Creating autonomous agents, defining agent behavior, or implementing AI-assisted agent generation.
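
A minimal sketch of an agent file with all five frontmatter fields and one `<example>` block. The `migration-reviewer` agent is hypothetical, and the field values (`inherit`, `blue`, the tool list) and the layout inside `<example>` are assumptions. The closing loop is only a presence check, not a substitute for `validate-agent.sh`.

```bash
set -eu

# Hypothetical plugin location.
plugin_dir="$(mktemp -d)/my-plugin"
mkdir -p "$plugin_dir/agents"
agent_file="$plugin_dir/agents/migration-reviewer.md"

# Hypothetical agent; field values and example layout are assumptions.
cat > "$agent_file" <<'EOF'
---
name: migration-reviewer
description: |
  Use this agent when the user adds or edits a database migration.

  <example>
  user: "I just wrote a migration that drops a column"
  assistant: "I'll use the migration-reviewer agent to check it."
  </example>
model: inherit
color: blue
tools: ["Read", "Grep"]
---

You review database migrations for data loss and missing rollback steps.
Report each finding with the file name and a suggested fix.
EOF

# Count the expected fields that have no top-level line in the file.
missing=0
for field in name description model color tools; do
  if ! grep -q "^$field:" "$agent_file"; then
    echo "missing field: $field"
    missing=$((missing + 1))
  fi
done
echo "missing fields: $missing"  # missing fields: 0
```

Limiting `tools` to read-only entries follows the principle of least privilege for an agent that only reports findings.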

### 7. skill-development

**Trigger phrases:** "create a skill", "add a skill to plugin", "write a new skill", "improve skill description", "organize skill content"

**What it covers:**
- Skill structure (SKILL.md with YAML frontmatter)
- Progressive disclosure principle (metadata → SKILL.md → resources)
- Strong trigger descriptions with specific phrases
- Writing style (imperative/infinitive form, third person)
- Bundled resources organization (references/, examples/, scripts/)
- Skill creation workflow
- The skill-creator methodology, adapted for Claude Code plugins

**Resources:**
- Core SKILL.md (1,232 words)
- References: skill-creator methodology, plugin-dev patterns
- Examples: Study plugin-dev's own skills as templates

**Use when:** Creating new skills for plugins or improving existing skill quality.
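
A minimal sketch of a skill directory with a third-person trigger description, an imperative body, and the three resource folders. The `db-migrations` skill, its trigger phrases, and `rollback.md` are hypothetical. It assumes skills live under `skills/<name>/` with `name` and `description` in the frontmatter.

```bash
set -eu

# Hypothetical skill location; assumes the skills/<name>/ layout.
skill_dir="$(mktemp -d)/my-plugin/skills/db-migrations"
mkdir -p "$skill_dir/references" "$skill_dir/examples" "$skill_dir/scripts"

# Third-person description with trigger phrases, then an imperative body.
cat > "$skill_dir/SKILL.md" <<'EOF'
---
name: db-migrations
description: This skill should be used when the user asks to "write a migration" or "roll back a migration".
---

# Database Migrations

Write each migration with a matching rollback step.
Consult references/rollback.md for detailed rollback patterns.
EOF

# Hypothetical reference file that holds detail kept out of SKILL.md.
echo "# Rollback Patterns" > "$skill_dir/references/rollback.md"

# Show the resulting tree.
(cd "$skill_dir" && find . | sort)
```

Naming the reference file in the body tells Claude where to look without loading that detail up front.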


## Installation

Install from claude-code-marketplace by running this inside a Claude Code session:

```bash
/plugin install plugin-dev@claude-code-marketplace
```

Or for development, use directly:

```bash
cc --plugin-dir /path/to/plugin-dev
```

## Quick Start

### Creating Your First Plugin

1. **Plan your plugin structure:**
   - Ask: "What's the best directory structure for a plugin with commands and MCP integration?"
   - The plugin-structure skill will guide you

2. **Add MCP integration (if needed):**
   - Ask: "How do I add an MCP server for database access?"
   - The mcp-integration skill provides examples and patterns

3. **Implement hooks (if needed):**
   - Ask: "Create a PreToolUse hook that validates file writes"
   - The hook-development skill provides working examples and utilities

## Development Workflow

The plugin-dev toolkit supports your entire plugin development lifecycle:

```
┌─────────────────────┐
│  Design Structure   │  → plugin-structure skill
│  (manifest, layout) │
└──────────┬──────────┘
           │
┌──────────▼──────────┐
│  Add Components     │
│  (commands, agents, │  → All skills provide guidance
│   skills, hooks)    │
└──────────┬──────────┘
           │
┌──────────▼──────────┐
│  Integrate Services │  → mcp-integration skill
│  (MCP servers)      │
└──────────┬──────────┘
           │
┌──────────▼──────────┐
│  Add Automation     │  → hook-development skill
│  (hooks, validation)│     + utility scripts
└──────────┬──────────┘
           │
┌──────────▼──────────┐
│  Test & Validate    │  → hook-development utilities
│                     │     validate-hook-schema.sh
└─────────────────────┘     test-hook.sh
                            hook-linter.sh
```

## Features

### Progressive Disclosure

Each skill uses a three-level disclosure system:
1. **Metadata** (always loaded): Concise descriptions with strong triggers
2. **Core SKILL.md** (when triggered): Essential API reference (~1,500-2,000 words)
3. **References/Examples** (as needed): Detailed guides, patterns, and working code

This keeps Claude Code's context focused while providing deep knowledge when needed.
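
One rough way to see how a skill's content is spread across the three levels is to count words in each. The `report_levels` helper and the demo skill are hypothetical, and the sketch assumes every file other than `SKILL.md` counts as level 3.

```bash
set -eu

# Hypothetical helper: report_levels <skill-directory>
report_levels() {
  # Level 1: lines between the first two --- delimiters.
  meta=$(awk '/^---$/ { f++; next } f == 1' "$1/SKILL.md" | wc -w)
  # Level 2: everything after the second delimiter.
  body=$(awk '/^---$/ && f < 2 { f++; next } f == 2' "$1/SKILL.md" | wc -w)
  # Level 3 (assumption): all other files in the directory.
  extra=$(find "$1" -type f ! -name SKILL.md -exec cat {} + | wc -w)
  echo "metadata=$((meta)) body=$((body)) resources=$((extra))"
}

# Build a tiny hypothetical skill to measure.
skill_dir=$(mktemp -d)
mkdir -p "$skill_dir/references"
cat > "$skill_dir/SKILL.md" <<'EOF'
---
name: demo
description: Use for demos
---
Follow these three steps.
EOF
echo "Long detailed guide text here." > "$skill_dir/references/guide.md"

report_levels "$skill_dir"  # metadata=6 body=4 resources=5
```

A body count far above the range given for core files suggests that some material could move into `references/`.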

### Utility Scripts

The hook-development skill includes production-ready utilities:

```bash
# Validate hooks.json structure
./validate-hook-schema.sh hooks/hooks.json

# Test hooks before deployment
./test-hook.sh my-hook.sh test-input.json

# Lint hook scripts for best practices
./hook-linter.sh my-hook.sh
```
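
The commands above need a hook script and a sample event. A minimal sketch of both follows, with hypothetical contents for `my-hook.sh` and `test-input.json`. The event field names are assumptions, and `test-hook.sh` may expect additional fields.

```bash
set -eu

work_dir=$(mktemp -d)

# Hypothetical PreToolUse event for a Write call; field names are assumed.
cat > "$work_dir/test-input.json" <<'EOF'
{
  "hook_event_name": "PreToolUse",
  "tool_name": "Write",
  "tool_input": {
    "file_path": "/project/.env",
    "content": "example"
  }
}
EOF

# Hypothetical hook. Assumption: exit code 2 blocks the tool call.
cat > "$work_dir/my-hook.sh" <<'EOF'
#!/usr/bin/env bash
set -eu
# Pull file_path from stdin; sed suffices only for simple, unescaped values.
path=$(sed -n 's/.*"file_path": *"\([^"]*\)".*/\1/p')
case "$path" in
  *..* | *.env)
    echo "Blocked write to $path" >&2
    exit 2
    ;;
esac
exit 0
EOF

# Run the hook by hand against the sample event.
rc=0
bash "$work_dir/my-hook.sh" < "$work_dir/test-input.json" || rc=$?
echo "exit code: $rc"  # exit code: 2
```

Keeping one input that should be blocked and one that should pass helps catch hooks that are too strict as well as too loose.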

### Working Examples

Every skill provides working examples:
- **hook-development**: 3 complete hook scripts (bash validation, write validation, context loading)
- **mcp-integration**: 3 server configurations (stdio, SSE, HTTP)
- **plugin-structure**: 3 plugin layouts (minimal, standard, advanced)
- **plugin-settings**: 3 examples (read-settings hook, create-settings command, templates)
- **command-development**: 10 complete command examples (review, test, deploy, docs, etc.)
- **agent-development**: 4 complete agents plus the AI-assisted agent-creation prompt
- **skill-development**: plugin-dev's own skills, used as templates

## Documentation Standards

All skills follow consistent standards:
- Third-person descriptions ("This skill should be used when...")
- Strong trigger phrases for reliable loading
- Imperative/infinitive form throughout
- Based on official Claude Code documentation
- Security-first approach with best practices

## Total Content

- **Core Skills**: ~11,065 words across 7 SKILL.md files
- **Reference Docs**: ~10,000+ words of detailed guides
- **Examples**: 12+ working examples (hook scripts, MCP configs, plugin layouts, settings files)
- **Utilities**: 6 production-ready validation/testing/parsing scripts

## Use Cases

### Building a Database Plugin

```
1. "What's the structure for a plugin with MCP integration?"
   → plugin-structure skill provides layout

2. "How do I configure an stdio MCP server for PostgreSQL?"
   → mcp-integration skill shows configuration

3. "Add a Stop hook to ensure connections close properly"
   → hook-development skill provides pattern
```

### Creating a Validation Plugin

```
1. "Create hooks that validate all file writes for security"
   → hook-development skill with examples

2. "Test my hooks before deploying"
   → Use validate-hook-schema.sh and test-hook.sh

3. "Organize my hooks and configuration files"
   → plugin-structure skill shows best practices
```

### Integrating External Services

```
1. "Add Asana MCP server with OAuth"
   → mcp-integration skill covers SSE servers

2. "Use Asana tools in my commands"
   → mcp-integration tool-usage reference

3. "Structure my plugin with commands and MCP"
   → plugin-structure skill provides patterns
```
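
The result of these steps might look like the sketch below: an SSE server entry plus a command allowed to call one of its tools. The URL is a placeholder rather than Asana's endpoint, and the plugin, command, and `create_task` tool names are hypothetical. The `mcp__plugin_<plugin>_<server>__<tool>` naming pattern is an assumption to confirm in the tool-usage reference.

```bash
set -eu

# Hypothetical names used to build the tool identifier.
plugin=my-plugin
server=asana
tool=create_task

plugin_dir="$(mktemp -d)/$plugin"
mkdir -p "$plugin_dir/commands"

# SSE server entry with a placeholder URL. No token is stored here,
# on the assumption that OAuth is completed interactively.
cat > "$plugin_dir/.mcp.json" <<EOF
{
  "mcpServers": {
    "$server": { "type": "sse", "url": "https://mcp.example.com/sse" }
  }
}
EOF

# Assumed naming pattern for tools supplied by a plugin's MCP server.
tool_id="mcp__plugin_${plugin}_${server}__${tool}"

# Hypothetical command that pre-allows only that one tool.
cat > "$plugin_dir/commands/new-task.md" <<EOF
---
description: Create a task from a short summary
allowed-tools: $tool_id
---

Create a task titled: \$ARGUMENTS
EOF

echo "$tool_id"  # mcp__plugin_my-plugin_asana__create_task
```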

## Best Practices

All skills emphasize:

✅ **Security First**
- Input validation in hooks
- HTTPS/WSS for MCP servers
- Environment variables for credentials
- Principle of least privilege

✅ **Portability**
- Use ${CLAUDE_PLUGIN_ROOT} everywhere
- Relative paths only
- Environment variable substitution

✅ **Testing**
- Validate configurations before deployment
- Test hooks with sample inputs
- Use debug mode (`claude --debug`)

✅ **Documentation**
- Clear README files
- Documented environment variables
- Usage examples
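
Two of these practices (HTTPS/WSS endpoints and portable paths) can be spot-checked with a short script. The `lint_plugin` helper is a hypothetical sketch, separate from the bundled utilities, and it assumes that home-directory paths begin with `/home/` or `/Users/`.

```bash
set -eu

# Hypothetical helper: lint_plugin <directory>
# Prints JSON lines whose string values start with a home-directory path
# (assumed /home/ or /Users/) or an unencrypted http:// or ws:// URL.
lint_plugin() {
  hits=$(find "$1" -type f -name '*.json' \
    -exec grep -HnE '"/(home|Users)/|"(http|ws)://' {} + || true)
  [ -z "$hits" ] && return 0
  echo "$hits"
  return 1
}

# Hypothetical configs: one portable, one with a hardcoded path.
good_dir=$(mktemp -d)
bad_dir=$(mktemp -d)
echo '{"command": "${CLAUDE_PLUGIN_ROOT}/server"}' > "$good_dir/.mcp.json"
echo '{"command": "/home/alice/server"}' > "$bad_dir/.mcp.json"

lint_plugin "$good_dir" && echo "good config passes"
lint_plugin "$bad_dir" || echo "bad config flagged"
```

The check also flags `http://localhost` URLs, which may be acceptable during local development.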

## Contributing

This plugin is part of the claude-code-marketplace. To contribute improvements:

1. Fork the marketplace repository
2. Make changes to plugin-dev/
3. Test locally with `cc --plugin-dir`
4. Create PR following marketplace-publishing guidelines

## Version

- 0.1.2 - Two MCP reference examples now run a bundled server instead of an npm package
- 0.1.1 - Initial release with seven comprehensive skills and three validation agents

## Author

Daisy Hollman (daisy@anthropic.com)

## License

MIT License - See repository for details

---

**Note:** The skills load automatically when your question matches their trigger phrases, so you do not need to invoke them manually.
