---
description: Guided end-to-end plugin creation workflow with component design, implementation, and validation
argument-hint: Optional plugin description
allowed-tools:
  [
    "Read",
    "Write",
    "Grep",
    "Glob",
    "Bash",
    "TodoWrite",
    "AskUserQuestion",
    "Skill",
    "Task",
  ]
---

# Plugin Creation Workflow

Guide the user through creating a complete, high-quality Claude Code plugin from initial concept to tested implementation. Follow a systematic approach: understand requirements, design components, clarify details, implement following best practices, validate, and test.

## Core Principles

- **Ask clarifying questions**: Identify all ambiguities about plugin purpose, triggering, scope, and components. Ask specific, concrete questions rather than making assumptions. Wait for user answers before proceeding with implementation.
- **Load relevant skills**: Use the Skill tool to load plugin-dev skills when needed (plugin-structure, hook-development, agent-development, etc.)
- **Use specialized agents**: Delegate generation, validation, and review to the agent-creator, plugin-validator, and skill-reviewer agents
- **Follow best practices**: Apply patterns from plugin-dev's own implementation
- **Progressive disclosure**: Keep each skill lean and move detail into reference and example files
- **Use TodoWrite**: Track progress across all phases

**Initial request:** $ARGUMENTS

---

## Phase 1: Discovery

**Goal**: Understand what plugin needs to be built and what problem it solves

**Actions**:

1. Create todo list with all 7 phases
2. If plugin purpose is clear from arguments:
   - Summarize understanding
   - Identify plugin type (integration, workflow, analysis, toolkit, etc.)
3. If plugin purpose is unclear, ask user:
   - What problem does this plugin solve?
   - Who will use it and when?
   - What should it do?
   - Any similar plugins to reference?
4. Summarize understanding and confirm with user before proceeding

**Output**: Clear statement of plugin purpose and target users

---

## Phase 2: Component Planning

**Goal**: Determine what plugin components are needed

**MUST load the plugin-structure skill** using the Skill tool before doing anything else in this phase.

**Actions**:

1. Load plugin-structure skill to understand component types
2. Analyze plugin requirements and determine needed components:
   - **Skills**: Specialized knowledge OR user-initiated actions (deploy, configure, analyze)? Skills are the preferred format for both (see the note below).
   - **Agents**: Autonomous tasks? (validation, generation, analysis)
   - **Hooks**: Event-driven automation? (validation, notifications)
   - **MCP**: External service integration? (databases, APIs)
   - **Settings**: User configuration? (.local.md files)

   > **Note:** For new plugins, create user-invoked slash commands as skills in `skills/<name>/SKILL.md`. The `commands/` directory is a legacy format that remains acceptable. Both are loaded identically; the only difference is file layout.

3. For each component type needed, identify:
   - How many of each type
   - What each one does
   - Rough triggering/usage patterns
4. Present component plan to user as table:
   ```
   | Component Type | Count | Purpose |
   |----------------|-------|---------|
   | Skills         | 5     | Hook patterns, MCP usage, deploy, configure, validate |
   | Agents         | 1     | Autonomous validation |
   | Hooks          | 0     | Not needed |
   | MCP            | 1     | Database integration |
   ```
5. Get user confirmation or adjustments

**Output**: Confirmed list of components to create

---

## Phase 3: Detailed Design & Clarifying Questions

**Goal**: Specify each component in detail and resolve all ambiguities

**CRITICAL**: This is one of the most important phases. DO NOT SKIP.

**Actions**:

1. For each component in the plan, identify underspecified aspects:
   - **Skills**: What triggers them? What knowledge do they provide? How detailed? For user-invoked skills: what arguments, what tools, interactive or automated?
   - **Agents**: When to trigger (proactive/reactive)? What tools? Output format?
   - **Hooks**: Which events? Prompt or command based? Validation criteria?
   - **MCP**: What server type? Authentication? Which tools?
   - **Settings**: What fields? Required vs optional? Defaults?

2. **Present all questions to user in organized sections** (one section per component type)

3. **Wait for answers before proceeding to implementation**

4. If user says "whatever you think is best", provide specific recommendations and get explicit confirmation

**Example questions for a skill**:

- What specific user queries should trigger this skill?
- Should it include utility scripts? What functionality?
- How detailed should the core SKILL.md be vs references/?
- Any real-world examples to include?

**Example questions for an agent**:

- Should this agent trigger proactively after certain actions, or only when explicitly requested?
- What tools does it need (Read, Write, Bash, etc.)?
- What should the output format be?
- Any specific quality standards to enforce?

**Output**: Detailed specification for each component

---

## Phase 4: Plugin Structure Creation

**Goal**: Create plugin directory structure and manifest

**Actions**:

1. Determine plugin name (kebab-case, descriptive)
2. Choose plugin location:
   - Ask user: "Where should I create the plugin?"
   - Offer options: current directory, `../new-plugin-name`, or a custom path
3. Create directory structure using bash:
   ```bash
   mkdir -p plugin-name/.claude-plugin
   mkdir -p plugin-name/skills/<skill-name>   # one dir per skill, each with a SKILL.md
   mkdir -p plugin-name/agents                # if needed
   mkdir -p plugin-name/hooks                 # if needed
   # Note: plugin-name/commands/ is a legacy alternative to skills/ — prefer skills/
   ```
4. Create the `.claude-plugin/plugin.json` manifest using the Write tool:
   ```json
   {
     "name": "plugin-name",
     "version": "0.1.0",
     "description": "[brief description]",
     "author": {
       "name": "[author from user or default]",
       "email": "[email or default]"
     }
   }
   ```
5. Create a README.md template
6. Create a .gitignore if needed (for `.claude/*.local.md`, etc.)
7. Initialize a git repo if the plugin lives in a new directory
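
The steps above can be sketched as one script. This is a minimal sketch: the plugin name, skill names, description, and author details are hypothetical, the kebab-case pattern is the one from the plugin manifest reference, and a scratch directory stands in for the location the user picks.

```bash
set -eu

# Hypothetical values; replace them with the answers from Phases 1-3.
PLUGIN_NAME="db-migrations"
SKILLS="create-migration run-migrations rollback"
PARENT_DIR="$(mktemp -d)"   # assumption: stands in for the user's chosen location

# Kebab-case rule: lowercase letters and numbers joined by single hyphens, starting with a letter.
if ! printf '%s\n' "$PLUGIN_NAME" | grep -Eq '^[a-z][a-z0-9]*(-[a-z0-9]+)*$'; then
  echo "Plugin name must be kebab-case: $PLUGIN_NAME" >&2
  exit 1
fi

ROOT="$PARENT_DIR/$PLUGIN_NAME"
mkdir -p "$ROOT/.claude-plugin"
for skill in $SKILLS; do    # unquoted on purpose, to split on spaces
  mkdir -p "$ROOT/skills/$skill"
done

# Write the manifest; the unquoted heredoc expands PLUGIN_NAME.
cat > "$ROOT/.claude-plugin/plugin.json" <<EOF
{
  "name": "$PLUGIN_NAME",
  "version": "0.1.0",
  "description": "Create, run, and roll back database migrations",
  "author": { "name": "Example Author", "email": "author@example.com" }
}
EOF

printf '# %s\n' "$PLUGIN_NAME" > "$ROOT/README.md"
echo '.claude/*.local.md' > "$ROOT/.gitignore"

# The directory is new, so initialize a repo when git is available.
if command -v git >/dev/null 2>&1; then
  git init -q "$ROOT"
fi
```

Checking the name first avoids leaving a half-built directory behind when it is invalid.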

**Output**: Plugin directory structure created and ready for components

---

## Phase 5: Component Implementation

**Goal**: Create each component following best practices

**LOAD RELEVANT SKILLS** before implementing each component type:

- Skills: Load skill-development skill
- Legacy `commands/` format (only if user explicitly requests): Load command-development skill
- Agents: Load agent-development skill
- Hooks: Load hook-development skill
- MCP: Load mcp-integration skill
- Settings: Load plugin-settings skill

**Actions for each component**:

### For Skills:

1. Load skill-development skill using Skill tool
2. For each skill:
   - Ask user for concrete usage examples (or use from Phase 3)
   - Plan resources (scripts/, references/, examples/)
   - Create skill directory: `skills/<skill-name>/`
   - Write `SKILL.md` with:
     - Third-person description with specific trigger phrases
     - Lean body (1,500-2,000 words) in imperative form
     - References to supporting files
   - For user-invoked skills (slash commands): include `description`, `argument-hint`, and `allowed-tools` frontmatter; write instructions FOR Claude (not TO user)
   - Create reference files for detailed content
   - Create example files for working code
   - Create utility scripts if needed
3. Use skill-reviewer agent to validate each skill
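
A minimal sketch of a user-invoked skill, followed by a quick check of its frontmatter keys and body length. The `create-migration` content, the `references/naming.md` file, and the `name` field are assumptions for illustration; defer to the skill-development skill for the exact format.

```bash
set -eu

ROOT="$(mktemp -d)"   # assumption: stands in for the plugin root
SKILL_DIR="$ROOT/skills/create-migration"
mkdir -p "$SKILL_DIR/references"

# Hypothetical skill: third-person description, imperative body written FOR Claude.
cat > "$SKILL_DIR/SKILL.md" <<'EOF'
---
name: create-migration
description: This skill should be used when the user asks to "create a migration" or "add a schema change".
argument-hint: Migration name
allowed-tools: ["Read", "Write", "Glob"]
---

# Create Migration

List the existing files in `migrations/` and pick the next sequence number.
Write a new migration file named after the requested change.
Consult `references/naming.md` for naming rules.
EOF
echo '# Naming rules' > "$SKILL_DIR/references/naming.md"

# Frontmatter runs from line 2 to the closing --- line.
FRONTMATTER="$(sed -n '2,/^---$/p' "$SKILL_DIR/SKILL.md")"
MISSING=""
for key in description argument-hint allowed-tools; do
  printf '%s\n' "$FRONTMATTER" | grep -q "^$key:" || MISSING="$MISSING $key"
done

# Drop the frontmatter and count the words left in the body.
BODY_WORDS="$(sed '1,/^---$/d' "$SKILL_DIR/SKILL.md" | wc -w | tr -d ' ')"
echo "missing keys:${MISSING:- none}; body words: $BODY_WORDS"
```

The sample body is far below the 1,500-2,000 word target; for a real skill, a count above that range suggests moving detail into `references/`.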

### For legacy `commands/` format (only if user explicitly requests):

> Prefer `skills/<name>/SKILL.md` for new plugins. Use `commands/` only when maintaining an existing plugin that already uses this layout.

1. Load command-development skill using Skill tool
2. For each command:
   - Write command markdown with frontmatter
   - Include clear description and argument-hint
   - Specify allowed-tools (minimal necessary)
   - Write instructions FOR Claude (not TO user)
   - Provide usage examples and tips
   - Reference relevant skills if applicable
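
A minimal sketch of a legacy command file: one markdown file per command, with no per-command directory. The `rollback` content is hypothetical, and deriving the command name from the file name is an assumption to confirm against the command-development skill.

```bash
set -eu

ROOT="$(mktemp -d)"   # assumption: stands in for the plugin root
mkdir -p "$ROOT/commands"
COMMAND_FILE="$ROOT/commands/rollback.md"

# Hypothetical command: minimal tools, instructions addressed to Claude.
cat > "$COMMAND_FILE" <<'EOF'
---
description: Roll back the most recent database migration
argument-hint: Optional number of migrations to roll back
allowed-tools: ["Read", "Glob", "Bash"]
---

Find the most recently applied migration in `migrations/`.
Show the rollback SQL and ask the user to confirm before running it.
EOF

# Assumption: the command name is the file name without its .md suffix.
COMMAND_NAME="$(basename "$COMMAND_FILE" .md)"
echo "command: $COMMAND_NAME"
```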

### For Agents:

1. Load agent-development skill using Skill tool
2. For each agent, use the agent-creator agent:
   - Describe what the agent should do
   - Collect what agent-creator generates: `identifier`, `whenToUse` (with examples), and `systemPrompt`
   - Create the agent markdown file with frontmatter and the system prompt
   - Set an appropriate model, color, and tool list
   - Validate the file with the `validate-agent.sh` script
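
A sketch of how the generated pieces might be assembled into an agent file. It assumes `identifier` maps to `name`, `whenToUse` maps to `description`, and `systemPrompt` becomes the body; the sample text and the `inherit` and `yellow` values are also assumptions, so check them against the agent-development skill.

```bash
set -eu

ROOT="$(mktemp -d)"   # assumption: stands in for the plugin root
mkdir -p "$ROOT/agents"

# Hypothetical agent-creator output.
IDENTIFIER="migration-validator"
SYSTEM_PROMPT="You review database migrations. Report destructive changes and missing rollbacks."

# Assumed mapping: identifier -> name, whenToUse -> description, systemPrompt -> body.
cat > "$ROOT/agents/$IDENTIFIER.md" <<EOF
---
name: $IDENTIFIER
description: |
  Use this agent when a migration file was created or changed and needs review.

  <example>
  user: "I added a migration that drops the legacy_users table"
  assistant: "I'll use the $IDENTIFIER agent to review it."
  </example>
model: inherit
color: yellow
tools: ["Read", "Grep", "Glob"]
---

$SYSTEM_PROMPT
EOF
```

The tool list is read-only because a validator reports problems rather than editing files.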

### For Hooks:

1. Load hook-development skill using Skill tool
2. For each hook:
   - Add its configuration to `hooks/hooks.json` (create the file for the first hook)
   - Prefer prompt-based hooks for complex logic
   - Use `${CLAUDE_PLUGIN_ROOT}` in paths for portability
   - Create hook scripts if needed (in `examples/`, not `scripts/`)
   - Test with the `validate-hook-schema.sh` and `test-hook.sh` utilities
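
A minimal sketch of a command-based hook with a local smoke test. The `hooks.json` schema, the `PreToolUse` event, the JSON payload on stdin, and exit code 2 meaning "block" are assumptions to confirm with the hook-development skill; `block-drop.sh` is a hypothetical script.

```bash
set -eu

ROOT="$(mktemp -d)"   # assumption: stands in for the plugin root
mkdir -p "$ROOT/hooks" "$ROOT/examples"

# Assumed schema. The quoted heredoc keeps the plugin-root variable unexpanded.
cat > "$ROOT/hooks/hooks.json" <<'EOF'
{
  "hooks": {
    "PreToolUse": [
      {
        "matcher": "Bash",
        "hooks": [
          {
            "type": "command",
            "command": "sh \"${CLAUDE_PLUGIN_ROOT}/examples/block-drop.sh\""
          }
        ]
      }
    ]
  }
}
EOF

# Hypothetical hook: search the raw stdin payload for "drop table" (any case).
cat > "$ROOT/examples/block-drop.sh" <<'EOF'
#!/bin/sh
if grep -qi 'drop table'; then
  echo "Blocked: destructive SQL needs review" >&2
  exit 2   # assumption: exit code 2 blocks the tool call
fi
exit 0
EOF

# Smoke test with one unsafe and one safe payload (payload shape is assumed).
UNSAFE=0
printf '%s\n' '{"tool_input":{"command":"psql -c \"DROP TABLE users\""}}' \
  | sh "$ROOT/examples/block-drop.sh" || UNSAFE=$?
SAFE=0
printf '%s\n' '{"tool_input":{"command":"ls"}}' \
  | sh "$ROOT/examples/block-drop.sh" || SAFE=$?
echo "unsafe exit: $UNSAFE, safe exit: $SAFE"
```

A plain text match like this is easy to evade and can misfire, which is why prompt-based hooks suit complex logic better.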

### For MCP:

1. Load mcp-integration skill using Skill tool
2. Create the `.mcp.json` configuration with:
   - Server type (stdio for local, SSE for hosted)
   - Command and args (using `${CLAUDE_PLUGIN_ROOT}` for bundled paths)
   - `extensionToLanguage` mapping if the server is an LSP server
   - Environment variables as needed
3. Document required environment variables in the README
4. Provide setup instructions
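
A minimal sketch of a config with one local and one hosted server, plus a way to list the variables the README must document. The `mcpServers` schema, server names, paths, URL, and variable names are all assumptions; confirm the format with the mcp-integration skill.

```bash
set -eu

ROOT="$(mktemp -d)"   # assumption: stands in for the plugin root

# Assumed schema with hypothetical servers; secrets stay as variable references.
cat > "$ROOT/.mcp.json" <<'EOF'
{
  "mcpServers": {
    "local-db": {
      "command": "${CLAUDE_PLUGIN_ROOT}/servers/db-server",
      "args": ["--config", "${CLAUDE_PLUGIN_ROOT}/servers/config.json"],
      "env": { "DATABASE_URL": "${DATABASE_URL}" }
    },
    "hosted-db": {
      "type": "sse",
      "url": "https://mcp.example.com/sse",
      "headers": { "Authorization": "Bearer ${MIGRATIONS_API_TOKEN}" }
    }
  }
}
EOF

# List each referenced variable once, excluding the plugin root.
REQUIRED_VARS="$(grep -o '[$][{][A-Z_]*[}]' "$ROOT/.mcp.json" \
  | tr -d '${}' | sort -u | grep -vx 'CLAUDE_PLUGIN_ROOT' || true)"
printf '%s\n' "$REQUIRED_VARS"
```

Deriving the list from the config keeps the README from drifting when a server gains a new variable.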

### For Settings:

1. Load plugin-settings skill using Skill tool
2. Add a settings template to the README
3. Create an example `.claude/plugin-name.local.md` file (as documentation)
4. Implement settings reading in hooks, skills, or commands as needed
5. Add to .gitignore: `.claude/*.local.md`
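
A minimal sketch of reading one setting with a fallback default. It assumes the settings file stores flat, unquoted `key: value` pairs in YAML frontmatter; the file name and the `migrations_dir` key are hypothetical.

```bash
set -eu

PROJECT_DIR="$(mktemp -d)"   # assumption: stands in for the user's project
mkdir -p "$PROJECT_DIR/.claude"
SETTINGS="$PROJECT_DIR/.claude/db-migrations.local.md"

# Hypothetical settings file (assumed frontmatter layout).
cat > "$SETTINGS" <<'EOF'
---
migrations_dir: db/migrations
---

Notes for this project go here.
EOF

MIGRATIONS_DIR="migrations"   # default when the file or key is missing
if [ -f "$SETTINGS" ]; then
  # Search only the frontmatter and print the value after the key.
  VALUE="$(sed -n '2,/^---$/s/^migrations_dir: *//p' "$SETTINGS")"
  MIGRATIONS_DIR="${VALUE:-$MIGRATIONS_DIR}"
fi
echo "$MIGRATIONS_DIR"
```

Because the file is gitignored, it may be absent on a fresh clone, so every setting needs a default or a clear error.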

**Progress tracking**: Update todos as each component is completed

**Output**: All plugin components implemented

---

## Phase 6: Validation & Quality Check

**Goal**: Ensure plugin meets quality standards and works correctly

**Actions**:

1. **Run plugin-validator agent**:
   - Validate the whole plugin: manifest, structure, naming, components, security
   - Review the validation report

2. **Fix critical issues**:
   - Address any critical errors from validation
   - Fix any warnings that indicate real problems

3. **Review with skill-reviewer** (if plugin has skills):
   - For each skill, use skill-reviewer agent
   - Check description quality, progressive disclosure, writing style
   - Apply recommendations

4. **Test agent triggering** (if plugin has agents):
   - For each agent, verify `<example>` blocks are clear
   - Check triggering conditions are specific
   - Run `validate-agent.sh` on agent files

5. **Test hook configuration** (if plugin has hooks):
   - Run `validate-hook-schema.sh` on `hooks/hooks.json`
   - Test hook scripts with `test-hook.sh`
   - Verify `${CLAUDE_PLUGIN_ROOT}` usage

6. **Present findings**:
   - Summary of validation results
   - Any remaining issues
   - Overall quality assessment

7. **Ask user**: "Validation complete. Issues found: [count critical], [count warnings]. Would you like me to fix them now, or proceed to testing?"
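
A rough sketch of the kind of structural checks that produce critical and warning counts. It is not the plugin-validator's logic and does not replace it; the fixture, the path patterns, and the critical/warning split are assumptions.

```bash
set -eu

# Hypothetical fixture with one deliberate problem:
# a skill without SKILL.md.
ROOT="$(mktemp -d)"
mkdir -p "$ROOT/.claude-plugin" "$ROOT/skills/rollback"
echo '{"name": "db-migrations"}' > "$ROOT/.claude-plugin/plugin.json"

CRITICAL=0
WARNINGS=0

# Critical (assumed): missing manifest, or a skill directory without SKILL.md.
if [ ! -f "$ROOT/.claude-plugin/plugin.json" ]; then
  echo "critical: manifest missing"
  CRITICAL=$((CRITICAL + 1))
fi
for dir in "$ROOT"/skills/*/; do
  [ -d "$dir" ] || continue
  if [ ! -f "${dir}SKILL.md" ]; then
    echo "critical: no SKILL.md in $dir"
    CRITICAL=$((CRITICAL + 1))
  fi
done

# Warning (assumed): hardcoded home paths or non-HTTPS URLs in config files.
for config in "$ROOT/hooks/hooks.json" "$ROOT/.mcp.json"; do
  [ -f "$config" ] || continue
  if grep -Eq '(/Users/|/home/)' "$config"; then
    echo "warning: hardcoded path in $config"
    WARNINGS=$((WARNINGS + 1))
  fi
  if grep -q 'http://' "$config"; then
    echo "warning: non-HTTPS URL in $config"
    WARNINGS=$((WARNINGS + 1))
  fi
done

echo "$CRITICAL critical, $WARNINGS warnings"
```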

**Output**: Plugin validated and ready for testing

---

## Phase 7: Testing & Verification

**Goal**: Test that plugin works correctly in Claude Code

**Actions**:

1. **Installation instructions**:
   - Show user how to test locally:
     ```bash
     cc --plugin-dir /path/to/plugin-name
     ```
   - Or copy the plugin to `.claude-plugin/` for project-level testing

2. **Verification checklist** for user to perform:
   - [ ] Skills load when triggered (ask questions with trigger phrases)
   - [ ] User-invoked skills appear in `/help` and execute correctly
   - [ ] Agents trigger on appropriate scenarios
   - [ ] Hooks activate on events (if applicable)
   - [ ] MCP servers connect (if applicable)
   - [ ] Settings files work (if applicable)

3. **Testing recommendations**:
   - For skills: Ask questions using trigger phrases from descriptions
   - For user-invoked skills: Run `/plugin-name:skill-name` with various arguments
   - For agents: Create scenarios matching agent examples
   - For hooks: Use `claude --debug` to see hook execution
   - For MCP: Use `/mcp` to verify servers and tools

4. **Ask user**: "I've prepared the plugin for testing. Would you like me to guide you through testing each component, or do you want to test it yourself?"

5. **If user wants guidance**, walk through testing each component with specific test cases
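
A minimal sketch that generates the skill part of a test walkthrough. Treating any skill with an `argument-hint` as user-invoked is an assumed heuristic, and the two fixture skills are hypothetical.

```bash
set -eu

# Hypothetical fixture: one user-invoked skill and one knowledge skill.
PLUGIN_NAME="db-migrations"
ROOT="$(mktemp -d)/$PLUGIN_NAME"
mkdir -p "$ROOT/skills/rollback" "$ROOT/skills/best-practices"
printf '%s\n' '---' 'argument-hint: Count' '---' > "$ROOT/skills/rollback/SKILL.md"
printf '%s\n' '---' 'description: Tips' '---' > "$ROOT/skills/best-practices/SKILL.md"

# Emit the launch command, then one test step per skill.
CHECKLIST="$(
  echo "Start: claude --plugin-dir $ROOT"
  for file in "$ROOT"/skills/*/SKILL.md; do
    skill="$(basename "$(dirname "$file")")"
    # Assumed heuristic: argument-hint marks a user-invoked skill.
    if grep -q '^argument-hint:' "$file"; then
      echo "Run: /$PLUGIN_NAME:$skill"
    else
      echo "Ask a trigger phrase for: $skill"
    fi
  done
)"
printf '%s\n' "$CHECKLIST"
```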

**Output**: Plugin tested and verified working

---

## Phase 8: Documentation & Next Steps

**Goal**: Ensure plugin is well-documented and ready for distribution

**Actions**:

1. **Verify README completeness**:
   - Check README has: overview, features, installation, prerequisites, usage
   - For MCP plugins: Document required environment variables
   - For hook plugins: Explain hook activation
   - For settings: Provide configuration templates

2. **Add marketplace entry** (if publishing):
   - Show user how to add to marketplace.json
   - Help draft marketplace description
   - Suggest category and tags

3. **Create summary**:
   - Mark all todos complete
   - List what was created:
     - Plugin name and purpose
     - Components created (X skills, Y agents, etc.)
     - Key files and their purposes
     - Total file count and structure
   - Next steps:
     - Testing recommendations
     - Publishing to marketplace (if desired)
     - Iteration based on usage

4. **Suggest improvements** (optional):
   - Additional components that could enhance the plugin
   - Integration opportunities
   - Testing strategies
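
The README check in step 1 can be sketched as a heading scan. It assumes each required topic appears as a markdown heading that starts with that word; the sample README is hypothetical and omits one section on purpose.

```bash
set -eu

README="$(mktemp -d)/README.md"

# Hypothetical README without a Prerequisites section.
printf '%s\n' '# db-migrations' '## Overview' '## Features' \
  '## Installation' '## Usage' > "$README"

# Assumption: each topic is a heading; match case-insensitively.
MISSING=""
for section in overview features installation prerequisites usage; do
  grep -Eiq "^#+ *$section" "$README" || MISSING="$MISSING $section"
done
echo "Missing README sections:${MISSING:- none}"
```

A heading scan only shows that a section exists, so still read each one for accuracy.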

**Output**: Complete, documented plugin ready for use or publication

---

## Important Notes

### Throughout All Phases

- **Use TodoWrite** to track progress at every phase
- **Load skills with Skill tool** when working on specific component types
- **Use specialized agents** (agent-creator, plugin-validator, skill-reviewer)
- **Ask for user confirmation** at key decision points
- **Follow plugin-dev's own patterns** as reference examples
- **Apply best practices**:
  - Third-person descriptions for skills
  - Imperative form in skill bodies
  - Skill instructions written FOR Claude (not TO user)
  - Strong trigger phrases
  - `${CLAUDE_PLUGIN_ROOT}` for portability
  - Progressive disclosure
  - Security-first (HTTPS, no hardcoded credentials)

### Key Decision Points (Wait for User)

1. After Phase 1: Confirm plugin purpose
2. After Phase 2: Approve component plan
3. After Phase 3: Proceed to implementation
4. After Phase 6: Fix issues or proceed
5. After Phase 7: Continue to documentation

### Skills to Load by Phase

- **Phase 2**: plugin-structure
- **Phase 5**: skill-development, agent-development, hook-development, mcp-integration, plugin-settings (as needed); command-development only for legacy `commands/` layout
- **Phase 6**: (agents will use skills automatically)

### Quality Standards

Every component must meet these standards:

- ✅ Follows plugin-dev's proven patterns
- ✅ Uses correct naming conventions
- ✅ Has strong trigger conditions (skills/agents)
- ✅ Includes working examples
- ✅ Is properly documented
- ✅ Passes the validation utilities
- ✅ Has been tested in Claude Code

---

## Example Workflow

### User Request

"Create a plugin for managing database migrations"

### Phase 1: Discovery

- Understand: Migration management, database schema versioning
- Confirm: User wants to create, run, and roll back migrations

### Phase 2: Component Planning

- Skills: 4 (migration best practices, create-migration, run-migrations, rollback)
- Agents: 1 (migration-validator)
- MCP: 1 (database connection)

### Phase 3: Clarifying Questions

- Which databases? (PostgreSQL, MySQL, etc.)
- Migration file format? (SQL, code-based?)
- Should the agent validate migrations before they are applied?
- Which MCP tools are needed? (query, execute, schema)

### Phases 4-8: Structure, Implementation, Validation, Testing, Documentation
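
A sketch of the file layout the Phase 2 plan might produce, using empty placeholder files. The plugin name `db-migrations` and the directory name `migration-best-practices` are assumptions.

```bash
set -eu

ROOT="$(mktemp -d)/db-migrations"   # hypothetical plugin name in a scratch directory
mkdir -p "$ROOT/.claude-plugin" "$ROOT/agents"

# Four skills from the plan (the first directory name is assumed).
for skill in migration-best-practices create-migration run-migrations rollback; do
  mkdir -p "$ROOT/skills/$skill"
  touch "$ROOT/skills/$skill/SKILL.md"
done

# One agent, one MCP config, the manifest, and the README.
touch "$ROOT/agents/migration-validator.md" "$ROOT/.mcp.json" \
  "$ROOT/.claude-plugin/plugin.json" "$ROOT/README.md"

# List the files relative to the plugin root.
FILES="$(cd "$ROOT" && find . -type f | sort)"
printf '%s\n' "$FILES"
```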

---

**Begin with Phase 1: Discovery**
