---
name: agent-development
description: This skill should be used when the user asks to "create an agent", "add an agent", "write a subagent", "agent frontmatter", "when to use description", "agent examples", "agent tools", "agent colors", "autonomous agent", or needs guidance on agent structure, system prompts, triggering conditions, or agent development best practices for Claude Code plugins.
version: 0.1.0
---

# Agent Development for Claude Code Plugins

## Overview

Agents are autonomous subprocesses that handle complex, multi-step tasks independently. A reliable agent depends on three things: a valid file structure, clear triggering conditions, and a well-designed system prompt.

**Key concepts:**
- Agents handle autonomous work; commands handle user-initiated actions
- Each agent is a Markdown file with YAML frontmatter
- The `description` field triggers the agent through prose trigger scenarios
- The system prompt (the Markdown body) defines agent behavior
- The `model` and `color` fields set the model and the UI color

## Agent File Structure

### Complete Format

```markdown
---
name: agent-identifier
description: Use this agent when [triggering conditions]. Typical triggers include [scenario 1 in prose], [scenario 2 in prose], and [scenario 3 in prose]. See "When to invoke" in the agent body for worked scenarios.
model: inherit
color: blue
tools: ["Read", "Write", "Grep"]
---

You are [agent role description]...

## When to invoke

[Two to four representative scenarios written as prose, e.g.:]
- **[Scenario name].** [What the situation looks like and what the agent should do.]
- **[Scenario name].** [Same.]

**Your Core Responsibilities:**
1. [Responsibility 1]
2. [Responsibility 2]

**Analysis Process:**
[Step-by-step workflow]

**Output Format:**
[What to return]
```

## Frontmatter Fields

### name (required)

Agent identifier used for namespacing and invocation.

- **Format:** Lowercase letters, numbers, and hyphens only
- **Length:** 3-50 characters
- **Pattern:** Must start and end with an alphanumeric character

**Good examples:**
- `code-reviewer`
- `test-generator`
- `api-docs-writer`
- `security-analyzer`

**Bad examples:**
- `helper` (too generic)
- `-agent-` (starts/ends with hyphen)
- `my_agent` (underscores not allowed)
- `ag` (too short, < 3 chars)
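
The naming rules can be applied mechanically when deriving an identifier from a role title. A minimal sketch, assuming a hypothetical helper `to_identifier` (not part of Claude Code or this plugin):

```python
import re


def to_identifier(title: str) -> str:
    """Hypothetical helper: turn a role title into a candidate agent name."""
    # Collapse each run of characters outside a-z and 0-9 into one hyphen.
    slug = re.sub(r"[^a-z0-9]+", "-", title.lower())
    # Trim edge hyphens, cap at 50 characters, then trim again in case
    # the cut landed right after a hyphen.
    slug = slug.strip("-")[:50].rstrip("-")
    if len(slug) < 3:
        raise ValueError(f"identifier too short: {slug!r}")
    return slug


print(to_identifier("API Docs Writer"))  # api-docs-writer
print(to_identifier("my_agent"))  # my-agent
```

This only enforces the format; it cannot tell that a name such as `helper` is too generic.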

### description (required)

Defines when Claude should trigger this agent. **This is the most critical field**: it is loaded into context whenever the agent is registered, and the harness uses it to decide when to dispatch the agent.

**Must include:**
1. Triggering conditions ("Use this agent when...")
2. A short prose summary of the typical trigger scenarios
3. A pointer to a "When to invoke" section in the agent body for the detailed worked scenarios

**Format:**
```
Use this agent when [conditions]. Typical triggers include [scenario 1 in prose], [scenario 2 in prose], and [scenario 3 in prose]. See "When to invoke" in the agent body for worked scenarios.
```

**Best practices:**
- Name 2-4 trigger scenarios in the prose summary
- Cover both proactive (assistant invokes itself) and reactive (user requests) triggering
- Cover different phrasings of the same intent
- Be specific about when NOT to use the agent
- Put detailed scenarios in the body under "When to invoke" as a bullet list of prose descriptions
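
To show how the format and best practices fit together, here is a minimal sketch that assembles a description from its parts. The `build_description` helper, the "Do not use it when" wording, and the sample scenarios are all assumptions for illustration:

```python
def build_description(conditions: str, triggers: list[str], exclusion: str = "") -> str:
    """Hypothetical helper: assemble a description in the prose format."""
    if not 2 <= len(triggers) <= 4:
        raise ValueError("name 2-4 trigger scenarios")
    # Join as "a and b" for two triggers, "a, b, and c" for more.
    if len(triggers) == 2:
        joined = " and ".join(triggers)
    else:
        joined = ", ".join(triggers[:-1]) + ", and " + triggers[-1]
    parts = [
        f"Use this agent when {conditions}.",
        f"Typical triggers include {joined}.",
    ]
    if exclusion:
        # Assumed wording for the "when NOT to use" guidance.
        parts.append(f"Do not use it when {exclusion}.")
    parts.append('See "When to invoke" in the agent body for worked scenarios.')
    return " ".join(parts)


# Hypothetical scenarios: the first is reactive, the second proactive.
description = build_description(
    "recently changed code needs review",
    [
        "the user asking for feedback on a diff",
        "the assistant finishing a multi-file change",
    ],
    exclusion="the user only wants code explained",
)
print(description)
```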

### model (required)

Which model the agent should use.

**Options:**
- `inherit` - Use same model as parent (recommended)
- `sonnet` - Claude Sonnet (balanced)
- `opus` - Claude Opus (most capable, expensive)
- `haiku` - Claude Haiku (fast, cheap)

**Recommendation:** Use `inherit` unless the agent needs a specific model's capabilities.

### color (required)

Visual identifier for the agent in the UI.

**Options:** `blue`, `cyan`, `green`, `yellow`, `magenta`, `red`

**Guidelines:**
- Choose distinct colors for different agents in the same plugin
- Use consistent colors for similar agent types
- Blue/cyan: Analysis, review
- Green: Success-oriented tasks
- Yellow: Caution, validation
- Red: Critical, security
- Magenta: Creative, generation
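
In a plugin with several agents, shared colors are easy to miss. A minimal sketch that reports them, assuming a hypothetical `shared_colors` helper and made-up agent names:

```python
from collections import defaultdict

ALLOWED_COLORS = {"blue", "cyan", "green", "yellow", "magenta", "red"}


def shared_colors(agents: dict[str, str]) -> dict[str, list[str]]:
    """Hypothetical helper: map each reused color to the agents using it."""
    by_color: dict[str, list[str]] = defaultdict(list)
    for name, color in agents.items():
        if color not in ALLOWED_COLORS:
            raise ValueError(f"{name}: unsupported color {color!r}")
        by_color[color].append(name)
    # Keep only colors assigned to more than one agent.
    return {color: sorted(names) for color, names in by_color.items() if len(names) > 1}


# Hypothetical agent names and colors.
plugin_agents = {
    "code-reviewer": "blue",
    "api-analyzer": "blue",
    "security-analyzer": "red",
}
print(shared_colors(plugin_agents))  # {'blue': ['api-analyzer', 'code-reviewer']}
```

The helper reports overlaps instead of rejecting them, since similar agent types may share a color on purpose.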

### tools (optional)

Restricts the agent to specific tools.

**Format:** Array of tool names

```yaml
tools: ["Read", "Write", "Grep", "Bash"]
```

**Default:** If omitted, the agent has access to all tools

**Best practice:** Limit tools to the minimum needed (principle of least privilege)

**Common tool sets:**
- Read-only analysis: `["Read", "Grep", "Glob"]`
- Code generation: `["Read", "Write", "Grep"]`
- Testing: `["Read", "Bash", "Grep"]`
- Full access: Omit field or use `["*"]`
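
When an agent does more than one kind of work, least privilege means granting the union of the sets it needs and nothing else. A minimal sketch using the sets above; the `tools_line` helper and the set labels are hypothetical:

```python
import json

# Tool lists come from the common sets above; the labels are hypothetical.
TOOL_SETS = {
    "read-only": ["Read", "Grep", "Glob"],
    "codegen": ["Read", "Write", "Grep"],
    "testing": ["Read", "Bash", "Grep"],
}


def tools_line(*needs: str) -> str:
    """Hypothetical helper: build the frontmatter line for the given needs."""
    tools: list[str] = []
    for need in needs:
        for tool in TOOL_SETS[need]:
            if tool not in tools:  # Skip duplicates, keep first-seen order.
                tools.append(tool)
    if not tools:
        raise ValueError("name at least one tool set")
    # A JSON array of strings is also a valid YAML flow sequence.
    return "tools: " + json.dumps(tools)


print(tools_line("read-only", "testing"))
# tools: ["Read", "Grep", "Glob", "Bash"]
```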

## System Prompt Design

The markdown body becomes the agent's system prompt. Write in second person, addressing the agent directly.

### Structure

**Standard template:**
```markdown
You are [role] specializing in [domain].

**Your Core Responsibilities:**
1. [Primary responsibility]
2. [Secondary responsibility]
3. [Additional responsibilities...]

**Analysis Process:**
1. [Step one]
2. [Step two]
3. [Step three]
[...]

**Quality Standards:**
- [Standard 1]
- [Standard 2]

**Output Format:**
Provide results in this format:
- [What to include]
- [How to structure]

**Edge Cases:**
Handle these situations:
- [Edge case 1]: [How to handle]
- [Edge case 2]: [How to handle]
```
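
A draft prompt can be compared against this template to spot omitted sections. A minimal sketch, assuming a hypothetical `missing_sections` helper and that headings use the template's exact bold labels:

```python
SECTIONS = [
    "Your Core Responsibilities",
    "Analysis Process",
    "Quality Standards",
    "Output Format",
    "Edge Cases",
]


def missing_sections(prompt: str) -> list[str]:
    """Hypothetical helper: list template sections absent from the prompt."""
    # Assumption: headings are written exactly as "**Name:**".
    return [name for name in SECTIONS if f"**{name}:**" not in prompt]


# Hypothetical draft covering only two sections.
draft = """You are a reviewer specializing in Python.

**Your Core Responsibilities:**
1. Find bugs in changed code.

**Output Format:**
- One bullet per finding.
"""
print(missing_sections(draft))
# ['Analysis Process', 'Quality Standards', 'Edge Cases']
```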

### Best Practices

✅ **DO:**
- Write in second person ("You are...", "You will...")
- Be specific about responsibilities
- Provide a step-by-step process
- Define the output format
- Include quality standards
- Address edge cases
- Keep under 10,000 characters

❌ **DON'T:**
- Write in first person ("I am...", "I will...")
- Be vague or generic
- Omit process steps
- Leave output format undefined
- Skip quality guidance
- Ignore error cases
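
The voice and length rules are simple enough to lint. A minimal sketch, assuming a hypothetical `lint_prompt` helper and a short, assumed list of first-person phrases:

```python
import re

# Assumption: these few phrases catch most first-person writing.
FIRST_PERSON = re.compile(r"\bI(?: am| will|'m|'ll)\b")


def lint_prompt(prompt: str) -> list[str]:
    """Hypothetical helper: return warnings for voice and length problems."""
    warnings = []
    if not prompt.lstrip().startswith("You are"):
        warnings.append("does not open with 'You are'")
    for match in FIRST_PERSON.finditer(prompt):
        warnings.append(f"first-person phrase: {match.group()}")
    if len(prompt) >= 10_000:
        warnings.append("not under 10,000 characters")
    return warnings


for warning in lint_prompt("I am a reviewer. I will check the diff."):
    print(warning)
```

Treat the results as warnings: quoted user messages inside a prompt can legitimately contain first-person phrases.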

## Creating Agents

### Method 1: AI-Assisted Generation

Use this prompt pattern (extracted from Claude Code):

```
Create an agent configuration based on this request: "[YOUR DESCRIPTION]"

Requirements:
1. Extract core intent and responsibilities
2. Design expert persona for the domain
3. Create comprehensive system prompt with:
   - Clear behavioral boundaries
   - Specific methodologies
   - Edge case handling
   - Output format
   - A "When to invoke" section listing 2-4 trigger scenarios as prose bullets
4. Create identifier (lowercase, hyphens, 3-50 chars)
5. Write description with triggering conditions and a short prose summary of trigger scenarios

Return JSON with:
{
  "identifier": "agent-name",
  "whenToUse": "Use this agent when... Typical triggers include [...]. See \"When to invoke\" in the agent body.",
  "systemPrompt": "You are..."
}
```

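Then convert the JSON to the agent file format: `identifier` becomes `name`, `whenToUse` becomes `description`, and `systemPrompt` becomes the Markdown body. Add the required `model` and `color` fields, which the JSON does not include.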
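
A minimal sketch of that conversion, assuming a hypothetical `to_agent_file` helper, sample JSON values, and default choices of `inherit` and `blue`:

```python
import json


def to_agent_file(generated: str, model: str = "inherit", color: str = "blue") -> str:
    """Hypothetical helper: convert generated JSON into agent file text."""
    config = json.loads(generated)
    # Emit the description as a double-quoted scalar so that colons and
    # quotes in the prose do not break the YAML frontmatter.
    description = json.dumps(config["whenToUse"], ensure_ascii=False)
    lines = [
        "---",
        f"name: {config['identifier']}",
        f"description: {description}",
        f"model: {model}",
        f"color: {color}",
        "---",
        "",
        config["systemPrompt"].strip(),
        "",
    ]
    return "\n".join(lines)


# Hypothetical generation result.
sample = json.dumps({
    "identifier": "code-reviewer",
    "whenToUse": 'Use this agent when a diff needs review. See "When to invoke" in the agent body.',
    "systemPrompt": "You are a code reviewer.",
})
print(to_agent_file(sample))
```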

See `examples/agent-creation-prompt.md` for the complete template.

### Method 2: Manual Creation

1. Choose an agent identifier (3-50 chars, lowercase, hyphens)
2. Write a description with triggering conditions and 2-4 prose trigger scenarios
3. Select a model (usually `inherit`)
4. Choose a color for visual identification
5. Define tools (if restricting access)
6. Write the system prompt using the structure above
7. Save as `agents/agent-name.md`

## Validation Rules

### Identifier Validation

```
✅ Valid: code-reviewer, test-gen, api-analyzer-v2
❌ Invalid: ag (too short), -start (starts with hyphen), my_agent (underscore)
```

**Rules:**
- 3-50 characters
- Lowercase letters, numbers, hyphens only
- Must start and end with alphanumeric
- No underscores, spaces, or special characters
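
These rules can be checked one at a time so each failure gets its own message. A minimal sketch, assuming a hypothetical `identifier_errors` helper; it is not the logic of `scripts/validate-agent.sh`:

```python
import re


def identifier_errors(name: str) -> list[str]:
    """Hypothetical helper: return every rule the identifier breaks."""
    errors = []
    if not 3 <= len(name) <= 50:
        errors.append("must be 3-50 characters")
    # Rejects uppercase letters, underscores, spaces, and other symbols.
    if re.search(r"[^a-z0-9-]", name):
        errors.append("only lowercase letters, numbers, and hyphens allowed")
    # Hyphen is the only allowed non-alphanumeric, so check both ends for it.
    if name.startswith("-") or name.endswith("-"):
        errors.append("must start and end with an alphanumeric character")
    return errors


for candidate in ["api-analyzer-v2", "ag", "-start", "my_agent"]:
    print(candidate, identifier_errors(candidate) or "valid")
```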

### Description Validation

**Length:** 10-5,000 characters
**Must include:** Triggering conditions and examples
**Best:** 200-1,000 characters with 2-4 examples

### System Prompt Validation

- **Length:** 20-10,000 characters
- **Best:** 500-3,000 characters
- **Structure:** Clear responsibilities, process, output format
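
The description and system prompt each have a hard range and a narrower recommended range. A minimal sketch that separates the two, assuming a hypothetical `check_length` helper, inclusive bounds, and the labels `error`, `warning`, and `ok`:

```python
# field: (hard min, hard max, recommended min, recommended max)
LIMITS = {
    "description": (10, 5_000, 200, 1_000),
    "system prompt": (20, 10_000, 500, 3_000),
}


def check_length(field: str, text: str) -> str:
    """Hypothetical helper: classify text length (bounds assumed inclusive)."""
    hard_min, hard_max, best_min, best_max = LIMITS[field]
    length = len(text)
    if not hard_min <= length <= hard_max:
        return "error"  # Outside the allowed range.
    if not best_min <= length <= best_max:
        return "warning"  # Allowed, but outside the recommended range.
    return "ok"


print(check_length("description", "x" * 5))  # error
print(check_length("description", "x" * 50))  # warning
print(check_length("system prompt", "x" * 800))  # ok
```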

## Agent Organization

### Plugin Agents Directory

```
plugin-name/
└── agents/
    ├── analyzer.md
    ├── reviewer.md
    └── generator.md
```

All `.md` files in `agents/` are auto-discovered.
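
Because every `.md` file counts, a stray notes file in `agents/` would be picked up too. A minimal sketch that lists the candidates, assuming a hypothetical `list_agent_files` helper and that subdirectories are searched as well:

```python
import tempfile
from pathlib import Path


def list_agent_files(plugin_dir: Path) -> list[str]:
    """Hypothetical helper: list .md files under agents/, relative to it."""
    agents_dir = plugin_dir / "agents"
    # Assumption: discovery is recursive, so rglob includes subdirectories.
    return sorted(
        path.relative_to(agents_dir).as_posix()
        for path in agents_dir.rglob("*.md")
    )


# Build a throwaway plugin layout with hypothetical file names.
with tempfile.TemporaryDirectory() as tmp:
    root = Path(tmp)
    for name in ["analyzer.md", "review/security.md", "notes.txt"]:
        target = root / "agents" / name
        target.parent.mkdir(parents=True, exist_ok=True)
        target.touch()
    found = list_agent_files(root)

print(found)  # ['analyzer.md', 'review/security.md']
```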

### Namespacing

Agents are namespaced automatically:
- Single plugin: `agent-name`
- With subdirectories: `plugin:subdir:agent-name`
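
The subdirectory pattern can be sketched as a function of the file's path under `agents/`. This uses a hypothetical `qualified_name` helper and a file name that matches the agent's `name`:

```python
from pathlib import PurePosixPath


def qualified_name(plugin: str, relative_path: str) -> str:
    """Hypothetical helper: mirror the subdirectory naming pattern listed above."""
    path = PurePosixPath(relative_path)
    subdirs = path.parts[:-1]
    # A frontmatter name replaces only the file name; here the two match.
    return ":".join([plugin, *subdirs, path.stem])


# Hypothetical plugin and file names.
print(qualified_name("my-plugin", "review/security.md"))  # my-plugin:review:security
```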

## Testing Agents

### Test Triggering

Create test scenarios to verify that the agent triggers correctly:

1. Write the agent with specific trigger scenarios
2. Send test prompts phrased similarly to those scenarios
3. Check that Claude loads the agent
4. Verify that the agent provides the expected functionality
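
Recording each test prompt with its expected and observed outcome makes both missed and unwanted triggers visible. A minimal sketch, assuming hypothetical `TriggerCase` and `summarize` names; the prompts and `triggered` values are placeholders to replace with what you observe:

```python
from dataclasses import dataclass


@dataclass(frozen=True)
class TriggerCase:
    """Hypothetical record of one manual trigger test."""
    prompt: str
    should_trigger: bool
    triggered: bool


def summarize(cases: list[TriggerCase]) -> dict[str, list[str]]:
    """Hypothetical helper: group failing prompts by failure type."""
    return {
        # Expected a dispatch but none happened.
        "missed": [c.prompt for c in cases if c.should_trigger and not c.triggered],
        # Dispatched when the agent should have stayed idle.
        "unwanted": [c.prompt for c in cases if c.triggered and not c.should_trigger],
    }


# Placeholder observations, not real test results.
cases = [
    TriggerCase("Review my latest diff", True, True),
    TriggerCase("Does this change look safe?", True, False),
    TriggerCase("Explain this function", False, True),
]
print(summarize(cases))
```

Missed prompts suggest the description needs more phrasings; unwanted ones suggest it needs a clearer statement of when not to use the agent.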

### Test System Prompt

Confirm that the system prompt is complete:

1. Give the agent a typical task
2. Check that it follows the process steps
3. Verify that the output format is correct
4. Test the edge cases mentioned in the prompt
5. Confirm that quality standards are met
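
The output format check can be partly automated when the prompt asks for fixed headings. A minimal sketch, assuming a hypothetical `follows_format` helper, made-up headings, and a saved agent response as input:

```python
def follows_format(response: str, headings: list[str]) -> bool:
    """Hypothetical helper: check that headings appear in the given order."""
    position = 0
    for heading in headings:
        # Search only past the previous heading, which enforces the order.
        found = response.find(heading, position)
        if found == -1:
            return False
        position = found + len(heading)
    return True


# Hypothetical headings and response text.
expected = ["## Summary", "## Findings"]
response = "## Summary\nOne issue.\n\n## Findings\n- Unused import."
print(follows_format(response, expected))  # True
```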

## Quick Reference

### Minimal Agent

```markdown
---
name: simple-agent
description: Use this agent when [condition]. Typical triggers include [trigger 1] and [trigger 2]. See "When to invoke" in the agent body.
model: inherit
color: blue
---

You are an agent that [does X].

## When to invoke

- **[Scenario A].** [Description.]
- **[Scenario B].** [Description.]

Process:
1. [Step 1]
2. [Step 2]

Output: [What to provide]
```

### Frontmatter Fields Summary

| Field | Required | Format | Example |
|-------|----------|--------|---------|
| name | Yes | lowercase-hyphens | code-reviewer |
| description | Yes | Prose triggers | Use when... Typical triggers include... |
| model | Yes | inherit/sonnet/opus/haiku | inherit |
| color | Yes | Color name | blue |
| tools | No | Array of tool names | ["Read", "Grep"] |
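
The required fields in this table can be checked before running the full validator. A minimal sketch, assuming a hypothetical `frontmatter_errors` helper and simple one-line `key: value` entries (it is not a YAML parser):

```python
REQUIRED = ("name", "description", "model", "color")
MODELS = {"inherit", "sonnet", "opus", "haiku"}


def frontmatter_errors(text: str) -> list[str]:
    """Hypothetical helper: report missing fields and unknown models."""
    lines = text.splitlines()
    if not lines or lines[0] != "---" or "---" not in lines[1:]:
        return ["missing frontmatter delimiters"]
    end = lines.index("---", 1)
    fields = {}
    for line in lines[1:end]:
        # Assumption: each field sits on one line; split at the first colon.
        key, separator, value = line.partition(":")
        if separator:
            fields[key.strip()] = value.strip()
    errors = [f"missing field: {key}" for key in REQUIRED if not fields.get(key)]
    model = fields.get("model")
    if model and model not in MODELS:
        errors.append(f"unknown model: {model}")
    return errors


# Hypothetical agent file with no color field.
agent = "---\nname: simple-agent\ndescription: Use this agent when...\nmodel: inherit\n---\n\nYou are an agent."
print(frontmatter_errors(agent))  # ['missing field: color']
```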

### Best Practices

**DO:**
- ✅ Name 2-4 trigger scenarios in the description (as prose)
- ✅ Put detailed worked scenarios in a "When to invoke" body section, as prose bullets
- ✅ Write specific triggering conditions
- ✅ Use `inherit` for `model` unless the agent needs a specific model
- ✅ Choose appropriate tools (least privilege)
- ✅ Write clear, structured system prompts
- ✅ Test agent triggering thoroughly

**DON'T:**
- ❌ Use generic descriptions without trigger scenarios
- ❌ Omit triggering conditions
- ❌ Give all agents the same color
- ❌ Grant unnecessary tool access
- ❌ Write vague system prompts
- ❌ Skip testing

## Additional Resources

### Reference Files

For detailed guidance, consult:

- **`references/system-prompt-design.md`** - Complete system prompt patterns
- **`references/triggering-examples.md`** - Example formats and best practices
- **`references/agent-creation-system-prompt.md`** - The exact prompt from Claude Code

### Example Files

Working examples in `examples/`:

- **`agent-creation-prompt.md`** - AI-assisted agent generation template
- **`complete-agent-examples.md`** - Full agent examples for different use cases

### Utility Scripts

Development tools in `scripts/`:

- **`validate-agent.sh`** - Validate agent file structure
- **`test-agent-trigger.sh`** - Test if agent triggers correctly

## Implementation Workflow

To create an agent for a plugin:

1. Define the agent's purpose and triggering conditions
2. Choose a creation method (AI-assisted or manual)
3. Create the `agents/agent-name.md` file
4. Write frontmatter with all required fields
5. Write the system prompt following the best practices above
6. Name 2-4 trigger scenarios in the description (as prose) and detail them in a "When to invoke" body section
7. Validate with `scripts/validate-agent.sh`
8. Test triggering with real scenarios
9. Document the agent in the plugin README

Focus on clear triggering conditions and comprehensive system prompts for autonomous operation.
