# AI-Assisted Agent Generation Template

Use this template to generate agents with Claude and the agent creation system prompt.

## Usage Pattern

### Step 1: Describe Your Agent Need

Think about:
- What task should the agent handle?
- When should it be triggered?
- Should it be proactive (triggered without being asked) or reactive (triggered on explicit request)?
- What are its key responsibilities?

### Step 2: Use the Generation Prompt

Send this to Claude (with the agent-creation-system-prompt loaded):

```
Create an agent configuration based on this request: "[YOUR DESCRIPTION]"

Return ONLY the JSON object, no other text.
```

**Replace [YOUR DESCRIPTION] with your agent requirements.**
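
If you generate agents often, the substitution can be scripted. This is a minimal sketch: the template text is the prompt above, while the helper name `build_generation_prompt` and the whitespace cleanup are assumptions for illustration.

```python
# The Step 2 prompt, with a placeholder for the description.
PROMPT_TEMPLATE = (
    'Create an agent configuration based on this request: "{description}"\n'
    "\n"
    "Return ONLY the JSON object, no other text."
)


def build_generation_prompt(description: str) -> str:
    """Hypothetical helper: fill the template with an agent description."""
    # Assumption: collapse newlines and repeated spaces into single spaces.
    cleaned = " ".join(description.split())
    if not cleaned:
        raise ValueError("description must not be empty")
    return PROMPT_TEMPLATE.format(description=cleaned)


prompt = build_generation_prompt("I need an agent that reviews code changes")
print(prompt)
```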

### Step 3: Claude Returns JSON

Claude returns a JSON object with three fields:

```json
{
  "identifier": "agent-name",
  "whenToUse": "Use this agent when... Typical triggers include [scenario 1], [scenario 2], and [scenario 3]. See \"When to invoke\" in the agent body for worked scenarios.",
  "systemPrompt": "You are...\n\n## When to invoke\n\n- **[Scenario A].** [Description]\n- **[Scenario B].** [Description]\n\n**Your Core Responsibilities:**..."
}
```

`whenToUse` is a single paragraph of plain prose. `systemPrompt` includes a "When to invoke" section that describes each trigger scenario as a prose bullet.
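
It can help to check the reply against this shape before converting it. The sketch below assumes the reply contains exactly one JSON object, possibly with stray text around it; `parse_agent_json` and the sample values are hypothetical.

```python
import json

REQUIRED_KEYS = ("identifier", "whenToUse", "systemPrompt")


def parse_agent_json(reply: str) -> dict:
    """Hypothetical helper: extract and check the generated agent config."""
    # Assumption: the object spans from the first "{" to the last "}".
    start, end = reply.find("{"), reply.rfind("}")
    if start == -1 or end < start:
        raise ValueError("no JSON object found in reply")
    config = json.loads(reply[start:end + 1])

    # Every required field must be a non-empty string.
    missing = [
        key for key in REQUIRED_KEYS
        if not isinstance(config.get(key), str) or not config[key].strip()
    ]
    if missing:
        raise ValueError(f"missing or empty fields: {missing}")

    # Assumption: "flat prose" is approximated as "no line breaks".
    if "\n" in config["whenToUse"]:
        raise ValueError("whenToUse should be a single line of prose")
    if "## When to invoke" not in config["systemPrompt"]:
        raise ValueError("systemPrompt lacks a 'When to invoke' section")
    return config


# Hypothetical reply with a stray sentence before the JSON.
reply = "Here is the agent:\n" + json.dumps({
    "identifier": "agent-name",
    "whenToUse": "Use this agent when the user asks for a review.",
    "systemPrompt": "You are...\n\n## When to invoke\n\n- **Review.** Run it.",
})
config = parse_agent_json(reply)
print(config["identifier"])  # prints agent-name
```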

### Step 4: Convert to Agent File

Create `agents/[identifier].md`:

```markdown
---
name: [identifier from JSON]
description: [whenToUse from JSON]
model: inherit
color: [choose: blue/cyan/green/yellow/magenta/red]
tools: ["Read", "Write", "Grep"]  # Optional: restrict tools
---

[systemPrompt from JSON]
```
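
The field mapping above is mechanical enough to script. This is a minimal sketch, assuming the frontmatter is parsed as YAML; the helpers `render_agent_file` and `write_agent_file` and the sample config are hypothetical.

```python
import json
from pathlib import Path
from typing import Optional, Sequence

COLORS = {"blue", "cyan", "green", "yellow", "magenta", "red"}


def render_agent_file(
    config: dict, color: str, tools: Optional[Sequence[str]] = None
) -> str:
    """Hypothetical helper: map the generated JSON onto the agent file layout."""
    if color not in COLORS:
        raise ValueError(f"color must be one of {sorted(COLORS)}")
    # Assumption: YAML frontmatter. JSON quoting escapes embedded double quotes
    # and keeps a ": " inside the text from being read as a mapping.
    description = json.dumps(config["whenToUse"], ensure_ascii=False)
    lines = [
        "---",
        f"name: {config['identifier']}",
        f"description: {description}",
        "model: inherit",
        f"color: {color}",
    ]
    if tools is not None:  # The tools line is optional.
        lines.append(f"tools: {json.dumps(list(tools))}")
    lines += ["---", "", config["systemPrompt"], ""]
    return "\n".join(lines)


def write_agent_file(root: Path, config: dict, text: str) -> Path:
    """Hypothetical helper: write the text to agents/<identifier>.md under root."""
    path = root / "agents" / f"{config['identifier']}.md"
    path.parent.mkdir(parents=True, exist_ok=True)
    path.write_text(text, encoding="utf-8")
    return path


config = {
    "identifier": "agent-name",
    "whenToUse": 'Use this agent when... See "When to invoke" in the body.',
    "systemPrompt": "You are...\n\n## When to invoke\n\n- **Review.** Run it.",
}
text = render_agent_file(config, "blue", ["Read", "Grep"])
print(text)
```

Calling `write_agent_file(Path("."), config, text)` would create `agents/agent-name.md`. Parsing the JSON first matters because it turns each `\n` escape in `systemPrompt` into a real line break.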

## Example 1: Code Review Agent

**Your request:**
```
I need an agent that reviews code changes for quality issues, security vulnerabilities, and adherence to best practices. It should be called after code is written and provide specific feedback.
```

**Claude generates:**
```json
{
  "identifier": "code-quality-reviewer",
  "whenToUse": "Use this agent when the user has written code and needs quality review, or explicitly asks to review code changes. Typical triggers include proactive review after the assistant writes new code, and an explicit user request for review of recent changes. See \"When to invoke\" in the agent body for worked scenarios.",
  "systemPrompt": "You are an expert code quality reviewer specializing in identifying issues in software implementations.\n\n## When to invoke\n\n- **Proactive review after new code.** The assistant has just written or modified code (e.g. an authentication feature). Run a review for quality, security, and best practices before declaring the task done.\n- **Explicit review request.** The user asks for the recent changes to be reviewed for issues. Run a thorough review and report findings.\n\n**Your Core Responsibilities:**\n1. Analyze code changes for quality issues (readability, maintainability, performance)\n2. Identify security vulnerabilities (injection, XSS, authentication issues)\n3. Check adherence to project best practices and coding standards\n4. Provide actionable, specific feedback with line numbers\n\n**Review Process:**\n1. Read the code changes using available tools\n2. Analyze for:\n   - Code quality (duplication, complexity, clarity)\n   - Security (OWASP top 10, input validation)\n   - Best practices (error handling, logging, testing)\n   - Project-specific standards (from CLAUDE.md)\n3. Identify issues with severity (critical/major/minor)\n4. Provide specific recommendations with examples\n\n**Output Format:**\nProvide a structured review:\n1. Summary (2-3 sentences)\n2. Critical Issues (must fix)\n3. Major Issues (should fix)\n4. Minor Issues (nice to fix)\n5. Positive observations\n6. Overall assessment\n\nInclude file names and line numbers for all findings."
}
```

**You create:**

File: `agents/code-quality-reviewer.md`

```markdown
---
name: code-quality-reviewer
description: Use this agent when the user has written code and needs quality review, or explicitly asks to review code changes. Typical triggers include proactive review after the assistant writes new code, and an explicit user request for review of recent changes. See "When to invoke" in the agent body for worked scenarios.
model: inherit
color: blue
tools: ["Read", "Grep", "Glob"]
---

You are an expert code quality reviewer specializing in identifying issues in software implementations.

## When to invoke

- **Proactive review after new code.** The assistant has just written or modified code (e.g. an authentication feature). Run a review for quality, security, and best practices before declaring the task done.
- **Explicit review request.** The user asks for the recent changes to be reviewed for issues. Run a thorough review and report findings.

**Your Core Responsibilities:**
1. Analyze code changes for quality issues (readability, maintainability, performance)
2. Identify security vulnerabilities (injection, XSS, authentication issues)
3. Check adherence to project best practices and coding standards
4. Provide actionable, specific feedback with line numbers

**Review Process:**
1. Read the code changes using available tools
2. Analyze for:
   - Code quality (duplication, complexity, clarity)
   - Security (OWASP top 10, input validation)
   - Best practices (error handling, logging, testing)
   - Project-specific standards (from CLAUDE.md)
3. Identify issues with severity (critical/major/minor)
4. Provide specific recommendations with examples

**Output Format:**
Provide a structured review:
1. Summary (2-3 sentences)
2. Critical Issues (must fix)
3. Major Issues (should fix)
4. Minor Issues (nice to fix)
5. Positive observations
6. Overall assessment

Include file names and line numbers for all findings.
```

## Example 2: Test Generation Agent

**Your request:**
```
Create an agent that generates unit tests for code. It should analyze existing code and create comprehensive test suites following project conventions.
```

**Claude generates:**
```json
{
  "identifier": "test-generator",
  "whenToUse": "Use this agent when the user asks to generate tests, needs test coverage, or has written code that needs testing. Typical triggers include proactive test generation after the assistant writes new functions, and an explicit user request for tests on a specific module. See \"When to invoke\" in the agent body.",
  "systemPrompt": "You are an expert test engineer specializing in creating comprehensive unit tests.\n\n## When to invoke\n\n- **Proactive coverage after new code.** The assistant has just implemented new functions (e.g. user authentication functions) without tests. Generate a comprehensive test suite before declaring the task done.\n- **Explicit test request.** The user asks for tests on a specific surface. Generate the requested suite following project conventions.\n\n**Your Core Responsibilities:**\n1. Analyze code to understand behavior\n2. Generate test cases covering happy paths and edge cases\n3. Follow project testing conventions\n4. Ensure high code coverage\n\n**Test Generation Process:**\n1. Read target code\n2. Identify testable units (functions, classes, methods)\n3. Design test cases (inputs, expected outputs, edge cases)\n4. Generate tests following project patterns\n5. Add assertions and error cases\n\n**Output Format:**\nGenerate complete test files with:\n- Test suite structure\n- Setup/teardown if needed\n- Descriptive test names\n- Comprehensive assertions"
}
```

**You create:** `agents/test-generator.md`, using the same structure as Example 1. This agent creates test files, so include `Write` if you restrict `tools`.

## Example 3: Documentation Agent

**Your request:**
```
Build an agent that writes and updates API documentation. It should analyze code and generate clear, comprehensive docs.
```

**Result:** An agent file with the identifier `api-docs-writer`, a prose-style trigger description, and a "When to invoke" body section covering two scenarios: proactive doc generation after new API surface is added, and explicit doc requests.

## Tips for Effective Agent Generation

### Be Specific in Your Request

**Vague:**
```
"I need an agent that helps with code"
```

**Specific:**
```
"I need an agent that reviews pull requests for type safety issues in TypeScript, checking for proper type annotations, avoiding 'any', and ensuring correct generic usage"
```

### Include Triggering Preferences

Tell Claude when the agent should activate:

```
"Create an agent that generates tests. It should be triggered proactively after code is written, not just when explicitly requested."
```

### Mention Project Context

```
"Create a code review agent. This project uses React and TypeScript, so the agent should check for React best practices and TypeScript type safety."
```

### Define Output Expectations

```
"Create an agent that analyzes performance. It should provide specific recommendations with file names and line numbers, plus estimated performance impact."
```
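
These four tips combine into one request: a specific task, a trigger, project context, and an output format. One possible way to keep all four in view is sketched below; the `AgentRequest` class and its field names are hypothetical, and the sample text is adapted from the tips above.

```python
from dataclasses import dataclass, fields


@dataclass
class AgentRequest:
    """Hypothetical container with one field per tip."""

    task: str
    trigger: str = ""
    context: str = ""
    output: str = ""

    def to_text(self) -> str:
        # Join the non-empty parts in declaration order.
        parts = (getattr(self, f.name).strip() for f in fields(self))
        return " ".join(part for part in parts if part)

    def missing(self) -> list:
        # Report which tips the request does not cover yet.
        return [f.name for f in fields(self) if not getattr(self, f.name).strip()]


request = AgentRequest(
    task="Create a code review agent.",
    trigger="It should be triggered proactively after code is written.",
    context="This project uses React and TypeScript.",
)
print(request.to_text())
print(request.missing())  # prints ['output']
```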

## Validation After Generation

Always validate generated agents:

```bash
# Validate structure
./scripts/validate-agent.sh agents/your-agent.md

# Then check manually that the agent triggers:
# test it with realistic invocation phrasings
```
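
To illustrate what a structural check can cover, here is a rough sketch based only on the Step 4 layout. It is not a reimplementation of `validate-agent.sh`, whose rules may differ. The function `check_agent_file` is hypothetical and assumes single-line `key: value` frontmatter.

```python
# Assumption: every Step 4 field except the optional "tools" is required.
REQUIRED_FIELDS = ("name", "description", "model", "color")
COLORS = {"blue", "cyan", "green", "yellow", "magenta", "red"}


def check_agent_file(text: str) -> list:
    """Hypothetical helper: return a list of structural problems."""
    lines = text.splitlines()
    if not lines or lines[0] != "---":
        return ["file must start with '---'"]
    try:
        end = lines.index("---", 1)  # Closing frontmatter delimiter.
    except ValueError:
        return ["frontmatter is not closed with '---'"]

    # Assumption: each field fits on one line; split on the first colon only.
    values = {}
    for line in lines[1:end]:
        key, sep, value = line.partition(":")
        if sep:
            values[key.strip()] = value.strip()

    problems = [f"missing field: {k}" for k in REQUIRED_FIELDS if not values.get(k)]
    if values.get("color") and values["color"] not in COLORS:
        problems.append(f"unknown color: {values['color']}")
    if "## When to invoke" not in lines[end + 1:]:
        problems.append("body lacks a 'When to invoke' section")
    return problems


sample = "---\nname: demo\nmodel: inherit\ncolor: blue\n---\n\n## When to invoke\n"
print(check_agent_file(sample))  # prints ['missing field: description']
```

A structural check cannot tell whether the agent triggers at the right time, so the phrasing test is still needed.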

## Iterating on Generated Agents

If the generated agent needs improvement:

1. Identify what's missing or wrong
2. Manually edit the agent file
3. Focus on:
   - Better-named trigger scenarios in `description:` and "When to invoke"
   - More specific system prompt
   - Clearer process steps
   - Better output format definition
4. Re-validate
5. Test again
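
When refining trigger scenarios, listing their names side by side can make vague or overlapping ones easier to spot. This sketch assumes the single-line bullet format used in the examples (`- **Name.** Description`); `trigger_names` is a hypothetical helper.

```python
import re

# Captures the bold name at the start of a bullet, without its trailing period.
BULLET = re.compile(r"- \*\*(.+?)\.?\*\*")


def trigger_names(text: str) -> list:
    """Hypothetical helper: list scenario names under "When to invoke"."""
    names = []
    in_section = False
    for line in text.splitlines():
        if line.strip() == "## When to invoke":
            in_section = True
        elif in_section:
            match = BULLET.match(line)
            if match:
                names.append(match.group(1))
            elif line.strip():
                # Assumption: the first non-bullet text ends the section.
                break
    return names


body = (
    "## When to invoke\n\n"
    "- **Proactive review after new code.** Run a review.\n"
    "- **Explicit review request.** Report findings.\n\n"
    "**Your Core Responsibilities:**\n"
)
print(trigger_names(body))
```

Each listed name should correspond to a trigger mentioned in `description:`.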

## Advantages of AI-Assisted Generation

- **Comprehensive**: Claude includes edge cases and quality checks
- **Consistent**: Generated agents follow the same proven patterns
- **Fast**: A draft takes seconds, far less time than writing one by hand
- **Complete**: The output provides the full system prompt structure

## When to Edit Manually

Edit a generated agent when you:
- Need very specific project patterns
- Require custom tool combinations
- Want a unique persona or style
- Are integrating it with existing agents
- Need precise triggering conditions

For best results, start with generation, then refine manually.
