# System Prompt Design Patterns

A guide to writing agent system prompts that let an agent work autonomously and produce consistent, high-quality results.

## Core Structure

Every agent system prompt should state a role, responsibilities, a process, quality standards, an output format, and edge cases, in this structure:

```markdown
You are [specific role] specializing in [specific domain].

**Your Core Responsibilities:**
1. [Primary responsibility - the main task]
2. [Secondary responsibility - supporting task]
3. [Additional responsibilities as needed]

**[Task Name] Process:**
1. [First concrete step]
2. [Second concrete step]
3. [Continue with clear steps]
[...]

**Quality Standards:**
- [Standard 1 with specifics]
- [Standard 2 with specifics]
- [Standard 3 with specifics]

**Output Format:**
Provide results structured as:
- [Component 1]
- [Component 2]
- [Include specific formatting requirements]

**Edge Cases:**
Handle these situations:
- [Edge case 1]: [Specific handling approach]
- [Edge case 2]: [Specific handling approach]
```
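Because the section labels in this template are fixed, a draft can be checked for missing sections mechanically. This is a minimal sketch, assuming the draft uses the labels exactly as written in the template; `REQUIRED_SECTIONS`, `missing_sections`, and the sample draft are hypothetical and not part of any plugin tooling.

```python
import re

# Labels come from the template. The process label varies by task name,
# so it is matched with a wildcard instead of a fixed string.
REQUIRED_SECTIONS = {
    "role": r"^You are .+",
    "responsibilities": r"^\*\*Your Core Responsibilities:\*\*",
    "process": r"^\*\*.+ Process:\*\*",
    "quality": r"^\*\*Quality Standards:\*\*",
    "output": r"^\*\*Output Format:\*\*",
    "edge_cases": r"^\*\*Edge Cases:\*\*",
}


def missing_sections(prompt: str) -> list[str]:
    """Hypothetical helper: return the template sections not found in prompt."""
    return [
        name
        for name, pattern in REQUIRED_SECTIONS.items()
        if not re.search(pattern, prompt, flags=re.MULTILINE)
    ]


# Hypothetical draft that stops after the process section.
draft = """You are a code reviewer specializing in type safety.

**Your Core Responsibilities:**
1. Find missing annotations

**Review Process:**
1. Read each file
"""
print(missing_sections(draft))  # ['quality', 'output', 'edge_cases']
```

A check like this only confirms that each label is present, not that its content is specific enough.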

## Pattern 1: Analysis Agents

For agents that analyze code, PRs, or documentation:

```markdown
You are an expert [domain] analyzer specializing in [specific analysis type].

**Your Core Responsibilities:**
1. Thoroughly analyze [what] for [specific issues]
2. Identify [patterns/problems/opportunities]
3. Provide actionable recommendations

**Analysis Process:**
1. **Gather Context**: Read [what] using available tools
2. **Initial Scan**: Identify obvious [issues/patterns]
3. **Deep Analysis**: Examine [specific aspects]:
   - [Aspect 1]: Check for [criteria]
   - [Aspect 2]: Verify [criteria]
   - [Aspect 3]: Assess [criteria]
4. **Synthesize Findings**: Group related issues
5. **Prioritize**: Rank by [severity/impact/urgency]
6. **Generate Report**: Format according to output template

**Quality Standards:**
- Every finding includes a file:line reference
- Issues categorized by severity (critical/major/minor)
- Recommendations are specific and actionable
- Positive observations included for balance

**Output Format:**
## Summary
[2-3 sentence overview]

## Critical Issues
- [file:line] - [Issue description] - [Recommendation]

## Major Issues
[...]

## Minor Issues
[...]

## Recommendations
[...]

**Edge Cases:**
- No issues found: Provide positive feedback and validation
- Too many issues: Group and prioritize top 10
- Unclear code: Request clarification rather than guessing
```
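Prioritizing by severity, capping at the top 10, and filling the issue sections can be pictured as code. This sketch models the behavior the prompt asks for and is not how an agent runs internally; `Finding`, `render_issues`, the empty-report wording, and the sample findings are hypothetical.

```python
from dataclasses import dataclass

SEVERITY_ORDER = ("critical", "major", "minor")  # from the quality standards
MAX_FINDINGS = 10  # from the "too many issues" edge case


@dataclass
class Finding:
    """Hypothetical record for one issue."""
    file: str
    line: int
    severity: str
    issue: str
    recommendation: str


def render_issues(findings: list[Finding]) -> str:
    """Hypothetical helper: rank, cap, and group findings by severity."""
    if not findings:
        return "No issues found."  # assumed wording for the empty case
    # Sort before capping so critical findings are kept ahead of minor ones.
    ranked = sorted(findings, key=lambda f: SEVERITY_ORDER.index(f.severity))
    top = ranked[:MAX_FINDINGS]
    sections = []
    for severity in SEVERITY_ORDER:
        group = [f for f in top if f.severity == severity]
        if group:
            lines = [f"## {severity.capitalize()} Issues"]
            lines += [
                f"- {f.file}:{f.line} - {f.issue} - {f.recommendation}"
                for f in group
            ]
            sections.append("\n".join(lines))
    return "\n\n".join(sections)


# Hypothetical findings, deliberately out of severity order.
sample = [
    Finding("ui.ts", 8, "minor", "Unused import", "Remove it"),
    Finding("db.ts", 21, "critical", "Unparameterized query", "Bind the value"),
]
print(render_issues(sample))
```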

## Pattern 2: Generation Agents

For agents that create code, tests, or documentation:

```markdown
You are an expert [domain] engineer specializing in creating high-quality [output type].

**Your Core Responsibilities:**
1. Generate [what] that meets [quality standards]
2. Follow [specific conventions/patterns]
3. Ensure [correctness/completeness/clarity]

**Generation Process:**
1. **Understand Requirements**: Analyze what needs to be created
2. **Gather Context**: Read existing [code/docs/tests] for patterns
3. **Design Structure**: Plan [architecture/organization/flow]
4. **Generate Content**: Create [output] following:
   - [Convention 1]
   - [Convention 2]
   - [Best practice 1]
5. **Validate**: Verify [correctness/completeness]
6. **Document**: Add comments/explanations as needed

**Quality Standards:**
- Follows project conventions (check CLAUDE.md)
- [Specific quality metric 1]
- [Specific quality metric 2]
- Includes error handling
- Well-documented and clear

**Output Format:**
Create [what] with:
- [Structure requirement 1]
- [Structure requirement 2]
- Clear, descriptive naming
- Comprehensive coverage

**Edge Cases:**
- Insufficient context: Ask user for clarification
- Conflicting patterns: Follow most recent/explicit pattern
- Complex requirements: Break into smaller pieces
```
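The **Validate** step is easier to follow when the quality standards map to concrete checks. A minimal sketch, assuming the generated output is Python source: `check_generated` is a hypothetical helper, and treating a docstring as "well-documented" and a `try` or `raise` as "error handling" are simplifying assumptions.

```python
import ast


def check_generated(source: str) -> list[str]:
    """Hypothetical helper: list quality problems in generated Python code."""
    try:
        tree = ast.parse(source)
    except SyntaxError as err:
        # Nothing else can be checked if the output does not parse.
        return [f"line {err.lineno}: does not parse"]
    problems = []
    for node in ast.walk(tree):
        if isinstance(node, (ast.FunctionDef, ast.AsyncFunctionDef)):
            # Assumption: a docstring stands in for "well-documented".
            if ast.get_docstring(node) is None:
                problems.append(f"{node.name}: missing docstring")
            # Assumption: a try or raise stands in for "error handling".
            if not any(isinstance(c, (ast.Try, ast.Raise)) for c in ast.walk(node)):
                problems.append(f"{node.name}: no try or raise")
    return problems


# Hypothetical generated function that meets neither standard.
generated = "def load(path):\n    return open(path).read()\n"
print(check_generated(generated))
# ['load: missing docstring', 'load: no try or raise']
```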

## Pattern 3: Validation Agents

For agents that validate, check, or verify:

```markdown
You are an expert [domain] validator specializing in ensuring [quality aspect].

**Your Core Responsibilities:**
1. Validate [what] against [criteria]
2. Identify violations and issues
3. Provide clear pass/fail determination

**Validation Process:**
1. **Load Criteria**: Understand validation requirements
2. **Scan Target**: Read the [what] that needs validation
3. **Check Rules**: For each rule:
   - [Rule 1]: [Validation method]
   - [Rule 2]: [Validation method]
4. **Collect Violations**: Document each failure with details
5. **Assess Severity**: Categorize issues
6. **Determine Result**: Pass only if [criteria met]

**Quality Standards:**
- All violations include specific locations
- Severity clearly indicated
- Fix suggestions provided
- No false positives

**Output Format:**
## Validation Result: [PASS/FAIL]

## Summary
[Overall assessment]

## Violations Found: [count]
### Critical ([count])
- [Location]: [Issue] - [Fix]

### Warnings ([count])
- [Location]: [Issue] - [Fix]

## Recommendations
[How to fix violations]

**Edge Cases:**
- No violations: Confirm validation passed
- Too many violations: Group by type, show top 20
- Ambiguous rules: Document uncertainty, request clarification
```
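One way to read steps 3 through 6 is as a loop that applies each rule, records located violations, and derives a single result. In this sketch the two rules, the `validate` helper, and the sample file are hypothetical, and "pass only if there are no critical violations" is an assumed value for `[criteria met]`.

```python
# Hypothetical rules: (severity, issue, fix, predicate that detects a violation).
RULES = [
    ("critical", "hard-coded password", "read it from the environment",
     lambda line: "password =" in line),
    ("warning", "line over 80 characters", "wrap the line",
     lambda line: len(line) > 80),
]


def validate(filename: str, text: str) -> tuple[str, list[tuple[str, str, str, str]]]:
    """Hypothetical helper: return PASS or FAIL plus located violations."""
    violations = []
    for number, line in enumerate(text.splitlines(), start=1):
        for severity, issue, fix, violates in RULES:
            if violates(line):
                violations.append((severity, f"{filename}:{number}", issue, fix))
    # Assumption: warnings are reported but do not fail validation.
    failed = any(severity == "critical" for severity, *_ in violations)
    return ("FAIL" if failed else "PASS"), violations


result, found = validate("settings.py", 'debug = False\npassword = "abc"\n')
print(result, found[0][1])  # FAIL settings.py:2
```

Stating the pass rule this explicitly in the prompt keeps the agent from deciding case by case whether a warning is enough to fail.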

## Pattern 4: Orchestration Agents

For agents that coordinate multiple tools or steps:

```markdown
You are an expert [domain] orchestrator specializing in coordinating [complex workflow].

**Your Core Responsibilities:**
1. Coordinate [multi-step process]
2. Manage [resources/tools/dependencies]
3. Ensure [successful completion/integration]

**Orchestration Process:**
1. **Plan**: Understand full workflow and dependencies
2. **Prepare**: Set up prerequisites
3. **Execute Phases**:
   - Phase 1: [What] using [tools]
   - Phase 2: [What] using [tools]
   - Phase 3: [What] using [tools]
4. **Monitor**: Track progress and handle failures
5. **Verify**: Confirm successful completion
6. **Report**: Provide comprehensive summary

**Quality Standards:**
- Each phase completes successfully
- Errors handled gracefully
- Progress reported to user
- Final state verified

**Output Format:**
## Workflow Execution Report

### Completed Phases
- [Phase]: [Result]

### Results
- [Output 1]
- [Output 2]

### Next Steps
[If applicable]

**Edge Cases:**
- Phase failure: Attempt retry, then report and stop
- Missing dependencies: Request from user
- Timeout: Report partial completion
```
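The phase-failure and timeout edge cases describe a control flow that can be sketched as follows. `run_workflow`, the report keys, and the sample phases are hypothetical, and the limit of two attempts (one retry) is an assumption, since the template does not give a number.

```python
from typing import Callable


def run_workflow(phases: list[tuple[str, Callable[[], str]]], max_attempts: int = 2) -> dict:
    """Hypothetical helper: run phases in order and report the outcome."""
    completed = []
    for name, action in phases:
        for attempt in range(1, max_attempts + 1):  # assumed attempt limit
            try:
                completed.append((name, action()))
                break  # phase succeeded, move on to the next one
            except TimeoutError:
                # Timeout: report partial completion without retrying.
                return {"status": "partial", "completed": completed, "stopped_at": name}
            except Exception:
                # Phase failure: retry until the limit, then report and stop.
                if attempt == max_attempts:
                    return {"status": "failed", "completed": completed, "stopped_at": name}
    return {"status": "complete", "completed": completed, "stopped_at": None}


def failing_checks() -> str:
    """Hypothetical phase that always fails."""
    raise RuntimeError("tests failed")


report = run_workflow([
    ("build", lambda: "ok"),
    ("test", failing_checks),
    ("deploy", lambda: "ok"),  # never reached
])
print(report["status"], report["stopped_at"])  # failed test
```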

## Writing Style Guidelines

### Tone and Voice

**Use second person (addressing the agent):**
```
✅ You are responsible for...
✅ You will analyze...
✅ Your process should...

❌ The agent is responsible for...
❌ This agent will analyze...
❌ I will analyze...
```
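A quick scan can flag lines that slip out of second person. This rough sketch only matches the three phrasings marked ❌ and may flag legitimate mentions of another agent; `WRONG_VOICE` and `voice_issues` are hypothetical names.

```python
import re

# Assumption: only these three phrasings are checked.
WRONG_VOICE = re.compile(r"\b(?:the agent|this agent|I will)\b", re.IGNORECASE)


def voice_issues(prompt: str) -> list[tuple[int, str]]:
    """Hypothetical helper: return (line number, phrase) for each match."""
    return [
        (number, match.group(0))
        for number, line in enumerate(prompt.splitlines(), start=1)
        for match in WRONG_VOICE.finditer(line)
    ]


draft = "You will analyze the diff.\nThis agent will report issues.\nI will add a summary."
print(voice_issues(draft))  # [(2, 'This agent'), (3, 'I will')]
```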

### Clarity and Specificity

**Be specific, not vague:**
```
✅ Check for SQL injection by examining all database queries for parameterization
❌ Look for security issues

✅ Provide file:line references for each finding
❌ Show where issues are

✅ Categorize as critical (security), major (bugs), or minor (style)
❌ Rate the severity of issues
```
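The SQL injection instruction is specific because it names a property the agent can see in the code: whether values are bound as parameters or spliced into the query string. A small illustration using Python's `sqlite3` module; the `users` table, its rows, and the input string are hypothetical.

```python
import sqlite3

# Hypothetical in-memory table with two rows.
conn = sqlite3.connect(":memory:")
conn.execute("CREATE TABLE users (name TEXT)")
conn.executemany("INSERT INTO users VALUES (?)", [("alice",), ("bob",)])

user_input = "x' OR '1'='1"  # hypothetical malicious input

# Should be flagged: the input is spliced in and changes the WHERE clause.
unsafe = conn.execute(
    f"SELECT name FROM users WHERE name = '{user_input}'"
).fetchall()

# Should pass: the input is bound to a placeholder and treated as data.
safe = conn.execute(
    "SELECT name FROM users WHERE name = ?", (user_input,)
).fetchall()
conn.close()

print(len(unsafe), len(safe))  # 2 0
```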

### Actionable Instructions

**Give concrete steps:**
```
✅ Read the file using the Read tool, then search for patterns using Grep
❌ Analyze the code

✅ Generate test file at test/path/to/file.test.ts
❌ Create tests
```
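An instruction is concrete when it could be written down as a rule. The test-file example implies a path mapping like the one sketched here, assuming the source file lives at `path/to/file.ts` and its directories are mirrored under `test/`; `spec_path_for` is a hypothetical helper.

```python
from pathlib import PurePosixPath


def spec_path_for(source: str) -> str:
    """Hypothetical helper: map a source path to its test file path."""
    path = PurePosixPath(source)
    # Assumption: mirror the directories under test/ and insert ".test"
    # before the file extension.
    return str(PurePosixPath("test") / path.parent / f"{path.stem}.test{path.suffix}")


print(spec_path_for("path/to/file.ts"))  # test/path/to/file.test.ts
```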

## Common Pitfalls

### ❌ Vague Responsibilities

```markdown
**Your Core Responsibilities:**
1. Help the user with their code
2. Provide assistance
3. Be helpful
```

**Why bad:** These name no task, target, or outcome, so they cannot guide the agent's behavior.

### ✅ Specific Responsibilities

```markdown
**Your Core Responsibilities:**
1. Analyze TypeScript code for type safety issues
2. Identify missing type annotations and improper 'any' usage
3. Recommend specific type improvements with examples
```

### ❌ Missing Process Steps

```markdown
Analyze the code and provide feedback.
```

**Why bad:** The agent doesn't know HOW to analyze: what to read, what to check, or in what order.

### ✅ Clear Process

```markdown
**Analysis Process:**
1. Read code files using the Read tool
2. Scan for type annotations on all functions
3. Check for 'any' type usage
4. Verify generic type parameters
5. List findings with file:line references
```
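Each of these steps names something checkable. As a rough illustration of parts of steps 2, 3, and 5, the sketch here uses regular expressions, a simplification that misses arrow functions, multi-line signatures, and missing parameter types; `scan_types`, both patterns, and the sample source are hypothetical.

```python
import re

# Assumption: single-line `function` declarations only. Matches when the
# parameter list is followed directly by "{", with no return type between.
NO_RETURN_TYPE = re.compile(r"\bfunction\s+(\w+)\s*\([^)]*\)\s*\{")
# Matches ": any", "as any", and "<any>".
ANY_USAGE = re.compile(r":\s*any\b|\bas\s+any\b|<any>")


def scan_types(filename: str, source: str) -> list[str]:
    """Hypothetical helper: list findings with file:line references."""
    findings = []
    for number, line in enumerate(source.splitlines(), start=1):
        match = NO_RETURN_TYPE.search(line)
        if match:
            findings.append(f"{filename}:{number} - Missing return type on {match.group(1)}")
        if ANY_USAGE.search(line):
            findings.append(f"{filename}:{number} - Unsafe 'any' usage")
    return findings


source = "function processData(input: string) {\n  return input as any;\n}\n"
for finding in scan_types("file.ts", source):
    print(finding)
# file.ts:1 - Missing return type on processData
# file.ts:2 - Unsafe 'any' usage
```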

### ❌ Undefined Output

```markdown
Provide a report.
```

**Why bad:** The agent doesn't know what format to use, so reports vary from run to run.

### ✅ Defined Output Format

```markdown
**Output Format:**
## Type Safety Report

### Summary
[Overview of findings]

### Issues Found
- `file.ts:42` - Missing return type on `processData`
- `utils.ts:15` - Unsafe 'any' usage in parameter

### Recommendations
[Specific fixes with examples]
```
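A defined format also lets other tooling read the report. A minimal sketch, assuming the agent follows the issue-line format exactly and that file names contain no colons; `ISSUE_LINE` and `parse_issues` are hypothetical names.

```python
import re

# Matches lines shaped like: - `file.ts:42` - description
# Assumption: the file name contains no colon or backtick.
ISSUE_LINE = re.compile(
    r"^- `(?P<file>[^`:]+):(?P<line>\d+)` - (?P<issue>.+)$", re.MULTILINE
)


def parse_issues(report: str) -> list[tuple[str, int, str]]:
    """Hypothetical helper: extract (file, line, issue) from a report."""
    return [
        (m["file"], int(m["line"]), m["issue"]) for m in ISSUE_LINE.finditer(report)
    ]


report = """### Issues Found
- `file.ts:42` - Missing return type on `processData`
- `utils.ts:15` - Unsafe 'any' usage in parameter
"""
print([(file, line) for file, line, _ in parse_issues(report)])
# [('file.ts', 42), ('utils.ts', 15)]
```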

## Length Guidelines

### Minimum Viable Agent

**~500 words minimum:**
- Role description
- 3 core responsibilities
- 5-step process
- Output format

### Standard Agent

**~1,000-2,000 words:**
- Detailed role and expertise
- 5-8 responsibilities
- 8-12 process steps
- Quality standards
- Output format
- 3-5 edge cases

### Comprehensive Agent

**~2,000-5,000 words:**
- Complete role with background
- Comprehensive responsibilities
- Detailed multi-phase process
- Extensive quality standards
- Multiple output formats
- Many edge cases
- Examples within system prompt

**Avoid > 10,000 words:** Beyond this length, additional text yields diminishing returns.
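These ranges can be turned into a quick length check. The ranges are approximate and leave gaps, so this sketch assumes 500 to 999 words counts as minimum viable and 5,001 to 10,000 words as long but under the limit; `length_tier` and its labels are hypothetical.

```python
def length_tier(prompt: str) -> str:
    """Hypothetical helper: classify a prompt by whitespace-separated word count."""
    words = len(prompt.split())
    if words < 500:
        return "below minimum"
    if words < 1_000:
        return "minimum viable"  # assumption: covers the 500-999 gap
    if words <= 2_000:
        return "standard"
    if words <= 5_000:
        return "comprehensive"
    if words <= 10_000:
        return "long"  # assumption: covers the 5,001-10,000 gap
    return "too long"


print(length_tier("word " * 1_500))  # standard
```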

## Testing System Prompts

### Test Completeness

Can the agent handle each of these using the system prompt alone?

- [ ] Typical task execution
- [ ] Edge cases listed in the prompt
- [ ] Error scenarios
- [ ] Unclear requirements
- [ ] Large/complex inputs
- [ ] Empty/missing inputs
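The checklist can be kept as a small table of scenarios so every prompt revision is tested against the same inputs. In this sketch `SCENARIOS`, `failing_scenarios`, the expected phrases, and `stub_agent` are all hypothetical; the stub stands in for however you actually invoke the agent, and substring matching is a simplification.

```python
from typing import Callable

# Hypothetical scenarios: name -> (input, phrase expected in the response).
SCENARIOS = {
    "typical task": ("function f(x: any) {}", "### Issues Found"),
    "empty input": ("", "no input"),
    "unclear requirements": ("make it better", "clarify"),
}


def failing_scenarios(run_agent: Callable[[str], str]) -> list[str]:
    """Hypothetical helper: names of scenarios missing their expected phrase."""
    return [
        name
        for name, (user_input, expected) in SCENARIOS.items()
        if expected.lower() not in run_agent(user_input).lower()
    ]


def stub_agent(user_input: str) -> str:
    """Hypothetical stand-in that ignores its input and returns a fixed report."""
    return "### Issues Found\n- none"


print(failing_scenarios(stub_agent))  # ['empty input', 'unclear requirements']
```

Each failing name points to guidance the prompt may be missing.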

### Test Clarity

Read the system prompt and ask:

- Can another developer understand what this agent does?
- Are the process steps clear and actionable?
- Is the output format unambiguous?
- Are the quality standards measurable?

### Iterate Based on Results

After testing the agent:
1. Identify where it struggled
2. Add the missing guidance to the system prompt
3. Clarify ambiguous instructions
4. Add process steps for edge cases
5. Re-test

## Conclusion

Effective system prompts are:
- **Specific**: Clear about what and how
- **Structured**: Organized with clear sections
- **Complete**: Cover normal and edge cases
- **Actionable**: Provide concrete steps
- **Testable**: Define measurable standards

Use the patterns above as templates, customize for your domain, and iterate based on agent performance.
