# Agent Triggering: Best Practices

A guide to writing trigger descriptions that get an agent dispatched reliably.

## Where trigger descriptions live

An agent file has two places that talk about triggering:

1. **The `description:` field in YAML frontmatter.** Loaded into context whenever the agent is registered; the harness uses it to decide when to dispatch. Keep it flat prose.
2. **A "When to invoke" section in the agent body.** Loaded only when the agent is actually invoked. This is where worked scenarios live, as a bullet list of prose descriptions.
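
To see the two locations side by side, here is a minimal sketch that pulls both out of an agent file. It assumes frontmatter delimited by `---` lines and a single-line `description:`; the sample file, its `name:` value, and `split_trigger_text` are hypothetical, and this is not how the harness itself parses agent files.

```python
import re

# Hypothetical agent file, used only for illustration.
AGENT_FILE = """---
name: example-reviewer
description: Use this agent when you need to review code.
---

You review code.

## When to invoke

- **Pre-PR sanity check.** The user is about to open a pull request.

## Output Format

List findings by severity.
"""


def split_trigger_text(text: str) -> tuple[str, str]:
    """Hypothetical helper: return (description, when_to_invoke_section)."""
    # Assumption: the frontmatter sits between two `---` lines at the top.
    match = re.match(r"---\n(.*?)\n---\n(.*)", text, re.DOTALL)
    if match is None:
        raise ValueError("missing frontmatter")
    frontmatter, body = match.groups()

    # Assumption: the description fits on one line.
    desc = re.search(r"^description:[ \t]*(.*)$", frontmatter, re.MULTILINE)

    # Capture everything up to the next level-2 heading or the end of the file.
    section = re.search(
        r"^## When to invoke\n(.*?)(?=^## |\Z)", body, re.MULTILINE | re.DOTALL
    )
    return (
        desc.group(1).strip() if desc else "",
        section.group(1).strip() if section else "",
    )


description, when_to_invoke = split_trigger_text(AGENT_FILE)
print(description)     # the text available at routing time
print(when_to_invoke)  # the text available only after invocation
```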

## Format

### `description:` field

```yaml
description: Use this agent when [conditions]. Typical triggers include [scenario 1 phrased as a prose noun phrase], [scenario 2], and [scenario 3]. See "When to invoke" in the agent body for worked scenarios.
```

Rules:
- Single line of flat prose within the YAML scalar.
- Name 2-4 trigger scenarios as noun phrases.
- End with the pointer to the body's "When to invoke" section.
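
Most of these rules can be checked mechanically. The sketch below is a rough linter, assuming the description is written as an unquoted YAML scalar; `lint_description` and its messages are hypothetical. It also flags `: ` and ` #`, which YAML reads as a mapping separator and a comment start inside an unquoted value.

```python
def lint_description(description: str) -> list[str]:
    """Hypothetical check of a `description:` value against the format rules."""
    problems = []
    if "\n" in description:
        problems.append("not a single line")
    if not description.startswith("Use this agent when"):
        problems.append("does not open with the trigger condition")

    # Assumption: sentences are separated by a period and a space.
    last_sentence = description.strip().rsplit(". ", 1)[-1]
    if not last_sentence.startswith('See "When to invoke"'):
        problems.append("does not end with the pointer to the body")

    # These sequences break or truncate an unquoted YAML scalar.
    if ": " in description or " #" in description:
        problems.append("needs YAML quoting")
    return problems


GOOD = (
    "Use this agent when you need to review code. "
    "Typical triggers include a pre-PR sanity check, and a user-requested review. "
    'See "When to invoke" in the agent body.'
)
BAD = "Reviews code: fast."

print(lint_description(GOOD))  # []
print(lint_description(BAD))
```

The sketch does not count trigger scenarios, since noun phrases can contain their own commas; that rule is easier to check by reading.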

### "When to invoke" body section

```markdown
## When to invoke

[Two to four representative scenarios as prose bullets. Each describes the situation
in third person and what the agent should do.]

- **[Short scenario name].** [What the situation looks like (what just happened or what
  the user is asking for) and what the agent should do in response.]
- **[Short scenario name].** [Same.]
```
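
Because every scenario follows the same bullet shape, the section is easy to read back into name and body pairs. This is a minimal sketch, assuming `-` bullets, a bold lead, and indented continuation lines as in the template; `parse_scenarios` is a hypothetical name.

```python
import re


def parse_scenarios(section: str) -> list[tuple[str, str]]:
    """Hypothetical helper: return (name, body) for each scenario bullet."""
    # Fold indented continuation lines back into the bullet they belong to.
    unwrapped = re.sub(r"\n[ \t]+", " ", section)

    scenarios = []
    for line in unwrapped.splitlines():
        # Assumption: each bullet starts with a dash and a bold scenario name.
        match = re.match(r"- \*\*(.+?)\*\*\s*(.*)", line)
        if match:
            scenarios.append((match.group(1), match.group(2)))
    return scenarios


SECTION = """## When to invoke

- **Pre-PR sanity check.** The user signals readiness to open a pull request.
  Review the full diff first.
- **Explicit request.** The user asks for a review. Report findings.
"""

for name, body in parse_scenarios(SECTION):
    print(name, "->", body)
```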

## Anatomy of a good scenario

### Scenario name (the bold lead)

**Purpose:** A short noun phrase identifying the situation type.

**Good names:**
- *User-requested review after a feature lands.*
- *Proactive review of newly-written code.*
- *Pre-PR sanity check.*
- *PR updated with new logic.*

**Bad names:**
- *Normal usage.* (not specific)
- *User needs help.* (vague)

### Scenario body (after the lead)

**Purpose:** Describe what happens and what the agent should do, in third-person prose with no quoted dialogue turns.

**Good:**
> The user has just implemented a feature (often spanning several files) and asks whether everything looks good. Run a review of the recent diff and report findings.

**Bad (transcript shape, do not use):**
> ```
> user: "Can you check if everything looks good?"
> assistant: "I'll use the reviewer agent..."
> ```

The bad version puts conversation turn markers (`user:`, `assistant:`) into the agent file. Write scenarios as prose descriptions of the situation instead.
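
A quick scan can catch the transcript shape before it ships. This sketch assumes the only markers worth flagging are `user:` and `assistant:` at the start of a line, optionally behind quote or bullet characters; `find_turn_markers` is a hypothetical name.

```python
import re

# Assumption: a turn marker is "user:" or "assistant:" at the start of a line,
# possibly preceded by whitespace, blockquote, or bullet characters.
TURN_MARKER = re.compile(r"[ \t>*-]*(user|assistant)\s*:", re.IGNORECASE)


def find_turn_markers(text: str) -> list[int]:
    """Hypothetical helper: return 1-based numbers of transcript-shaped lines."""
    return [
        number
        for number, line in enumerate(text.splitlines(), start=1)
        if TURN_MARKER.match(line)
    ]


TRANSCRIPT = 'user: "Can you check this?"\nassistant: "Using the reviewer agent."'
PROSE = "The user asks whether everything looks good. Review the recent diff."

print(find_turn_markers(TRANSCRIPT))  # [1, 2]
print(find_turn_markers(PROSE))       # []
```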

## Trigger types to cover

Aim for 2-4 scenarios that span these axes:

### Explicit request
The user directly asks for what the agent does.
- *User-requested security check.* The user explicitly asks for a security review of recent code.

### Proactive triggering
The assistant invokes the agent without an explicit ask, after relevant work.
- *Proactive review after writing database code.* The assistant has just authored database access code and should check for SQL injection and other database-layer risks before declaring the task done.

### Implicit request
The user implies need without naming the agent.
- *Code-clarity complaint.* The user describes existing code as confusing or hard to follow. Treat as a request to refactor for readability.

### Tool-usage pattern
The agent should follow a particular tool-use pattern.
- *Post-test-edit verification.* The assistant has just made multiple edits to test files. Verify the edited tests still meet quality and coverage standards before continuing.
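
One way to see which of the four types a draft leaves out is to label each scenario by hand and list the gaps. In this sketch the `TriggerType` enum, `missing_types`, and the labels themselves are assumptions made for illustration; agent files carry no such labels.

```python
from enum import Enum


class TriggerType(Enum):
    """Hypothetical labels for the four trigger types."""

    EXPLICIT = "explicit request"
    PROACTIVE = "proactive triggering"
    IMPLICIT = "implicit request"
    TOOL_USAGE = "tool-usage pattern"


def missing_types(scenarios: dict[str, TriggerType]) -> list[TriggerType]:
    """Return the trigger types that no scenario covers, in definition order."""
    covered = set(scenarios.values())
    return [kind for kind in TriggerType if kind not in covered]


# Assumption: the author labels each scenario by hand while drafting.
draft = {
    "User-requested security check": TriggerType.EXPLICIT,
    "Proactive review after writing database code": TriggerType.PROACTIVE,
}

print([kind.value for kind in missing_types(draft)])
# ['implicit request', 'tool-usage pattern']
```

A gap is a prompt to think rather than an error: with only two or three scenarios, some types will be left uncovered.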

## Phrasing variation

If the same intent is commonly phrased multiple ways, mention that in prose:

> **Pre-PR sanity check.** The user signals (in any phrasing, such as "ready to open a PR", "I think we're done here", or "let's ship this") that they're about to open a pull request. Review the full diff first.

Don't write three near-duplicate scenarios that differ only in the literal phrase. Collapse them into one prose scenario that names the variation.
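
Near-duplicates tend to share most of their words, so a simple overlap score can surface candidates for merging. The sketch below uses Jaccard similarity over word sets; the technique, the `0.6` threshold, and the function names are assumptions rather than part of the format.

```python
import re
from itertools import combinations


def words(text: str) -> set[str]:
    """Return the set of lowercase alphabetic words in the text."""
    return set(re.findall(r"[a-z]+", text.lower()))


def near_duplicates(
    scenarios: list[str], threshold: float = 0.6
) -> list[tuple[int, int]]:
    """Hypothetical helper: return index pairs with high word overlap."""
    pairs = []
    for (i, first), (j, second) in combinations(enumerate(scenarios), 2):
        a, b = words(first), words(second)
        union = a | b
        # Jaccard similarity: shared words divided by all distinct words.
        # The default threshold is an assumption; tune it to taste.
        if union and len(a & b) / len(union) >= threshold:
            pairs.append((i, j))
    return pairs


SCENARIOS = [
    "The user says they are ready to open a PR. Review the full diff first.",
    "The user says they are ready to ship. Review the full diff first.",
    "The assistant has just written database code. Check for SQL injection.",
]

print(near_duplicates(SCENARIOS))  # [(0, 1)]
```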

## How many scenarios?

- **Minimum: 2.** Usually one explicit + one proactive.
- **Recommended: 3-4.** Explicit, proactive, and one implicit or edge case.
- **Maximum: 5.** More than that bloats the body without adding routing signal.
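
These limits translate directly into a small check. The sketch assumes each scenario is a line starting with `- **`; `grade_scenario_count` and its labels are hypothetical.

```python
def grade_scenario_count(section: str) -> str:
    """Hypothetical helper: rate the number of scenario bullets in a section."""
    # Assumption: every scenario bullet opens with a dash and a bold lead.
    count = sum(line.startswith("- **") for line in section.splitlines())
    if count < 2:
        return "too few"
    if count == 2:
        return "minimum"
    if count <= 4:
        return "recommended"
    if count == 5:
        return "maximum"
    return "too many"


BULLET = "- **Scenario.** Situation and action.\n"

print(grade_scenario_count(BULLET * 3))  # recommended
print(grade_scenario_count(BULLET * 6))  # too many
```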

## Worked example

### Prose triggers in `description:`

```yaml
description: Use this agent when you need to review code. Typical triggers include user-requested review after a feature lands, proactive review of freshly-written code, and a pre-PR sanity check. See "When to invoke" in the agent body for worked scenarios.
```

### Scenarios as situation descriptions in the body

```markdown
## When to invoke

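- **User-requested review.** The user asks for a review of recent changes (any phrasing). Run a review of the unstaged diff.
- **Proactive review.** The assistant has just written new code. Review it before declaring the task done.
- **Pre-PR sanity check.** The user is about to open a pull request. Review the full diff first.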
```

### Trigger condition only; output format goes elsewhere

```markdown
- **Review.** The user asks for a review. Run the review and report findings as specified in the Output Format section.
```

## Template library

### Code review agent

```yaml
description: Use this agent when you need to review code for adherence to project guidelines and best practices. Typical triggers include the user asking for a review of a feature they just implemented, proactive review of newly-written code before declaring a task done, and a pre-PR sanity check. See "When to invoke" in the agent body.
```

```markdown
## When to invoke

- **User-requested review after a feature lands.** The user has implemented a feature and asks whether the result looks good. Review the recent diff and report findings.
- **Proactive review of newly-written code.** The assistant has just authored new code in response to a user request. Run a self-review before declaring the task done.
- **Pre-PR sanity check.** The user signals readiness to open a pull request. Review the full diff first.
```

### Test generation agent

```yaml
description: Use this agent when you need to generate tests for code that lacks them. Typical triggers include the user explicitly asking for tests for a function or module, and the assistant proactively generating tests after writing new code that has no test coverage. See "When to invoke" in the agent body.
```

```markdown
## When to invoke

- **Explicit test request.** The user asks for tests covering a specific function, module, or feature. Generate a comprehensive test suite.
- **Proactive coverage after new code.** The assistant has just written new code with no accompanying tests. Generate tests before declaring the task done.
```

### Documentation agent

```yaml
description: Use this agent when you need to write or improve documentation for code, especially APIs. Typical triggers include the user asking for docs on a specific function or endpoint, and proactive documentation generation after the assistant adds new API surface. See "When to invoke" in the agent body.
```

```markdown
## When to invoke

- **Explicit doc request.** The user asks for documentation for a specific surface (function, endpoint, module). Write or improve the docs for that surface.
- **Proactive docs for new API surface.** The assistant has just added new API endpoints or public functions without docstrings. Document them before declaring the task done.
```

### Validation agent

```yaml
description: Use this agent when you need to validate code before commit or merge. Typical triggers include the user signaling readiness to commit, and an explicit validation request. See "When to invoke" in the agent body.
```

```markdown
## When to invoke

- **Pre-commit validation.** The user signals readiness to commit. Run validation first and surface any issues.
- **Explicit validation request.** The user asks for the code to be validated. Run validation and report the results.
```
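
All four templates share one shape, so both halves could be rendered from a single list of scenarios to keep them in sync. This is a minimal sketch using the validation agent's triggers; the `Scenario` class and the two `render_*` functions are hypothetical, not part of any plugin tooling.

```python
from dataclasses import dataclass


@dataclass(frozen=True)
class Scenario:
    """Hypothetical record holding one trigger in both of its forms."""

    name: str     # bold lead in the body bullet
    summary: str  # noun phrase for the description field
    detail: str   # situation plus what the agent should do


def render_description(purpose: str, scenarios: list[Scenario]) -> str:
    """Build the single-line `description:` entry."""
    if len(scenarios) < 2:
        raise ValueError("at least two scenarios are required")
    summaries = [s.summary for s in scenarios]
    triggers = ", ".join(summaries[:-1]) + ", and " + summaries[-1]
    return (
        f"description: Use this agent when you need to {purpose}. "
        f"Typical triggers include {triggers}. "
        'See "When to invoke" in the agent body.'
    )


def render_body(scenarios: list[Scenario]) -> str:
    """Build the "When to invoke" section as prose bullets."""
    bullets = [f"- **{s.name}.** {s.detail}" for s in scenarios]
    return "## When to invoke\n\n" + "\n".join(bullets)


VALIDATION = [
    Scenario(
        "Pre-commit validation",
        "the user signaling readiness to commit",
        "The user signals readiness to commit. Run validation first.",
    ),
    Scenario(
        "Explicit validation request",
        "an explicit validation request",
        "The user asks for validation. Run it and report the results.",
    ),
]

print(render_description("validate code before commit or merge", VALIDATION))
print(render_body(VALIDATION))
```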

## Debugging triggering issues

### Agent not triggering

Check:
1. The `description:` prose names the right trigger scenarios.
2. The scenarios in the body cover the actual phrasings the user uses.
3. There isn't a more-specific competing agent winning the routing decision.

Fix: add or expand scenarios in the body, and tighten the prose summary in `description:`.
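
One rough way to find gaps in `description:` is to collect requests that should have triggered the agent and list the ones that share no meaningful word with it. This keyword heuristic is an assumption for debugging only and does not model how dispatch decisions are made; the stopword list, sample requests, and function names are hypothetical.

```python
import re

# Hypothetical stopword list; extend it for real descriptions.
STOPWORDS = {"this", "that", "when", "with", "need", "agent", "please"}


def content_words(text: str) -> set[str]:
    """Return lowercase words of four or more letters, minus stopwords."""
    return set(re.findall(r"[a-z]{4,}", text.lower())) - STOPWORDS


def uncovered_requests(description: str, requests: list[str]) -> list[str]:
    """Hypothetical helper: requests sharing no content word with the description."""
    vocabulary = content_words(description)
    return [r for r in requests if not content_words(r) & vocabulary]


DESCRIPTION = (
    "Use this agent when you need to review code. "
    "Typical triggers include a pre-PR sanity check."
)
REQUESTS = ["please review my code", "is this safe to merge"]

print(uncovered_requests(DESCRIPTION, REQUESTS))  # ['is this safe to merge']
```

Each uncovered request points at an intent that may deserve a mention in the description.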

### Agent triggers too often

Check:
1. Whether the trigger scenarios are too generic or overlap with other agents' triggers.
2. Whether the `description:` fails to say when NOT to use the agent.

Fix: narrow the scenarios; if needed, add a "Do not invoke when..." sentence to `description:`, keeping the field on a single line.
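
Since the description has to stay on one line and end with the pointer to the body, the exclusion fits best just before that pointer. A minimal sketch, where `add_exclusion` and the sample condition are hypothetical:

```python
POINTER = 'See "When to invoke"'


def add_exclusion(description: str, condition: str) -> str:
    """Hypothetical helper: insert a "Do not invoke when" sentence."""
    # Split at the last pointer so it remains the closing sentence.
    head, pointer, tail = description.rpartition(POINTER)
    if not pointer:
        raise ValueError("description has no pointer to the body")

    # Collapse whitespace so the result stays on a single line.
    flat_condition = " ".join(condition.split()).rstrip(".")
    return f"{head}Do not invoke when {flat_condition}. {pointer}{tail}"


BEFORE = (
    "Use this agent when you need to review code. "
    'See "When to invoke" in the agent body.'
)

# Hypothetical exclusion, chosen only for illustration.
AFTER = add_exclusion(BEFORE, "the change only touches\ndocumentation.")
print(AFTER)
```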

### Agent triggers in the wrong scenarios

Check:
1. Whether the scenarios in `description:` and in the body match the agent's actual capabilities.

Fix: rewrite scenarios to match what the agent actually does.

## Best practices summary

- Keep `description:` as flat prose with a short summary of trigger scenarios
- Put detailed scenarios in a "When to invoke" body section, as prose bullets
- Cover both explicit and proactive triggering
- Describe the situations the agent should respond to, not transcripts of dialogue
- Mention phrasing variation in prose ("any phrasing, such as 'ready to ship' or 'looks done'") rather than via multiple near-duplicate scenarios
- Keep trigger scenarios separate from output format

## Conclusion

Reliable triggering comes from prose descriptions of the situations an agent should respond to.
