# Command Development Skill

Comprehensive guidance on creating Claude Code slash commands, including file format, frontmatter options, dynamic arguments, and best practices.

## Overview

This skill provides knowledge about:
- Slash command file format and structure
- YAML frontmatter configuration fields
- Dynamic arguments (`$ARGUMENTS`, `$1`, `$2`, etc.)
- File references with `@` syntax
- Bash execution with `` !` `` syntax
- Command organization and namespacing
- Best practices for command development
- Plugin-specific features (`${CLAUDE_PLUGIN_ROOT}`, plugin patterns)
- Integration with plugin components (agents, skills, hooks)
- Validation patterns and error handling

## Skill Structure

### SKILL.md (~2,470 words)

Core skill content covering:

**Fundamentals:**
- Command basics and locations
- File format (Markdown with optional frontmatter)
- YAML frontmatter fields overview
- Dynamic arguments (`$ARGUMENTS` and positional)
- File references (`@` syntax)
- Bash execution (`` !` `` syntax)
- Command organization patterns
- Best practices and common patterns
- Troubleshooting

**Plugin-Specific:**
- `${CLAUDE_PLUGIN_ROOT}` environment variable
- Plugin command discovery and organization
- Plugin command patterns (configuration, template, multi-script)
- Integration with plugin components (agents, skills, hooks)
- Validation patterns (argument, file, resource, error handling)
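
To illustrate the plugin-specific topics above, here is a minimal sketch of a plugin command that runs a bundled script. It assumes `${CLAUDE_PLUGIN_ROOT}` resolves to the plugin's own directory and that arguments are substituted before the bash snippet runs. The file name `lint.md` and the script `scripts/lint.sh` are hypothetical.

```markdown
---
description: Run the bundled lint script on a file
argument-hint: [file-path]
allowed-tools: Bash(bash:*)
---

<!-- Hypothetical file: plugin-name/commands/lint.md -->
<!-- Assumption: scripts/lint.sh is a hypothetical script shipped with the plugin -->
Lint output: !`bash "${CLAUDE_PLUGIN_ROOT}/scripts/lint.sh" "$1"`

Summarize the lint findings above and suggest a fix for each one.
```

Building the path from the variable, rather than hard-coding it, should keep the command working wherever the plugin is installed.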

### References

Detailed documentation (two of the seven reference files; Progressive Disclosure lists them all):

- **frontmatter-reference.md**: Complete YAML frontmatter field specifications
  - All field descriptions with types and defaults
  - When to use each field
  - Examples and best practices
  - Validation and common errors

- **plugin-features-reference.md**: Plugin-specific command features
  - Plugin command discovery and organization
  - `${CLAUDE_PLUGIN_ROOT}` environment variable usage
  - Plugin command patterns (configuration, template, multi-script)
  - Integration with plugin agents, skills, and hooks
  - Validation patterns and error handling

### Examples

Practical command examples:

- **simple-commands.md**: 10 complete command examples
  - Code review commands
  - Testing commands
  - Deployment commands
  - Documentation generators
  - Git integration commands
  - Analysis and research commands

- **plugin-commands.md**: 10 plugin-specific command examples
  - Simple plugin commands with scripts
  - Multi-script workflows
  - Template-based generation
  - Configuration-driven deployment
  - Agent and skill integration
  - Multi-component workflows
  - Validated input commands
  - Environment-aware commands

## When This Skill Triggers

Claude Code activates this skill when users:
- Ask to "create a slash command" or "add a command"
- Need to "write a custom command"
- Want to "define command arguments"
- Ask about "command frontmatter" or YAML configuration
- Need to "organize commands" or use namespacing
- Want to create commands with file references
- Ask about "bash execution in commands"
- Need command development best practices

## Progressive Disclosure

The skill organizes its content in three layers of increasing detail:

1. **SKILL.md** (~2,470 words): Core concepts, common patterns, and plugin features overview
2. **References** (~13,500 words total): Detailed specifications
   - frontmatter-reference.md (~1,200 words)
   - plugin-features-reference.md (~1,800 words)
   - interactive-commands.md (~2,500 words)
   - advanced-workflows.md (~1,700 words)
   - testing-strategies.md (~2,200 words)
   - documentation-patterns.md (~2,000 words)
   - marketplace-considerations.md (~2,200 words)
3. **Examples** (~6,000 words total): Complete working command examples
   - simple-commands.md
   - plugin-commands.md

Claude loads references and examples only when the task calls for them.

## Command Basics Quick Reference

### File Format

```markdown
---
description: Brief description
argument-hint: [arg1] [arg2]
allowed-tools: Read, Bash(git:*)
---

Command prompt content with:
- Arguments: $1, $2, or $ARGUMENTS
- Files: @path/to/file
- Bash: !`command here`
```

### Locations

- **Project**: `.claude/commands/` (shared with team)
- **Personal**: `~/.claude/commands/` (your own commands, not shared)
- **Plugin**: `plugin-name/commands/` (plugin-specific)
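
The directory decides who gets the command, and the file name supplies the command name. As a small sketch, the hypothetical file below, saved as `.claude/commands/changelog-entry.md`, would be a project command invoked with `/changelog-entry`. The `CHANGELOG.md` target is also an assumption.

```markdown
---
description: Draft a changelog entry
---

<!-- Hypothetical file: .claude/commands/changelog-entry.md -->
<!-- Assumption: the project keeps a CHANGELOG.md at its root -->
Draft an entry for CHANGELOG.md that describes the changes made in this session.
```

Moving the same file to `~/.claude/commands/` would make it a personal command instead.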

### Key Features

**Dynamic arguments:**
- `$ARGUMENTS` - All arguments as a single string
- `$1`, `$2`, `$3` - Positional arguments
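
The two forms can be mixed in one prompt. A minimal sketch, using a hypothetical `triage` command and made-up argument names:

```markdown
---
description: Triage an issue
argument-hint: [issue-number] [priority]
---

<!-- Hypothetical file: .claude/commands/triage.md -->
<!-- Positional placeholders pick out individual arguments -->
Triage issue number $1 and assign it priority $2.

<!-- The catch-all placeholder keeps everything the user typed -->
Original request: $ARGUMENTS
```

Going by the definitions above, `/triage 123 high` should set `$1` to `123`, `$2` to `high`, and `$ARGUMENTS` to `123 high`.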

**File references:**
- `@path/to/file` - Include file contents
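
A reference can be a fixed path or come from an argument. The sketch below uses one of each; the command name and `docs/style-guide.md` are hypothetical.

```markdown
---
description: Check a file against the style guide
argument-hint: [file-path]
---

<!-- Hypothetical file: .claude/commands/style-check.md -->
<!-- Fixed reference: assumes this hypothetical guide exists in the project -->
Style guide: @docs/style-guide.md

<!-- Dynamic reference: the path comes from the first argument -->
File to check: @$1

List every place where the file departs from the style guide.
```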

**Bash execution:**
- `` !`command` `` - Execute and include output
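
As a rough example, a hypothetical `commit-message` command could feed the staged diff into its prompt. This assumes the command runs inside a Git repository.

```markdown
---
description: Suggest a commit message
allowed-tools: Bash(git:*)
---

<!-- Hypothetical file: .claude/commands/commit-message.md -->
<!-- Assumption: run inside a Git repository with staged changes -->
Staged changes: !`git diff --cached`

Write a one-line commit message that summarizes the staged changes.
```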

## Frontmatter Fields Quick Reference

| Field | Purpose | Example |
|-------|---------|---------|
| `description` | Brief description shown in `/help` | `"Review code for issues"` |
| `allowed-tools` | Limit the tools the command may use | `Read, Bash(git:*)` |
| `model` | Choose the model that runs the command | `sonnet`, `opus`, `haiku` |
| `argument-hint` | Document expected arguments | `[pr-number] [priority]` |
| `disable-model-invocation` | Allow manual invocation only | `true` |
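
To show how the fields fit together, here is a sketch that sets all five using the example values from the table. The `review-pr` file name and the prompt wording are hypothetical, and most commands would need only a subset of these fields.

```markdown
---
description: "Review code for issues"
allowed-tools: Read, Bash(git:*)
model: sonnet
argument-hint: [pr-number] [priority]
disable-model-invocation: true
---

<!-- Hypothetical file: .claude/commands/review-pr.md -->
Review the changes for pull request number $1, treating it as $2 priority.
```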

## Common Patterns

### Simple Review Command

```markdown
---
description: Review code for issues
---

Review this code for quality and potential bugs.
```

### Command with Arguments

```markdown
---
description: Deploy to environment
argument-hint: [environment] [version]
---

Deploy to $1 environment using version $2
```

### Command with File Reference

```markdown
---
description: Document file
argument-hint: [file-path]
---

Generate documentation for @$1
```

### Command with Bash Execution

```markdown
---
description: Show Git status
allowed-tools: Bash(git:*)
---

Current status: !`git status`
Recent commits: !`git log --oneline -5`
```

## Development Workflow

1. **Design command:**
   - Define purpose and scope
   - Determine required arguments
   - Identify needed tools

2. **Create file:**
   - Choose a location (project, personal, or plugin)
   - Create a `.md` file named after the command
   - Write a basic prompt

3. **Add frontmatter:**
   - Start minimal (just `description`)
   - Add fields as needed (`allowed-tools`, etc.)
   - Document arguments with `argument-hint`

4. **Test command:**
   - Invoke with `/command-name`
   - Verify that arguments are substituted correctly
   - Check bash execution
   - Test file references

5. **Refine:**
   - Improve prompt clarity
   - Handle edge cases
   - Add examples in comments
   - Document requirements
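
The steps above might produce something like the following sketch: one purpose, one argument, only the tools it needs, and usage notes kept in comments. The `file-history` name and the sample path are hypothetical, and the inline bash assumes arguments are substituted before it runs.

```markdown
---
description: Summarize the recent history of a file
argument-hint: [file-path]
allowed-tools: Read, Bash(git:*)
---

<!-- Hypothetical file: .claude/commands/file-history.md -->
<!-- Example (hypothetical path): /file-history src/main.ts -->
<!-- Requirement: the file must be tracked in a Git repository -->
Recent commits: !`git log --oneline -10 -- "$1"`

Current contents: @$1

Summarize how this file has changed. If no commits are listed, say so and stop.
```

Invoking it once with a tracked file and once with an untracked one would exercise both the normal path and the edge case.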

## Best Practices Summary

1. **Single responsibility**: One command, one clear purpose
2. **Clear descriptions**: Make commands discoverable in `/help`
3. **Document arguments**: Always use `argument-hint`
4. **Minimal tools**: Use the most restrictive `allowed-tools` value that works
5. **Test thoroughly**: Verify arguments, file references, and bash execution
6. **Add comments**: Explain complex logic
7. **Handle errors**: Account for missing arguments and files
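
One possible way to combine minimal tools with error handling is to check the input with a small shell test and let the prompt branch on the result. This is a sketch, not the only pattern; the `explain-file` name and the `EXISTS`/`MISSING` markers are hypothetical, and it assumes arguments are substituted before the bash snippet runs.

```markdown
---
description: Explain a source file
argument-hint: [file-path]
allowed-tools: Read, Bash(test:*), Bash(echo:*)
---

<!-- Hypothetical file: .claude/commands/explain-file.md -->
<!-- Prints MISSING when the argument is empty or is not a regular file -->
File check: !`test -f "$1" && echo EXISTS || echo MISSING`

If the check says MISSING, ask the user for a valid file path and stop.
Otherwise, read the file at $1 and explain what it does.
```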

## Status

**Completed enhancements:**
- ✓ Plugin command patterns (`${CLAUDE_PLUGIN_ROOT}`, discovery, organization)
- ✓ Integration patterns (agents, skills, hooks coordination)
- ✓ Validation patterns (input, file, resource validation, error handling)

**Remaining enhancements (in progress):**
- Advanced workflows (multi-step command sequences)
- Testing strategies (how to test commands effectively)
- Documentation patterns (command documentation best practices)
- Marketplace considerations (publishing and distribution)

## Maintenance

To update this skill:
1. Keep SKILL.md focused on core fundamentals
2. Move detailed specifications to `references/`
3. Add files to `examples/` for new use cases
4. Update the frontmatter documentation when new fields are added
5. Use the imperative/infinitive form throughout
6. Test that the examples work with the current Claude Code release

## Version History

**v0.1.0** (2025-01-15):
- Initial release with basic command fundamentals
- Frontmatter field reference
- 10 simple command examples
- Ready for plugin-specific pattern additions
