---
name: command-development
description: This skill should be used when the user asks to "create a slash command", "add a command", "write a custom command", "define command arguments", "use command frontmatter", "organize commands", "create command with file references", "interactive command", "use AskUserQuestion in command", or needs guidance on slash command structure, YAML frontmatter fields, dynamic arguments, bash execution in commands, user interaction patterns, or command development best practices for Claude Code.
version: 0.2.0
---

# Command Development for Claude Code

> **Note:** The `.claude/commands/` directory is a legacy format. For new skills, use the `.claude/skills/<name>/SKILL.md` directory format. Both are loaded identically — the only difference is file layout. See the `skill-development` skill for the preferred format.

## Overview

Slash commands are frequently used prompts, stored as Markdown files, that Claude executes during interactive sessions. Knowing the command structure, frontmatter options, and dynamic features makes it possible to turn a repeated prompt into a reusable workflow.

**Key concepts:**

- Markdown file format for commands
- YAML frontmatter for configuration
- Dynamic arguments and file references
- Bash execution for context
- Command organization and namespacing

## Command Basics

### What is a Slash Command?

A slash command is a Markdown file containing a prompt that Claude executes when invoked. Commands provide:

- **Reusability**: Define once, use repeatedly
- **Consistency**: Standardize common workflows
- **Sharing**: Distribute across team or projects
- **Efficiency**: Quick access to complex prompts

### Critical: Commands are Instructions FOR Claude

**Commands are written for agent consumption, not human consumption.**

When a user invokes `/command-name`, the command content becomes Claude's instructions. Write commands as directives TO Claude about what to do, not as messages TO the user.

**Correct approach (instructions for Claude):**

```markdown
Review this code for security vulnerabilities including:

- SQL injection
- XSS attacks
- Authentication issues

Provide specific line numbers and severity ratings.
```

**Incorrect approach (messages to user):**

```markdown
This command will review your code for security issues.
You'll receive a report with vulnerability details.
```

The first example tells Claude what to do. The second tells the user what will happen but doesn't instruct Claude. Always use the first approach.

### Command Locations

**Project commands** (shared with team):

- Location: `.claude/commands/`
- Scope: Available only in that project
- Label: Shown as "(project)" in `/help`
- Use for: Team workflows, project-specific tasks

**Personal commands** (available everywhere):

- Location: `~/.claude/commands/`
- Scope: Available in all projects
- Label: Shown as "(user)" in `/help`
- Use for: Personal workflows, cross-project utilities

**Plugin commands** (bundled with plugins):

- Location: `plugin-name/commands/`
- Scope: Available when plugin installed
- Label: Shown as "(plugin-name)" in `/help`
- Use for: Plugin-specific functionality

## File Format

### Basic Structure

Commands are Markdown files with a `.md` extension. The filename, minus the extension, becomes the command name:

```
.claude/commands/
├── review.md           # /review command
├── test.md             # /test command
└── deploy.md           # /deploy command
```

**Simple command:**

```markdown
Review this code for security vulnerabilities including:

- SQL injection
- XSS attacks
- Authentication bypass
- Insecure data handling
```

Basic commands need no frontmatter.

### With YAML Frontmatter

Add configuration using YAML frontmatter:

```markdown
---
description: Review code for security issues
allowed-tools: Read, Grep, Bash(git:*)
model: sonnet
---

Review this code for security vulnerabilities...
```

## YAML Frontmatter Fields

### description

**Purpose:** Brief description shown in `/help`
**Type:** String
**Default:** First line of command prompt

```yaml
---
description: Review pull request for code quality
---
```

**Best practice:** Keep the description clear, actionable, and under 60 characters

### allowed-tools

**Purpose:** Specify which tools the command can use
**Type:** String or Array
**Default:** Inherits from conversation

```yaml
---
allowed-tools: Read, Write, Edit, Bash(git:*)
---
```

**Patterns:**

- `Read, Write, Edit` - Specific tools
- `Bash(git:*)` - Bash with git commands only
- `*` - All tools (rarely needed)

**Use when:** Command requires specific tool access
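
Because the field accepts either a string or an array, a longer tool list can be written one entry per line. A minimal sketch of the array form, using a hypothetical `summarize-commits` command:

```markdown
---
description: Summarize recent commits
# Array form of allowed-tools: one tool pattern per entry
allowed-tools:
  - Read
  - Bash(git:*)
---

<!-- Hypothetical command: .claude/commands/summarize-commits.md -->

Run `git log --oneline -10` and summarize the commits by theme.
Read any changed file whose purpose is unclear from its commit message.
```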

### model

**Purpose:** Specify model for command execution
**Type:** String (sonnet, opus, haiku)
**Default:** Inherits from conversation

```yaml
---
model: haiku
---
```

**Use cases:**

- `haiku` - Fast, simple commands
- `sonnet` - Standard workflows
- `opus` - Complex analysis
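
A short, well-bounded task is a reasonable fit for the fastest model. A minimal sketch, assuming a hypothetical `suggest-commit` command and an illustrative 72-character limit:

```markdown
---
description: Suggest a commit message for staged changes
allowed-tools: Bash(git:*)
# Small, bounded task, so the fast model is likely enough
model: haiku
---

<!-- Hypothetical command; the 72-character limit is illustrative -->

Run `git diff --cached` and suggest a one-line commit message
of at most 72 characters. Do not create the commit.
```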

### argument-hint

**Purpose:** Document expected arguments for autocomplete
**Type:** String
**Default:** None

```yaml
---
argument-hint: [pr-number] [priority] [assignee]
---
```

**Benefits:**

- Helps users understand command arguments
- Improves command discovery
- Documents command interface
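
In strict YAML, an unquoted value starting with `[` is parsed as a list, and several bracketed groups in a row are a syntax error. If command files are also processed by a general-purpose YAML parser or linter (an assumption about your tooling), quoting keeps the hint a plain string. A minimal sketch with a hypothetical `triage-pr` command:

```markdown
---
description: Triage a pull request
# Quoted so strict YAML parsers read the hint as one string
argument-hint: "[pr-number] [priority] [assignee]"
---

<!-- Hypothetical command: .claude/commands/triage-pr.md -->

Triage pull request #$1 at priority $2 and assign it to $3.
```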

### disable-model-invocation

**Purpose:** Prevent Claude from invoking the command programmatically through the SlashCommand tool
**Type:** Boolean
**Default:** false

```yaml
---
disable-model-invocation: true
---
```

**Use when:** Command should only be manually invoked
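
Commands with side effects that are hard to undo are typical candidates. A minimal sketch, assuming a hypothetical `tag-release` command and a remote named `origin`:

```markdown
---
description: Tag and push a release
argument-hint: [version]
allowed-tools: Bash(git:*)
# Pushing a tag is hard to undo, so only the user should trigger this
disable-model-invocation: true
---

<!-- Hypothetical command; assumes the remote is named origin -->

Confirm the working tree is clean with `git status --short`.
If it is clean, run `git tag -a $1 -m "Release $1"` and then `git push origin $1`.
Otherwise, list the uncommitted changes and stop.
```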

## Dynamic Arguments

### Using $ARGUMENTS

Capture all arguments as a single string:

```markdown
---
description: Fix issue by number
argument-hint: [issue-number]
---

Fix issue #$ARGUMENTS following our coding standards and best practices.
```

**Usage:**

```
> /fix-issue 123
> /fix-issue 456
```

**Expands to:**

```
Fix issue #123 following our coding standards...
Fix issue #456 following our coding standards...
```

### Using Positional Arguments

Capture individual arguments with `$1`, `$2`, `$3`, etc.:

```markdown
---
description: Review PR with priority and assignee
argument-hint: [pr-number] [priority] [assignee]
---

Review pull request #$1 with priority level $2.
After review, assign to $3 for follow-up.
```

**Usage:**

```
> /review-pr 123 high alice
```

**Expands to:**

```
Review pull request #123 with priority level high.
After review, assign to alice for follow-up.
```

### Combining Arguments

Mix positional and remaining arguments:

```markdown
Deploy $1 to $2 environment with options: $3
```

**Usage:**

```
> /deploy api staging --force --skip-tests
```

**Expands to:**

```
Deploy api to staging environment with options: --force --skip-tests
```

## File References

### Using @ Syntax

Prefix a path with `@` to include that file's contents in the command:

```markdown
---
description: Review specific file
argument-hint: [file-path]
---

Review @$1 for:

- Code quality
- Best practices
- Potential bugs
```

**Usage:**

```
> /review-file src/api/users.ts
```

**Effect:** Claude reads `src/api/users.ts` before processing the command

### Multiple File References

Reference multiple files:

```markdown
Compare @src/old-version.js with @src/new-version.js

Identify:

- Breaking changes
- New features
- Bug fixes
```

### Static File References

Reference known files without arguments:

```markdown
Review @package.json and @tsconfig.json for consistency

Ensure:

- TypeScript version matches
- Dependencies are aligned
- Build configuration is correct
```

## Bash Execution in Commands

Commands can execute bash commands inline to dynamically gather context before Claude processes the command. This is useful for including repository state, environment information, or project-specific context.

**When to use:**

- Include dynamic context (git status, environment vars, etc.)
- Gather project/repository state
- Build context-aware workflows
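
Inline execution uses an exclamation mark followed by a backtick-quoted command, with a matching `Bash` entry in `allowed-tools`. A minimal sketch, assuming a hypothetical `summarize-status` command run inside a git repository:

```markdown
---
description: Summarize the current working tree
allowed-tools: Bash(git:*)
---

<!-- Hypothetical command; assumes it runs inside a git repository -->

- Current branch: !`git branch --show-current`
- Working tree: !`git status --short`
- Recent commits: !`git log --oneline -5`

Summarize what is in progress on this branch and what remains uncommitted.
```

The git commands run first, so Claude receives their output as part of the prompt rather than having to fetch it.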

**Implementation details:**
For complete syntax, examples, and best practices, see the bash execution section of `references/plugin-features-reference.md`. It gives the exact syntax and several working examples that avoid execution issues.

## Command Organization

### Flat Structure

Simple organization for small command sets:

```
.claude/commands/
├── build.md
├── test.md
├── deploy.md
├── review.md
└── docs.md
```

**Use when:** 5-15 commands, no clear categories

### Namespaced Structure

Organize commands in subdirectories:

```
.claude/commands/
├── ci/
│   ├── build.md        # /build (project:ci)
│   ├── test.md         # /test (project:ci)
│   └── lint.md         # /lint (project:ci)
├── git/
│   ├── commit.md       # /commit (project:git)
│   └── pr.md           # /pr (project:git)
└── docs/
    ├── generate.md     # /generate (project:docs)
    └── publish.md      # /publish (project:docs)
```

**Benefits:**

- Logical grouping by category
- Namespace shown in `/help`
- Easier to find related commands

**Use when:** 15+ commands, clear categories

## Best Practices

### Command Design

1. **Single responsibility:** One command, one task
2. **Clear descriptions:** Self-explanatory in `/help`
3. **Explicit dependencies:** Use `allowed-tools` when needed
4. **Document arguments:** Always provide `argument-hint`
5. **Consistent naming:** Use verb-noun pattern (review-pr, fix-issue)
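
The five rules above can be seen together in one file. A minimal sketch, assuming a hypothetical `fix-issue` command and an authenticated GitHub CLI:

```markdown
---
# Clear description: self-explanatory in /help
description: Fix a GitHub issue by number
# Documented arguments
argument-hint: [issue-number]
# Explicit dependencies
allowed-tools: Read, Edit, Grep, Bash(gh:*)
---

<!-- Hypothetical verb-noun file: .claude/commands/fix-issue.md
     Assumes the gh CLI is installed and authenticated -->

Read issue #$1 with `gh issue view $1`, locate the relevant code, and fix it.
Limit changes to this issue; do not refactor unrelated code.
```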

### Argument Handling

1. **Validate arguments:** Check for required arguments in prompt
2. **Provide defaults:** Suggest defaults when arguments missing
3. **Document format:** Explain expected argument format
4. **Handle edge cases:** Consider missing or invalid arguments

```markdown
---
argument-hint: [pr-number]
---

$IF($1,
Review PR #$1,
Please provide a PR number. Usage: /review-pr [number]
)
```
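
Defaults and invalid values can be handled with plain-language instructions as well. A minimal sketch, assuming a hypothetical `deploy-service` command and illustrative environment names:

```markdown
---
description: Deploy a service to an environment
argument-hint: [service] [environment]
---

<!-- Hypothetical command; dev, staging, and prod are illustrative names -->

Service: "$1"
Environment: "$2"

- If no service is given, stop and show: /deploy-service [service] [environment]
- If no environment is given, use staging and say so in the response.
- If the environment is not dev, staging, or prod, list those values and stop.

Otherwise, deploy the service to the environment.
```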

### File References

1. **Explicit paths:** Use clear file paths
2. **Check existence:** Handle missing files gracefully
3. **Relative paths:** Use project-relative paths
4. **Glob support:** Consider using Glob tool for patterns
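
When the argument is a pattern rather than a single path, Claude can resolve it with the Glob tool and handle the empty case explicitly. A minimal sketch with a hypothetical `list-todos` command:

```markdown
---
description: List TODO comments in matching files
argument-hint: [glob-pattern]
allowed-tools: Glob, Read
---

<!-- Hypothetical command. Example: /list-todos src/**/*.ts -->

Use the Glob tool to find files matching `$1`, relative to the project root.

If nothing matches, report the pattern that was tried and stop.
Otherwise, read each file and list its TODO comments with path and line number.
```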

### Bash Commands

1. **Limit scope:** Use `Bash(git:*)` not `Bash(*)`
2. **Safe commands:** Avoid destructive operations
3. **Handle errors:** Consider command failures
4. **Keep fast:** Long-running commands slow invocation
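
These four rules can be combined in a single inline command. A minimal sketch, assuming a hypothetical `check-unmerged` command, a base branch at `origin/main`, and an illustrative `NO_BASE_BRANCH` marker:

```markdown
---
description: List commits not yet in main
# Scoped to the two programs the inline command uses
allowed-tools: Bash(git:*), Bash(echo:*)
---

<!-- Hypothetical command; assumes origin/main is the base branch.
     Read-only, capped at 20 commits, prints a marker if git fails -->

Commits: !`git log --oneline -20 origin/main..HEAD 2>/dev/null || echo "NO_BASE_BRANCH"`

If the output is NO_BASE_BRANCH, explain that origin/main could not be resolved.
If the output is empty, report that there are no unmerged commits.
Otherwise, summarize the commits.
```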

### Documentation

1. **Add comments:** Explain complex logic
2. **Provide examples:** Show usage in comments
3. **List requirements:** Document dependencies
4. **Version commands:** Note breaking changes

```markdown
---
description: Deploy application to environment
argument-hint: [environment] [version]
---

<!--
Usage: /deploy [staging|production] [version]
Requires: AWS credentials configured
Example: /deploy staging v1.2.3
-->

Deploy application to $1 environment using version $2...
```

## Common Patterns

### Review Pattern

```markdown
---
description: Review code changes
allowed-tools: Read, Bash(git:*)
---

Files changed: !`git diff --name-only`

Review each file for:

1. Code quality and style
2. Potential bugs or issues
3. Test coverage
4. Documentation needs

Provide specific feedback for each file.
```

### Testing Pattern

```markdown
---
description: Run tests for specific file
argument-hint: [test-file]
allowed-tools: Bash(npm:*)
---

Run tests: !`npm test $1`

Analyze results and suggest fixes for failures.
```

### Documentation Pattern

```markdown
---
description: Generate documentation for file
argument-hint: [source-file]
---

Generate comprehensive documentation for @$1 including:

- Function/class descriptions
- Parameter documentation
- Return value descriptions
- Usage examples
- Edge cases and errors
```

### Workflow Pattern

```markdown
---
description: Complete PR workflow
argument-hint: [pr-number]
allowed-tools: Bash(gh:*), Read
---

PR #$1 Workflow:

1. Fetch PR: !`gh pr view $1`
2. Review changes
3. Run checks
4. Approve or request changes
```

## Troubleshooting

**Command not appearing:**

- Check file is in correct directory
- Verify `.md` extension present
- Ensure valid Markdown format
- Restart Claude Code

**Arguments not working:**

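- Verify the `$1`, `$2`, or `$ARGUMENTS` placeholders are spelled correctly
- Check that `argument-hint` lists arguments in the order the prompt uses them
- Ensure no argument value contains stray spaces that split it in two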

**Bash execution failing:**

- Check that `allowed-tools` includes a Bash pattern covering the command
- Verify the command is wrapped in backticks and prefixed with `!`
- Test command in terminal first
- Check for required permissions

**File references not working:**

- Verify that `@` immediately precedes the path
- Check that the file path is valid
- Ensure the Read tool is allowed
- Use absolute or project-relative paths
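
A throwaway command that exercises each feature can help isolate which one is failing. A minimal sketch with a hypothetical `debug-expand` command:

```markdown
---
description: Show how arguments, bash, and files expand
argument-hint: [file-path] [second-arg]
allowed-tools: Read, Bash(echo:*)
---

<!-- Hypothetical diagnostic command. Example: /debug-expand package.json hello -->

Report each value below exactly as received, and flag any that is empty or unexpanded:

- All arguments: "$ARGUMENTS"
- First argument: "$1"
- Second argument: "$2"
- Bash check: !`echo "bash-ok"`
- File check (quote the first line of the file): @$1
```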

## Plugin-Specific Features

### CLAUDE_PLUGIN_ROOT Variable

Plugin commands have access to `${CLAUDE_PLUGIN_ROOT}`, an environment variable that resolves to the plugin's absolute path.

**Purpose:**

- Reference plugin files portably
- Execute plugin scripts
- Load plugin configuration
- Access plugin templates

**Basic usage:**

```markdown
---
description: Analyze using plugin script
argument-hint: [target]
allowed-tools: Bash(node:*)
---

Run analysis: !`node "${CLAUDE_PLUGIN_ROOT}/scripts/analyze.js" "$1"`

Review results and report findings.
```

**Common patterns:**

```markdown
# Execute plugin script

!`bash ${CLAUDE_PLUGIN_ROOT}/scripts/script.sh`

# Load plugin configuration

@${CLAUDE_PLUGIN_ROOT}/config/settings.json

# Use plugin template

@${CLAUDE_PLUGIN_ROOT}/templates/report.md

# Access plugin resources

@${CLAUDE_PLUGIN_ROOT}/docs/reference.md
```

**Why use it:**

- Works across all installations
- Portable between systems
- No hardcoded paths needed
- Essential for multi-file plugins

### Plugin Command Organization

Plugin commands are discovered automatically from the `commands/` directory:

```
plugin-name/
├── commands/
│   ├── foo.md              # /foo (plugin:plugin-name)
│   ├── bar.md              # /bar (plugin:plugin-name)
│   └── utils/
│       └── helper.md       # /helper (plugin:plugin-name:utils)
└── plugin.json
```

**Namespace benefits:**

- Logical command grouping
- Shown in `/help` output
- Avoid name conflicts
- Organize related commands

**Naming conventions:**

- Use descriptive action names
- Avoid generic names (test, run)
- Consider plugin-specific prefix
- Use hyphens for multi-word names

### Plugin Command Patterns

**Configuration-based pattern:**

```markdown
---
description: Deploy using plugin configuration
argument-hint: [environment]
allowed-tools: Read, Bash(*)
---

Load configuration: @${CLAUDE_PLUGIN_ROOT}/config/$1-deploy.json

Deploy to $1 using configuration settings.
Monitor deployment and report status.
```

**Template-based pattern:**

```markdown
---
description: Generate docs from template
argument-hint: [component]
---

Template: @${CLAUDE_PLUGIN_ROOT}/templates/docs.md

Generate documentation for $1 following template structure.
```

**Multi-script pattern:**

```markdown
---
description: Complete build workflow
allowed-tools: Bash(*)
---

Build: !`bash ${CLAUDE_PLUGIN_ROOT}/scripts/build.sh`
Test: !`bash ${CLAUDE_PLUGIN_ROOT}/scripts/test.sh`
Package: !`bash ${CLAUDE_PLUGIN_ROOT}/scripts/package.sh`

Review outputs and report workflow status.
```

**See `references/plugin-features-reference.md` for detailed patterns.**

## Integration with Plugin Components

Commands can work with a plugin's agents, skills, hooks, and scripts to build multi-step workflows.

### Agent Integration

Launch plugin agents for complex tasks:

```markdown
---
description: Deep code review
argument-hint: [file-path]
---

Initiate comprehensive review of @$1 using the code-reviewer agent.

Have the agent analyze:

- Code structure
- Security issues
- Performance
- Best practices

Point the agent to these plugin resources:

- ${CLAUDE_PLUGIN_ROOT}/config/rules.json
- ${CLAUDE_PLUGIN_ROOT}/checklists/review.md
```

**Key points:**

- The agent must exist in the plugin's `agents/` directory
- Claude uses the Task tool to launch the agent
- Document the agent's capabilities
- Reference the plugin resources the agent uses

### Skill Integration

Leverage plugin skills for specialized knowledge:

```markdown
---
description: Document API with standards
argument-hint: [api-file]
---

Document API in @$1 following plugin standards.

Use the api-docs-standards skill to ensure:

- Complete endpoint documentation
- Consistent formatting
- Example quality
- Error documentation

Generate production-ready API docs.
```

**Key points:**

- The skill must exist in the plugin's `skills/` directory
- Mention the skill by name to trigger invocation
- Document the skill's purpose
- Explain what the skill provides

### Hook Coordination

Design commands that work with plugin hooks:

- Commands can prepare state for hooks to process
- Hooks execute automatically on tool events
- Commands should document expected hook behavior
- Guide Claude on interpreting hook output
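
One way to apply these points is for the command to write a state file that a hook checks later. A minimal sketch, assuming a hypothetical `.claude/release-mode` marker file and a hypothetical `PreToolUse` hook in the same plugin that blocks edits outside `CHANGELOG.md` while the marker exists:

```markdown
---
description: Prepare release notes in release mode
argument-hint: [version]
allowed-tools: Read, Write, Edit
---

<!-- Hypothetical: .claude/release-mode and the hook that reads it
     are defined by this plugin, not by Claude Code -->

1. Write "$1" to `.claude/release-mode` so the plugin's hook enters release mode.
2. Add a section for version $1 to `CHANGELOG.md`.

Expected hook behavior: while the marker file exists, edits to other files are blocked.
If an edit is blocked, report the hook's message to the user and do not retry.
```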

See `references/plugin-features-reference.md` for examples of commands that coordinate with hooks.

### Multi-Component Workflows

Combine agents, skills, and scripts:

```markdown
---
description: Comprehensive review workflow
argument-hint: [file]
allowed-tools: Bash(node:*), Read
---

Target: @$1

Phase 1 - Static Analysis:
!`node ${CLAUDE_PLUGIN_ROOT}/scripts/lint.js $1`

Phase 2 - Deep Review:
Launch code-reviewer agent for detailed analysis.

Phase 3 - Standards Check:
Use coding-standards skill for validation.

Phase 4 - Report:
Template: @${CLAUDE_PLUGIN_ROOT}/templates/review.md

Compile findings into report following template.
```

**When to use:**

- The workflow has several dependent steps
- It draws on multiple plugin capabilities
- It requires specialized analysis
- It needs structured output

## Validation Patterns

Commands should validate inputs and resources before processing.

### Argument Validation

```markdown
---
description: Deploy with validation
argument-hint: [environment]
allowed-tools: Bash(echo:*), Bash(grep:*)
---

Validate environment: !`echo "$1" | grep -E "^(dev|staging|prod)$" || echo "INVALID"`

If the output is a valid environment name, deploy to $1.

If the output is INVALID:

- Explain the valid environments: dev, staging, prod
- Show usage: /deploy [environment]
```

### File Existence Checks

```markdown
---
description: Process configuration
argument-hint: [config-file]
allowed-tools: Read, Bash(test:*), Bash(echo:*)
---

Check file exists: !`test -f "$1" && echo "EXISTS" || echo "MISSING"`

If the output is EXISTS, process the configuration: @$1

If the output is MISSING:

- Explain where to place the config file
- Show the expected format
- Provide an example configuration
```

### Plugin Resource Validation

```markdown
---
description: Run plugin analyzer
allowed-tools: Bash(test:*)
---

Validate plugin setup:

- Script: !`test -x ${CLAUDE_PLUGIN_ROOT}/bin/analyze && echo "✓" || echo "✗"`
- Config: !`test -f ${CLAUDE_PLUGIN_ROOT}/config.json && echo "✓" || echo "✗"`

If all checks pass, run analysis.
Otherwise, report missing components.
```

### Error Handling

```markdown
---
description: Build with error handling
allowed-tools: Bash(*)
---

Execute build: !`bash ${CLAUDE_PLUGIN_ROOT}/scripts/build.sh 2>&1 || echo "BUILD_FAILED"`

If build succeeded:
Report success and output location
If build failed:
Analyze error output
Suggest likely causes
Provide troubleshooting steps
```

**Best practices:**

- Validate early in command
- Provide helpful error messages
- Suggest corrective actions
- Handle edge cases gracefully
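
The checks above can be combined so that all validation happens before any work starts. A minimal sketch, assuming a hypothetical `lint-file` plugin command and a hypothetical `scripts/lint.js` that takes a file path:

```markdown
---
description: Lint a file after validating inputs
argument-hint: [file-path]
allowed-tools: Bash(test:*), Bash(echo:*), Bash(node:*)
---

<!-- Hypothetical command and script; each check prints OK or MISSING -->

- Argument given: !`test -n "$1" && echo "OK" || echo "MISSING"`
- Target file: !`test -f "$1" && echo "OK" || echo "MISSING"`
- Lint script: !`test -f "${CLAUDE_PLUGIN_ROOT}/scripts/lint.js" && echo "OK" || echo "MISSING"`

If any check is MISSING, name the failed check, suggest a fix, and stop.
Otherwise, run `node "${CLAUDE_PLUGIN_ROOT}/scripts/lint.js" "$1"` and report the findings.
```

Leaving the lint run as an instruction, rather than an inline command, means it only happens after the checks pass.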

---

For detailed frontmatter field specifications, see `references/frontmatter-reference.md`.
For plugin-specific features and patterns, see `references/plugin-features-reference.md`.
For command pattern examples, see `examples/` directory.
