# Plugin Command Examples

Practical examples of commands designed for Claude Code plugins, demonstrating plugin-specific patterns and features.

## Table of Contents

1. [Simple Plugin Command](#1-simple-plugin-command)
2. [Script-Based Analysis](#2-script-based-analysis)
3. [Template-Based Generation](#3-template-based-generation)
4. [Multi-Script Workflow](#4-multi-script-workflow)
5. [Configuration-Driven Deployment](#5-configuration-driven-deployment)
6. [Agent Integration](#6-agent-integration)
7. [Skill Integration](#7-skill-integration)
8. [Multi-Component Workflow](#8-multi-component-workflow)
9. [Validated Input Command](#9-validated-input-command)
10. [Environment-Aware Command](#10-environment-aware-command)

---

## 1. Simple Plugin Command

**Use case:** Basic command that runs a single plugin script

**File:** `commands/analyze.md`

```markdown
---
description: Analyze code quality using plugin tools
argument-hint: [file-path]
allowed-tools: Bash(node:*), Read
---

Analyze @$1 using the plugin's quality checker:

!`node "${CLAUDE_PLUGIN_ROOT}/scripts/quality-check.js" "$1"`

Review the analysis output and provide:
1. Summary of findings
2. Priority issues to address
3. Suggested improvements
4. Code quality score interpretation
```

**Key features:**
- Uses `${CLAUDE_PLUGIN_ROOT}` so the script path works wherever the plugin is installed
- Combines a file reference (`@$1`) with script execution
- Does one job and allows Bash for `node` commands
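
To see why a root-anchored, quoted path is portable, here is a minimal sketch that simulates an install location. The temporary directory, the Bash stub `quality-check.sh` (standing in for the Node.js script), and the `run_check_from` helper are all assumptions for illustration.

```bash
#!/usr/bin/env bash
# Assumption: a temp directory (with a space in its name) stands in for the
# installed plugin location.
CLAUDE_PLUGIN_ROOT="$(mktemp -d)/my plugin"
mkdir -p "${CLAUDE_PLUGIN_ROOT}/scripts"

# Hypothetical stub that echoes the argument it received.
echo 'echo "checked: $1"' > "${CLAUDE_PLUGIN_ROOT}/scripts/quality-check.sh"

# Hypothetical helper: run the stub from directory $1 with argument $2.
run_check_from() {
  (cd "$1" && bash "${CLAUDE_PLUGIN_ROOT}/scripts/quality-check.sh" "$2")
}

run_check_from / "src/app.js"     # prints "checked: src/app.js"
run_check_from /tmp "my file.js"  # prints "checked: my file.js"
```

The script resolves from either working directory, and the quotes keep both the install path and the argument intact when they contain spaces.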

---

## 2. Script-Based Analysis

**Use case:** Run a comprehensive analysis using multiple plugin scripts

**File:** `commands/full-audit.md`

```markdown
---
description: Complete code audit using plugin suite
argument-hint: [directory]
allowed-tools: Bash(*)
model: sonnet
---

Running a complete audit on $1:

**Security scan:**
!`bash "${CLAUDE_PLUGIN_ROOT}/scripts/security-scan.sh" "$1"`

**Performance analysis:**
!`bash "${CLAUDE_PLUGIN_ROOT}/scripts/perf-analyze.sh" "$1"`

**Best practices check:**
!`bash "${CLAUDE_PLUGIN_ROOT}/scripts/best-practices.sh" "$1"`

Analyze all results and create a comprehensive report including:
- Critical issues requiring immediate attention
- Performance optimization opportunities
- Security vulnerabilities and fixes
- Overall health score and recommendations
```

**Key features:**
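- Runs three independent scripts against the same directory
- Labels each script's output with its own heading
- Covers security, performance, and best practices in one command
- Spells out the sections the final report must contain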
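
The contents of the audit scripts are up to the plugin author. As a rough sketch, something like `security-scan.sh` might look as follows; the `security_scan` function, the two search patterns, and the output format are assumptions, and a real scanner would be far more thorough.

```bash
#!/usr/bin/env bash
# Hypothetical sketch: print a finding count, then one file:line match per finding.
security_scan() {
  local dir="$1" hits
  if [ ! -d "$dir" ]; then
    echo "ERROR: not a directory: $dir"
    return 0
  fi
  # Assumed patterns: eval( calls and hardcoded password assignments.
  hits=$(grep -rnE 'eval\(|password *= *"' "$dir" || true)
  if [ -z "$hits" ]; then
    echo "findings: 0"
  else
    echo "findings: $(printf '%s\n' "$hits" | wc -l | tr -d ' ')"
    printf '%s\n' "$hits"
  fi
}

# Demo on a throwaway directory containing one risky line.
project="$(mktemp -d)"
printf '%s\n' 'const x = 1;' 'eval(input);' > "$project/app.js"
security_scan "$project"  # first line: "findings: 1"
```

Reporting findings as text on stdout, rather than through the exit code alone, gives Claude something concrete to summarize in the report.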

---

## 3. Template-Based Generation

**Use case:** Generate documentation that follows a plugin template

**File:** `commands/gen-api-docs.md`

```markdown
---
description: Generate API documentation from template
argument-hint: [api-file]
---

Template structure: @${CLAUDE_PLUGIN_ROOT}/templates/api-documentation.md

API implementation: @$1

Generate complete API documentation following the template format above.

Ensure documentation includes:
- Endpoint descriptions with HTTP methods
- Request/response schemas
- Authentication requirements
- Error codes and handling
- Usage examples with curl commands
- Rate limiting information

Format output as markdown suitable for README or docs site.
```

**Key features:**
- Loads a template shipped with the plugin
- Combines the template with the source file in one prompt
- Standardizes the output format across APIs
- Lists the content every generated document must include
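
One way to confirm that generated output follows the template is to compare headings. This is a minimal sketch, assuming the template marks its sections with markdown headings; the `missing_headings` helper and the sample headings are hypothetical.

```bash
#!/usr/bin/env bash
# Hypothetical helper: print each heading in template $1 that is absent from document $2.
missing_headings() {
  grep -E '^#+ ' "$1" | while IFS= read -r heading; do
    # -x matches the whole line, -F treats the heading as literal text.
    grep -qxF -- "$heading" "$2" || echo "MISSING: $heading"
  done
}

# Demo with assumed section names.
work="$(mktemp -d)"
printf '%s\n' '## Endpoints' '## Authentication' '## Error Codes' > "$work/template.md"
printf '%s\n' '## Endpoints' 'GET /users' '## Authentication' > "$work/output.md"
missing_headings "$work/template.md" "$work/output.md"  # prints "MISSING: ## Error Codes"
```

This only checks structure; it says nothing about whether each section's content is correct.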

---

## 4. Multi-Script Workflow

**Use case:** Orchestrate build, test, and deploy workflow

**File:** `commands/release.md`

```markdown
---
description: Execute complete release workflow
argument-hint: [version]
allowed-tools: Bash(*), Read
---

Executing release workflow for version $1:

**Step 1 - Pre-release validation:**
!`bash "${CLAUDE_PLUGIN_ROOT}/scripts/pre-release-check.sh" "$1"`

**Step 2 - Build artifacts:**
!`bash "${CLAUDE_PLUGIN_ROOT}/scripts/build-release.sh" "$1"`

**Step 3 - Run test suite:**
!`bash "${CLAUDE_PLUGIN_ROOT}/scripts/run-tests.sh"`

**Step 4 - Package release:**
!`bash "${CLAUDE_PLUGIN_ROOT}/scripts/package.sh" "$1"`

Review all step outputs and report:
1. Any failures or warnings
2. Build artifacts location
3. Test results summary
4. Next steps for deployment
5. Rollback plan if needed
```

**Key features:**
- Multi-step workflow
- Sequential script execution
- Clear step numbering
- Comprehensive reporting
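
The four `!` lines are separate commands, and nothing in the markdown itself makes one step depend on the previous one. If fail-fast behavior matters, one option is a single wrapper script that enforces it. In this sketch the script names and their arguments come from the example, while the `run_release` function and the stub scripts are written for the demo.

```bash
#!/usr/bin/env bash
# Hypothetical wrapper: run release steps in order and stop at the first failure.
run_release() {
  local root="$1" version="$2" step
  local -a args
  for step in pre-release-check build-release run-tests package; do
    # As in the example, run-tests gets no argument and the other steps get the version.
    if [ "$step" = "run-tests" ]; then args=(); else args=("$version"); fi
    if bash "$root/scripts/$step.sh" "${args[@]}" 2>&1; then
      echo "PASS: $step"
    else
      echo "FAIL: $step (remaining steps skipped)"
      return 1
    fi
  done
}

# Demo with stub scripts in which the test step fails.
root="$(mktemp -d)"
mkdir -p "$root/scripts"
for name in pre-release-check build-release package; do
  echo 'exit 0' > "$root/scripts/$name.sh"
done
echo 'exit 1' > "$root/scripts/run-tests.sh"

run_release "$root" "1.2.0" || true
# PASS: pre-release-check
# PASS: build-release
# FAIL: run-tests (remaining steps skipped)
```

With a wrapper like this, the command needs only one `!` line, and packaging cannot run after a failed test suite.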

---

## 5. Configuration-Driven Deployment

**Use case:** Deploy using environment-specific plugin configuration

**File:** `commands/deploy.md`

```markdown
---
description: Deploy application to environment
argument-hint: [environment]
allowed-tools: Read, Bash(*)
---

Deployment configuration for $1: @${CLAUDE_PLUGIN_ROOT}/config/$1-deploy.json

Current git state: !`git rev-parse --short HEAD`

Build info: !`cat package.json | grep -E '(name|version)'`

Execute deployment to $1 environment using configuration above.

Deployment checklist:
1. Validate configuration settings
2. Build application for $1
3. Run pre-deployment tests
4. Deploy to target environment
5. Run smoke tests
6. Verify deployment success
7. Update deployment log

Report deployment status and any issues encountered.
```

**Key features:**
- Keeps one configuration file per environment
- Builds the config file path from the `$1` argument
- Validates settings and runs tests before deploying
- Walks through the deployment as a numbered checklist
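
The first checklist item, validating configuration settings, could be backed by a small script. This is a minimal sketch using the `config/$1-deploy.json` naming from the example; the `validate_deploy_config` function and the required keys `host` and `region` are hypothetical.

```bash
#!/usr/bin/env bash
# Hypothetical helper: check that the config for environment $2 exists under
# plugin root $1 and mentions each required key.
validate_deploy_config() {
  local file="$1/config/$2-deploy.json" key rc=0
  if [ ! -f "$file" ]; then
    echo "NOT_FOUND: $2-deploy.json"
    return 1
  fi
  # Assumed required keys; this is a text match, not a JSON parse.
  for key in host region; do
    if ! grep -q "\"$key\"[[:space:]]*:" "$file"; then
      echo "MISSING_KEY: $key"
      rc=1
    fi
  done
  if [ "$rc" -eq 0 ]; then echo "CONFIG_OK"; fi
  return "$rc"
}

# Demo with one complete and one incomplete config.
root="$(mktemp -d)"
mkdir -p "$root/config"
echo '{"host": "example.com", "region": "eu"}' > "$root/config/staging-deploy.json"
echo '{"host": "example.com"}' > "$root/config/prod-deploy.json"

validate_deploy_config "$root" staging       # prints "CONFIG_OK"
validate_deploy_config "$root" prod || true  # prints "MISSING_KEY: region"
```

A proper JSON parser would be the safer choice for nested or user-edited configs.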

---

## 6. Agent Integration

**Use case:** Command that launches a plugin agent for a complex task

**File:** `commands/deep-review.md`

```markdown
---
description: Deep code review using plugin agent
argument-hint: [file-or-directory]
---

Initiate a comprehensive code review of @$1 using the code-reviewer agent.

The agent will perform:
1. **Static analysis** - Check for code smells and anti-patterns
2. **Security audit** - Identify potential vulnerabilities
3. **Performance review** - Find optimization opportunities
4. **Best practices** - Ensure code follows standards
5. **Documentation check** - Verify adequate documentation

The agent has access to:
- Plugin's linting rules: ${CLAUDE_PLUGIN_ROOT}/config/lint-rules.json
- Security checklist: ${CLAUDE_PLUGIN_ROOT}/checklists/security.md
- Performance guidelines: ${CLAUDE_PLUGIN_ROOT}/docs/performance.md

Note: This uses the Task tool to launch the plugin's code-reviewer agent for thorough analysis.
```

**Key features:**
- Delegates the review to a plugin agent
- Lists the checks the agent should perform
- Points the agent at the plugin's rules, checklist, and guidelines
- Limits the scope to the given file or directory

---

## 7. Skill Integration

**Use case:** Command that uses a plugin skill for specialized knowledge

**File:** `commands/document-api.md`

```markdown
---
description: Document API following plugin standards
argument-hint: [api-file]
---

API source code: @$1

Generate API documentation following the plugin's API documentation standards.

Use the api-documentation-standards skill to ensure:
- **OpenAPI compliance** - Follow OpenAPI 3.0 specification
- **Consistent formatting** - Use plugin's documentation style
- **Complete coverage** - Document all endpoints and schemas
- **Example quality** - Provide realistic usage examples
- **Error documentation** - Cover all error scenarios

The skill provides:
- Standard documentation templates
- API documentation best practices
- Common patterns for this codebase
- Quality validation criteria

Generate production-ready API documentation.
```

**Key features:**
- Invokes the plugin skill by name
- Describes what the skill provides
- States the criteria the output must meet
- Keeps the standards themselves in the skill instead of repeating them in the command

---

## 8. Multi-Component Workflow

**Use case:** Complex workflow using agents, skills, and scripts

**File:** `commands/complete-review.md`

```markdown
---
description: Comprehensive review using all plugin components
argument-hint: [file-path]
allowed-tools: Bash(node:*), Read
---

Target file: @$1

Execute comprehensive review workflow:

**Phase 1: Automated Analysis**
Run plugin analyzer: !`node ${CLAUDE_PLUGIN_ROOT}/scripts/analyze.js $1`

**Phase 2: Deep Review (Agent)**
Launch the code-quality-reviewer agent for detailed analysis.
Agent will examine:
- Code structure and organization
- Error handling patterns
- Testing coverage
- Documentation quality

**Phase 3: Standards Check (Skill)**
Use the coding-standards skill to validate:
- Naming conventions
- Code formatting
- Best practices adherence
- Framework-specific patterns

**Phase 4: Report Generation**
Template: @${CLAUDE_PLUGIN_ROOT}/templates/review-report.md

Compile all findings into a comprehensive report following the template.

**Phase 5: Recommendations**
Generate prioritized action items:
1. Critical issues (must fix)
2. Important improvements (should fix)
3. Nice-to-have enhancements (could fix)

Include specific file locations and suggested changes for each item.
```

**Key features:**
- Organizes the review into five phases
- Combines a script, an agent, and a skill
- Formats the report from a plugin template
- Ranks action items as must fix, should fix, or could fix
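
A workflow with this many dependencies breaks if any one component is missing, so a preflight check can help. This sketch assumes the agent lives at `agents/<name>.md` and the skill at `skills/<name>/SKILL.md`, with file names matching the names used in the command; the `check_components` helper is hypothetical.

```bash
#!/usr/bin/env bash
# Hypothetical preflight: report whether each component file exists under root $1.
check_components() {
  local root="$1" rel
  # Assumption: agent and skill paths mirror the names used in the command.
  for rel in \
    scripts/analyze.js \
    agents/code-quality-reviewer.md \
    skills/coding-standards/SKILL.md \
    templates/review-report.md
  do
    if [ -f "$root/$rel" ]; then
      echo "FOUND: $rel"
    else
      echo "MISSING: $rel"
    fi
  done
}

# Demo plugin that lacks the report template.
root="$(mktemp -d)"
mkdir -p "$root/scripts" "$root/agents" "$root/skills/coding-standards"
touch "$root/scripts/analyze.js" \
      "$root/agents/code-quality-reviewer.md" \
      "$root/skills/coding-standards/SKILL.md"

check_components "$root"  # last line: "MISSING: templates/review-report.md"
```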

---

## 9. Validated Input Command

**Use case:** Command with input validation and error handling

**File:** `commands/build-env.md`

```markdown
---
description: Build for specific environment with validation
argument-hint: [environment]
allowed-tools: Bash(*)
---

Validate environment argument: !`echo "$1" | grep -E "^(dev|staging|prod)$" && echo "VALID" || echo "INVALID"`

Check build script exists: !`test -x ${CLAUDE_PLUGIN_ROOT}/scripts/build.sh && echo "EXISTS" || echo "MISSING"`

Verify configuration available: !`test -f ${CLAUDE_PLUGIN_ROOT}/config/$1.json && echo "FOUND" || echo "NOT_FOUND"`

If all validations pass:

**Configuration:** @${CLAUDE_PLUGIN_ROOT}/config/$1.json

**Execute build:** !`bash ${CLAUDE_PLUGIN_ROOT}/scripts/build.sh $1 2>&1`

**Validation results:** !`bash ${CLAUDE_PLUGIN_ROOT}/scripts/validate-build.sh $1 2>&1`

Report build status and any issues.

If validations fail:
- Explain which validation failed
- Provide expected values/locations
- Suggest corrective actions
- Document troubleshooting steps
```

**Key features:**
- Input validation
- Resource existence checks
- Error handling
- Helpful error messages
- Graceful failure handling
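
A condition written in prose is only as strong as whatever honors it. A stricter option is to enforce the three validations in shell, so the build cannot start on bad input. The paths below come from the example; the `guarded_build` function, its messages, and the stub scripts are assumptions.

```bash
#!/usr/bin/env bash
# Hypothetical gate: build only if the argument, script, and config all check out.
guarded_build() {
  local root="$1" target="$2"
  case "$target" in
    dev|staging|prod) ;;
    *) echo "INVALID: expected dev, staging, or prod"; return 1 ;;
  esac
  if [ ! -f "$root/scripts/build.sh" ]; then
    echo "MISSING: scripts/build.sh"
    return 1
  fi
  if [ ! -f "$root/config/$target.json" ]; then
    echo "NOT_FOUND: config/$target.json"
    return 1
  fi
  # Validate the build only if the build itself succeeded.
  bash "$root/scripts/build.sh" "$target" 2>&1 &&
    bash "$root/scripts/validate-build.sh" "$target" 2>&1
}

# Demo with stub scripts and a config for dev only.
root="$(mktemp -d)"
mkdir -p "$root/scripts" "$root/config"
echo 'echo "built $1"' > "$root/scripts/build.sh"
echo 'echo "validated $1"' > "$root/scripts/validate-build.sh"
echo '{}' > "$root/config/dev.json"

guarded_build "$root" dev           # prints "built dev" then "validated dev"
guarded_build "$root" qa || true    # prints "INVALID: expected dev, staging, or prod"
guarded_build "$root" prod || true  # prints "NOT_FOUND: config/prod.json"
```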

---

## 10. Environment-Aware Command

**Use case:** Command that adapts behavior based on environment

**File:** `commands/run-checks.md`

```markdown
---
description: Run environment-appropriate checks
argument-hint: [environment]
allowed-tools: Bash(*), Read
---

Environment: $1

Load environment configuration: @${CLAUDE_PLUGIN_ROOT}/config/$1-checks.json

Determine check level: !`echo "$1" | grep -E "^prod$" && echo "FULL" || echo "BASIC"`

**For production environment:**
- Full test suite: !`bash ${CLAUDE_PLUGIN_ROOT}/scripts/test-full.sh`
- Security scan: !`bash ${CLAUDE_PLUGIN_ROOT}/scripts/security-scan.sh`
- Performance audit: !`bash ${CLAUDE_PLUGIN_ROOT}/scripts/perf-check.sh`
- Compliance check: !`bash ${CLAUDE_PLUGIN_ROOT}/scripts/compliance.sh`

**For non-production environments:**
- Basic tests: !`bash ${CLAUDE_PLUGIN_ROOT}/scripts/test-basic.sh`
- Quick lint: !`bash ${CLAUDE_PLUGIN_ROOT}/scripts/lint.sh`

Analyze results based on environment requirements:

**Production:** All checks must pass with zero critical issues
**Staging:** No critical issues, warnings acceptable
**Development:** Focus on blocking issues only

Report status and recommend proceed/block decision.
```

**Key features:**
- Environment-aware logic
- Conditional execution
- Different validation levels
- Appropriate reporting per environment
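
The branching can also live in shell, which makes it deterministic. Below is a minimal sketch using the script names from the example; the `checks_for` and `run_checks` functions, the output format, and the stub scripts are assumptions.

```bash
#!/usr/bin/env bash
# Hypothetical mapping from environment name to the scripts it requires.
checks_for() {
  case "$1" in
    prod) echo "test-full security-scan perf-check compliance" ;;
    *)    echo "test-basic lint" ;;
  esac
}

# Hypothetical runner: execute every check for environment $2 and count failures.
run_checks() {
  local root="$1" check failed=0
  for check in $(checks_for "$2"); do
    if bash "$root/scripts/$check.sh" 2>&1; then
      echo "PASS: $check"
    else
      echo "FAIL: $check"
      failed=$((failed + 1))
    fi
  done
  echo "failed: $failed"
}

# Demo with stubs for the non-production checks only.
root="$(mktemp -d)"
mkdir -p "$root/scripts"
echo 'exit 0' > "$root/scripts/test-basic.sh"
echo 'exit 1' > "$root/scripts/lint.sh"

run_checks "$root" staging
# PASS: test-basic
# FAIL: lint
# failed: 1
```

The runner continues past failures on purpose, so the proceed/block decision can be based on the full set of results.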

---

## Common Patterns Summary

### Pattern: Plugin Script Execution
```markdown
!`node "${CLAUDE_PLUGIN_ROOT}/scripts/script-name.js" "$1"`
```
Use for: Running plugin-provided Node.js scripts

### Pattern: Plugin Configuration Loading
```markdown
@${CLAUDE_PLUGIN_ROOT}/config/config-name.json
```
Use for: Loading plugin configuration files

### Pattern: Plugin Template Usage
```markdown
@${CLAUDE_PLUGIN_ROOT}/templates/template-name.md
```
Use for: Using plugin templates for generation

### Pattern: Agent Invocation
```markdown
Launch the [agent-name] agent for [task description].
```
Use for: Delegating complex tasks to plugin agents

### Pattern: Skill Reference
```markdown
Use the [skill-name] skill to ensure [requirements].
```
Use for: Leveraging plugin skills for specialized knowledge

### Pattern: Input Validation
```markdown
Validate input: !`echo "$1" | grep -E "^pattern$" && echo "OK" || echo "ERROR"`
```
Use for: Validating command arguments
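
Whether `grep` is given `-q` changes what ends up in the prompt. This small sketch compares the two forms; the `noisy` and `quiet` helpers and the `dev|prod` pattern are assumptions for illustration.

```bash
#!/usr/bin/env bash
# Hypothetical helper without -q: grep also prints the matched line.
noisy() { echo "$1" | grep -E '^(dev|prod)$' && echo "OK" || echo "ERROR"; }

# Hypothetical helper with -q: only the status word is printed.
quiet() { echo "$1" | grep -qE '^(dev|prod)$' && echo "OK" || echo "ERROR"; }

noisy dev  # prints "dev" then "OK"
quiet dev  # prints "OK"
quiet qa   # prints "ERROR"
```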

### Pattern: Resource Validation
```markdown
Check exists: !`test -f "${CLAUDE_PLUGIN_ROOT}/path/file" && echo "YES" || echo "NO"`
```
Use for: Verifying required plugin files exist

---

## Development Tips

### Testing Plugin Commands

1. **Test with plugin installed:**
   ```bash
   cd /path/to/plugin
   claude /command-name args
   ```

2. **Verify `${CLAUDE_PLUGIN_ROOT}` expansion:**
   ```markdown
   # Add debug output to command
   !`echo "Plugin root: ${CLAUDE_PLUGIN_ROOT}"`
   ```

3. **Test across different working directories:**
   ```bash
   cd /tmp && claude /command-name
   cd /other/project && claude /command-name
   ```

4. **Validate resource availability:**
   ```markdown
   # List the plugin's resource directories from inside a command
   !`ls -la "${CLAUDE_PLUGIN_ROOT}/scripts/"`
   !`ls -la "${CLAUDE_PLUGIN_ROOT}/config/"`
   ```
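
The resource check can be automated by extracting every `${CLAUDE_PLUGIN_ROOT}` path from a command file and testing it against the plugin directory. This is a sketch, assuming paths contain only letters, digits, and `._/-`; the `check_references` helper and the demo files are hypothetical.

```bash
#!/usr/bin/env bash
# Hypothetical helper: report whether each path referenced in command file $2
# exists under plugin root $1.
check_references() {
  local root="$1"
  # Assumption: referenced paths use only the characters in this bracket set.
  grep -oE '\$\{CLAUDE_PLUGIN_ROOT\}/[A-Za-z0-9._/-]+' "$2" |
    sed 's|^[^/]*/||' |
    sort -u |
    while IFS= read -r rel; do
      if [ -e "$root/$rel" ]; then
        echo "OK: $rel"
      else
        echo "MISSING: $rel"
      fi
    done
}

# Demo command with one valid and one broken reference.
root="$(mktemp -d)"
mkdir -p "$root/commands" "$root/scripts"
touch "$root/scripts/lint.sh"
cat > "$root/commands/demo.md" <<'EOF'
!`bash "${CLAUDE_PLUGIN_ROOT}/scripts/lint.sh"`
@${CLAUDE_PLUGIN_ROOT}/config/missing.json
EOF

check_references "$root" "$root/commands/demo.md"
# MISSING: config/missing.json
# OK: scripts/lint.sh
```

For dynamic paths such as `config/$1.json`, the match stops at `$`, so only the portion before the argument is checked.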

### Common Mistakes to Avoid

1. **Using relative paths instead of `${CLAUDE_PLUGIN_ROOT}`:**
   ```markdown
   # Wrong - depends on the current working directory
   !`node ./scripts/analyze.js`

   # Correct
   !`node "${CLAUDE_PLUGIN_ROOT}/scripts/analyze.js"`
   ```

2. **Forgetting to allow required tools:**
   ```markdown
   # Wrong - no allowed-tools entry, so this fails without Bash permission
   !`bash script.sh`

   # Correct
   ---
   allowed-tools: Bash(*)
   ---
   !`bash "${CLAUDE_PLUGIN_ROOT}/scripts/script.sh"`
   ```

3. **Not validating inputs:**
   ```markdown
   # Risky - no validation
   Deploy to $1 environment

   # Better - with validation
   Validate: !`echo "$1" | grep -E "^(dev|staging|prod)$" || echo "INVALID"`
   Deploy to $1 environment (if valid)
   ```

4. **Hardcoding plugin paths:**
   ```markdown
   # Wrong - breaks on different installations
   @/home/user/.claude/plugins/my-plugin/config.json

   # Correct - works everywhere
   @${CLAUDE_PLUGIN_ROOT}/config.json
   ```
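
Mistakes 1, 2, and 4 can be caught with simple text checks before release. The `lint_command` helper below is a hypothetical sketch, and its patterns are heuristics that may miss cases or flag legitimate lines; missing input validation still needs a manual review.

```bash
#!/usr/bin/env bash
# Hypothetical linter: print one warning per mistake detected in command file $1.
lint_command() {
  local file="$1"
  # Assumed heuristic: a "./" argument inside a ! command is a relative path.
  if grep -qE '!`[^`]* \./' "$file"; then
    echo "WARN: relative script path"
  fi
  # A ! command is present but no allowed-tools line mentions Bash.
  if grep -q '!`' "$file" && ! grep -qE '^allowed-tools:.*Bash' "$file"; then
    echo "WARN: missing Bash in allowed-tools"
  fi
  # Assumed heuristic: home-directory prefixes indicate a hardcoded path.
  if grep -qE '/(home|Users)/' "$file"; then
    echo "WARN: hardcoded install path"
  fi
}

# Demo command containing all three mistakes.
work="$(mktemp -d)"
cat > "$work/bad.md" <<'EOF'
!`node ./scripts/analyze.js`
@/home/user/.claude/plugins/my-plugin/config.json
EOF

lint_command "$work/bad.md"
# WARN: relative script path
# WARN: missing Bash in allowed-tools
# WARN: hardcoded install path
```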

---

For detailed plugin-specific features, see `references/plugin-features-reference.md`.
For general command development, see the main `SKILL.md`.
