# Simple Command Examples

Basic slash command patterns for common use cases.

**Important:** All examples below are written as instructions FOR Claude (agent consumption), not messages TO users. Commands tell Claude what to do; they do not tell users what will happen.

## Example 1: Code Review Command

**File:** `.claude/commands/review.md`

```markdown
---
description: Review code for quality and issues
allowed-tools: Read, Bash(git:*)
---

Review the code in this repository for:

1. **Code Quality:**
   - Readability and maintainability
   - Consistent style and formatting
   - Appropriate abstraction levels

2. **Potential Issues:**
   - Logic errors or bugs
   - Edge cases not handled
   - Performance concerns

3. **Best Practices:**
   - Design patterns used correctly
   - Error handling present
   - Documentation adequate

Provide specific feedback with file and line references.
```

**Usage:**
```
> /review
```

---

## Example 2: Security Review Command

**File:** `.claude/commands/security-review.md`

```markdown
---
description: Review code for security vulnerabilities
allowed-tools: Read, Grep
model: sonnet
---

Perform a comprehensive security review, checking for:

**Common Vulnerabilities:**
- SQL injection risks
- Cross-site scripting (XSS)
- Authentication/authorization issues
- Insecure data handling
- Hardcoded secrets or credentials

**Security Best Practices:**
- Input validation present
- Output encoding correct
- Secure defaults used
- Error messages safe
- Logging appropriate (no sensitive data)

For each issue found:
- File and line number
- Severity (Critical/High/Medium/Low)
- Description of vulnerability
- Recommended fix

Prioritize issues by severity.
```

**Usage:**
```
> /security-review
```

---

## Example 3: Test Command with File Argument

**File:** `.claude/commands/test-file.md`

```markdown
---
description: Run tests for specific file
argument-hint: [test-file]
allowed-tools: Bash(npm:*), Bash(jest:*)
---

Run tests for $1:

Test execution: !`npm test $1`

Analyze results:
- Tests passed/failed
- Code coverage
- Performance issues
- Flaky tests

If failures found, suggest fixes based on error messages.
```

**Usage:**
```
> /test-file src/utils/helpers.test.ts
```
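
This command asks Claude to analyze code coverage, but a test run may not print any unless coverage is enabled. A minimal variant, assuming the project's `npm test` script runs Jest; the file name `test-coverage.md` is hypothetical.

**File:** `.claude/commands/test-coverage.md`

```markdown
---
description: Run tests for a file with coverage
argument-hint: [test-file]
allowed-tools: Bash(npm:*)
---

<!-- Hypothetical command. Assumes the "test" script in package.json runs Jest. -->
<!-- The separator before the file path makes npm forward the coverage flag to the script. -->

Test output: !`npm test -- $1 --coverage`

Using the output above:
- List failing tests and the likely cause of each failure
- List uncovered lines worth testing next
```

Other test runners may use a different coverage flag, so adjust it to match the project.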

---

## Example 4: Documentation Generator

**File:** `.claude/commands/document.md`

```markdown
---
description: Generate documentation for file
argument-hint: [source-file]
---

Generate comprehensive documentation for @$1

Include:

**Overview:**
- Purpose and responsibility
- Main functionality
- Dependencies

**API Documentation:**
- Function/method signatures
- Parameter descriptions with types
- Return values with types
- Exceptions/errors thrown

**Usage Examples:**
- Basic usage
- Common patterns
- Edge cases

**Implementation Notes:**
- Algorithm complexity
- Performance considerations
- Known limitations

Format as Markdown suitable for project documentation.
```

**Usage:**
```
> /document src/api/users.ts
```

---

## Example 5: Git Status Summary

**File:** `.claude/commands/git-status.md`

```markdown
---
description: Summarize Git repository status
allowed-tools: Bash(git:*)
---

Repository Status Summary:

**Current Branch:** !`git branch --show-current`

**Status:** !`git status --short`

**Recent Commits:** !`git log --oneline -5`

**Remote Status:** !`git fetch && git status -sb`

Provide:
- Summary of changes
- Suggested next actions
- Any warnings or issues
```

**Usage:**
```
> /git-status
```

---

## Example 6: Deployment Command

**File:** `.claude/commands/deploy.md`

```markdown
---
description: Deploy to specified environment
argument-hint: [environment] [version]
allowed-tools: Bash(kubectl:*), Read
---

Deploy to $1 environment using version $2

**Pre-deployment Checks:**
1. Verify $1 configuration exists
2. Check version $2 is valid
3. Verify cluster accessibility: !`kubectl cluster-info`

**Deployment Steps:**
1. Update deployment manifest with version $2
2. Apply configuration to $1
3. Monitor rollout status
4. Verify pod health
5. Run smoke tests

**Rollback Plan:**
Document current version for rollback if issues occur.

Proceed with deployment? (yes/no)
```

**Usage:**
```
> /deploy staging v1.2.3
```
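
To see how positional arguments and inline bash combine, here is a rough sketch of how the opening of the prompt might look to Claude for this invocation. It assumes `$1` and `$2` are replaced as plain text and that the inline bash call is replaced by its output; the bracketed text is a placeholder, not real output.

```markdown
<!-- Illustrative expansion of: /deploy staging v1.2.3 -->
<!-- Assumption: arguments are substituted verbatim, in order. -->

Deploy to staging environment using version v1.2.3

**Pre-deployment Checks:**
1. Verify staging configuration exists
2. Check version v1.2.3 is valid
3. Verify cluster accessibility: [placeholder: output of kubectl cluster-info]
```

Because substitution is positional, swapping the two arguments would produce a prompt that treats the version as the environment, which is why the `argument-hint` order matters.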

---

## Example 7: Comparison Command

**File:** `.claude/commands/compare-files.md`

```markdown
---
description: Compare two files
argument-hint: [file1] [file2]
---

Compare @$1 with @$2

**Analysis:**

1. **Differences:**
   - Lines added
   - Lines removed
   - Lines modified

2. **Functional Changes:**
   - Breaking changes
   - New features
   - Bug fixes
   - Refactoring

3. **Impact:**
   - Affected components
   - Required updates elsewhere
   - Migration requirements

4. **Recommendations:**
   - Code review focus areas
   - Testing requirements
   - Documentation updates needed

Present as structured comparison report.
```

**Usage:**
```
> /compare-files src/old-api.ts src/new-api.ts
```

---

## Example 8: Quick Fix Command

**File:** `.claude/commands/quick-fix.md`

```markdown
---
description: Quick fix for common issues
argument-hint: [issue-description]
model: haiku
---

Quickly fix: $ARGUMENTS

**Approach:**
1. Identify the issue
2. Find relevant code
3. Propose fix
4. Explain solution

Focus on:
- Simple, direct solution
- Minimal changes
- Following existing patterns
- No breaking changes

Provide code changes with file paths and line numbers.
```

**Usage:**
```
> /quick-fix button not responding to clicks
> /quick-fix typo in error message
```
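
This command uses `$ARGUMENTS` rather than `$1` because the issue description is free text spanning several words. A throwaway command can make the difference visible; this is a sketch, the file name `show-args.md` is hypothetical, and splitting on whitespace is an assumption worth confirming in your setup.

**File:** `.claude/commands/show-args.md`

```markdown
---
description: Show how arguments are substituted
argument-hint: [any text]
---

<!-- Hypothetical debugging command. Assumes positional arguments split on whitespace. -->

Repeat the following values back exactly as written, one per line:

- All arguments: "$ARGUMENTS"
- First argument: "$1"
- Second argument: "$2"
```

Under that assumption, `/show-args button not responding` would give the whole phrase for `$ARGUMENTS` but only `button` for `$1`.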

---

## Example 9: Research Command

**File:** `.claude/commands/research.md`

```markdown
---
description: Research best practices for topic
argument-hint: [topic]
model: sonnet
---

Research best practices for: $ARGUMENTS

**Coverage:**

1. **Current State:**
   - How we currently handle this
   - Existing implementations

2. **Industry Standards:**
   - Common patterns
   - Recommended approaches
   - Tools and libraries

3. **Comparison:**
   - Our approach vs standards
   - Gaps or improvements needed
   - Migration considerations

4. **Recommendations:**
   - Concrete action items
   - Priority and effort estimates
   - Resources for implementation

Provide actionable guidance based on research.
```

**Usage:**
```
> /research error handling in async operations
> /research API authentication patterns
```

---

## Example 10: Explain Code Command

**File:** `.claude/commands/explain.md`

```markdown
---
description: Explain how code works
argument-hint: [file-or-function]
---

Explain @$1 in detail

**Explanation Structure:**

1. **Overview:**
   - What it does
   - Why it exists
   - How it fits into the system

2. **Step-by-Step:**
   - Line-by-line walkthrough
   - Key algorithms or logic
   - Important details

3. **Inputs and Outputs:**
   - Parameters and types
   - Return values
   - Side effects

4. **Edge Cases:**
   - Error handling
   - Special cases
   - Limitations

5. **Usage Examples:**
   - How to call it
   - Common patterns
   - Integration points

Explain at a level appropriate for a junior engineer.
```

**Usage:**
```
> /explain src/utils/cache.ts
> /explain AuthService.login
```

---

## Key Patterns

### Pattern 1: Read-Only Analysis

```markdown
---
allowed-tools: Read, Grep
---

Analyze but don't modify...
```

**Use for:** Code review, documentation, analysis
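
One possible complete version of this pattern, assuming the project marks pending work with `TODO` and `FIXME` comments. The task is hypothetical and only illustrates the shape.

```markdown
---
description: List TODO and FIXME comments
allowed-tools: Read, Grep
---

<!-- Hypothetical task. Assumes TODO and FIXME are the markers in use. -->

Search the repository for TODO and FIXME comments.

For each match, report the file, line number, and a one-line summary.
Group the results by directory.

Do not modify any files.
```

Stating "do not modify" in the body makes the intent explicit instead of relying on the tool list alone.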

### Pattern 2: Git Operations

```markdown
---
allowed-tools: Bash(git:*)
---

!`git status`
Analyze and suggest...
```

**Use for:** Repository status, commit analysis
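
`Bash(git:*)` covers every git subcommand, including ones that change the repository. A sketch of a narrower version, assuming `allowed-tools` accepts subcommand prefixes such as `Bash(git diff:*)`; the commit-message task is hypothetical.

```markdown
---
description: Suggest a commit message for staged changes
allowed-tools: Bash(git diff:*), Bash(git log:*)
---

<!-- Hypothetical task. Assumes subcommand prefixes are valid in allowed-tools. -->

Staged changes: !`git diff --cached`

Recent commits, for style reference: !`git log --oneline -5`

Suggest a commit message that matches the style of the recent commits.
If nothing is staged, say so instead.
```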

### Pattern 3: Single Argument

```markdown
---
argument-hint: [target]
---

Process $1...
```

**Use for:** File operations, targeted actions
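
The single argument does not have to be a file path. A minimal sketch that takes a symbol name instead; the task and the `[symbol]` hint are hypothetical.

```markdown
---
description: Find usages of a symbol
argument-hint: [symbol]
allowed-tools: Read, Grep
---

<!-- Hypothetical task. Assumes the argument is one identifier with no spaces. -->

Find every usage of $1 in this repository.

Separate the definition from the call sites, and give a file and line number for each.
```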

### Pattern 4: Multiple Arguments

```markdown
---
argument-hint: [source] [target] [options]
---

Process $1 to $2 with $3...
```

**Use for:** Workflows, deployments, comparisons
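
A sketch of the same three-slot layout with a concrete task filled in. The port-a-file task and the `keep-comments` option are hypothetical, and it assumes an omitted argument leaves the third slot without a usable value.

```markdown
---
description: Port a source file to a new location and language
argument-hint: [source] [target] [options]
---

<!-- Hypothetical task; "keep-comments" is a made-up option for illustration. -->

Port @$1 to $2, inferring the target language from the file extension.

Option: "$3"
- If the option is keep-comments, carry over all existing comments
- Otherwise, keep only comments that still apply to the ported code
```

The source uses `@` because the file already exists, while the target is a plain path because it has yet to be created.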

### Pattern 5: Fast Execution

```markdown
---
model: haiku
---

Quick simple task...
```

**Use for:** Simple, repetitive commands
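
A minimal sketch of a task narrow enough that a faster model is likely sufficient. The spell-check task is hypothetical.

```markdown
---
description: List spelling mistakes in a file
argument-hint: [file]
model: haiku
---

<!-- Hypothetical task. Assumes the argument is a path to a text or source file. -->

List the spelling mistakes in @$1.

Give the line number, the misspelled word, and the correction.
Ignore code identifiers.
```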

### Pattern 6: File Comparison

```markdown
Compare @$1 with @$2...
```

**Use for:** Diff analysis, migration planning
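
For the migration planning case, one possible shape is to name the role of each file so the direction of the comparison is unambiguous. The task and argument names are hypothetical.

```markdown
---
description: Plan a migration between two config files
argument-hint: [old-config] [new-config]
---

<!-- Hypothetical task. Assumes both arguments are paths to existing files. -->

Old configuration: @$1
New configuration: @$2

List the keys that were added, removed, or changed.
Then propose an ordered set of steps for migrating from old to new.
```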

### Pattern 7: Context Gathering

```markdown
---
allowed-tools: Bash(git:*), Read
---

Context: !`git status`
Files: @file1 @file2

Analyze...
```

**Use for:** Decisions that need both repository state and file contents
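
A sketch with the placeholders swapped for concrete inputs, assuming a project that has `package.json` and `README.md` at its root. The documentation check is a hypothetical task.

```markdown
---
description: Check whether the README needs updating
allowed-tools: Bash(git:*), Read
---

<!-- Hypothetical task. Assumes package.json and README.md exist at the project root. -->

Uncommitted changes: !`git diff --stat HEAD`
Files: @package.json @README.md

Decide whether the uncommitted changes make any part of the README out of date.
Name each affected section and explain why.
```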

## Tips for Writing Simple Commands

1. **Start basic:** Give each command a single responsibility and a clear purpose
2. **Add complexity gradually:** Start without frontmatter and add fields only as needed
3. **Test incrementally:** Verify each feature works before adding the next
4. **Use descriptive names:** The command name should indicate its purpose
5. **Document arguments:** Use `argument-hint` whenever a command takes arguments
6. **Provide examples:** Show usage in comments
7. **Handle errors:** Tell Claude what to do when arguments or files are missing
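
Tips 5 through 7 can be combined in one small command. This is a sketch: the file name `summarize.md` and the sample path are hypothetical.

**File:** `.claude/commands/summarize.md`

```markdown
---
description: Summarize a file
argument-hint: [file]
allowed-tools: Read
---

<!-- Usage (hypothetical path): /summarize src/index.ts -->

Target file: "$1"

1. If no target file was given, ask the user which file to summarize and stop.
2. If the file cannot be read, report that and stop.
3. Otherwise, read the file and summarize its purpose in five bullet points or fewer.
```

The path is passed as plain text rather than with `@` so that Claude can check the value before trying to read it.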
