# Advanced Workflow Patterns

Multi-step command sequences and composition patterns for complex workflows.

## Overview

Advanced workflows combine multiple commands, coordinate state across invocations, and create sophisticated automation sequences. These patterns enable building complex functionality from simple command building blocks.

## Multi-Step Command Patterns

### Sequential Workflow Command

Commands that guide users through multi-step processes:

```markdown
---
description: Complete PR review workflow
argument-hint: [pr-number]
allowed-tools: Bash(gh:*), Read, Grep
---

# PR Review Workflow for #$1

## Step 1: Fetch PR Details
!`gh pr view $1 --json title,body,author,files`

## Step 2: Review Files
Files changed: !`gh pr diff $1 --name-only`

For each file:
- Check code quality
- Verify tests exist
- Review documentation

## Step 3: Run Checks
Test status: !`gh pr checks $1`

Verify:
- All tests passing
- No merge conflicts
- CI/CD successful

## Step 4: Provide Feedback

Summarize:
- Issues found (critical/minor)
- Suggestions for improvement
- Approval recommendation

Would you like to:
1. Approve PR
2. Request changes
3. Leave comments only

Reply with your choice and I'll help complete the action.
```

**Key features:**
- Numbered steps for clarity
- Bash execution for context
- Decision points for user input
- Next action suggestions

### State-Carrying Workflow

Commands that maintain state between invocations:

```markdown
---
description: Initialize deployment workflow
allowed-tools: Write, Bash(git:*)
---

# Initialize Deployment

Creating deployment tracking file...

Current branch: !`git branch --show-current`
Latest commit: !`git log -1 --format=%H`

Deployment state saved to `.claude/deployment-state.local.md`:

\`\`\`markdown
---
initialized: true
branch: $(git branch --show-current)
commit: $(git log -1 --format=%H)
timestamp: $(date -u +%Y-%m-%dT%H:%M:%SZ)
status: initialized
---

# Deployment Tracking

Branch: $(git branch --show-current)
Started: $(date)

Next steps:
1. Run tests: /deploy-test
2. Build: /deploy-build
3. Deploy: /deploy-execute
\`\`\`

State saved. Run `/deploy-test` to continue.
```

**Next command** (`/deploy-test`):
```markdown
---
description: Run deployment tests
allowed-tools: Read, Bash(npm:*)
---

Reading deployment state from `.claude/deployment-state.local.md`...

Running tests: !`npm test`

Updating state to 'tested'...

Tests complete. Run `/deploy-build` to continue.
```

**Pattern benefits:**
- Persistent state across commands
- Clear workflow progression
- Safety checkpoints
- Resume capability
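
Shell substitutions such as `$(date)` only expand inside a shell, so one option is to let a script write the state file. A minimal sketch, assuming a hypothetical `init_state` helper and placeholder branch and commit values:

```shell
#!/bin/sh
# init_state FILE BRANCH COMMIT (hypothetical helper): write the initial state file.
init_state() {
  mkdir -p "$(dirname "$1")" || return 1
  # The here-document delimiter is unquoted, so $2, $3, and $(date) are expanded.
  cat > "$1" <<EOF
---
initialized: true
branch: $2
commit: $3
timestamp: $(date -u +%Y-%m-%dT%H:%M:%SZ)
status: initialized
---
EOF
}

# Demo with placeholder values in a temporary directory.
state="$(mktemp -d)/.claude/deployment-state.local.md"
init_state "$state" feature/new-api abc123def
cat "$state"
```

In a repository, the branch and commit arguments would come from `git branch --show-current` and `git log -1 --format=%H`.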

### Conditional Workflow Branching

Commands that adapt based on conditions:

```markdown
---
description: Smart deployment workflow
argument-hint: [environment]
allowed-tools: Bash(git:*), Bash(npm:*), Read
---

# Deploy to $1

## Pre-flight Checks

Branch: !`git branch --show-current`
Status: !`git status --short`

**Checking conditions:**

1. Branch status:
   - If main/master: Require approval
   - If feature branch: Warning about target
   - If hotfix: Fast-track process

2. Tests:
   !`npm test`
   - If tests fail: STOP - fix tests first
   - If tests pass: Continue

3. Environment:
   - If $1 = 'production': Extra validation
   - If $1 = 'staging': Standard process
   - If $1 = 'dev': Minimal checks

**Workflow decision:**
Based on above, proceeding with: [determined workflow]

[Conditional steps based on environment and status]

Ready to deploy? (yes/no)
```
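
When the decision must be the same every time, the three conditions can be evaluated in a script and handed to Claude as a single line. A minimal sketch; the `choose_workflow` name, the `hotfix/` branch prefix, and treating every other branch as a feature branch are assumptions:

```shell
#!/bin/sh
# choose_workflow BRANCH ENV TESTS (hypothetical helper); TESTS is "pass" or "fail".
choose_workflow() {
  # Failing tests override every other condition.
  if [ "$3" != pass ]; then
    echo "stop: fix tests first"
    return 1
  fi
  case "$1" in
    main|master) gate="require approval" ;;
    hotfix/*)    gate="fast-track" ;;        # assumed branch naming convention
    *)           gate="warn about target" ;; # assumed: any other branch is a feature branch
  esac
  case "$2" in
    production) checks="extra validation" ;;
    staging)    checks="standard process" ;;
    dev)        checks="minimal checks" ;;
    *)          echo "stop: unknown environment"; return 1 ;;
  esac
  echo "$gate; $checks"
}

choose_workflow main production pass  # prints "require approval; extra validation"
```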

## Command Composition Patterns

### Command Chaining

Commands designed to work together:

```markdown
---
description: Prepare for code review
---

# Prepare Code Review

Running preparation sequence:

1. Format code: /format-code
2. Run linter: /lint-code
3. Run tests: /test-all
4. Generate coverage: /coverage-report
5. Create review summary: /review-summary

This is a meta-command. After completing each step above,
I'll compile results and prepare comprehensive review materials.

Starting sequence...
```

**Individual commands** each do one job:
- `/format-code` - Formats only
- `/lint-code` - Lints only
- `/test-all` - Runs tests only

**Composition command** orchestrates them.
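
The orchestration logic is "run each step in order, stop at the first failure". A minimal sketch of that control flow, with hypothetical shell functions standing in for the individual commands:

```shell
#!/bin/sh
# run_chain STEP... (hypothetical helper): run steps in order, stop at the first failure.
run_chain() {
  for step in "$@"; do
    if "$step"; then
      echo "ok: $step"
    else
      echo "failed: $step"
      return 1
    fi
  done
}

# Stubs standing in for real steps; lint_code is made to fail on purpose.
format_code() { true; }
lint_code() { false; }
test_all() { true; }

run_chain format_code lint_code test_all || echo "chain stopped"
```

Because `lint_code` fails, `test_all` never runs.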

### Pipeline Pattern

Commands that process output from previous commands:

```markdown
---
description: Analyze test failures
---

# Analyze Test Failures

## Step 1: Get test results
(Run /test-all first if not done)

Reading test output...

## Step 2: Categorize failures
- Flaky tests (random failures)
- Consistent failures
- New failures vs existing

## Step 3: Prioritize
Rank by:
- Impact (critical path vs edge case)
- Frequency (always fails vs sometimes)
- Effort (quick fix vs major work)

## Step 4: Generate fix plan
For each failure:
- Root cause hypothesis
- Suggested fix approach
- Estimated effort

Would you like me to:
1. Fix highest priority failure
2. Generate detailed fix plans for all
3. Create GitHub issues for each
```
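
Telling flaky failures from consistent ones requires results from more than one run. A minimal sketch of that part of Step 2, assuming a hypothetical input format of one `name pass|fail` line per test per run:

```shell
#!/bin/sh
# categorize (hypothetical helper): read "name pass|fail" lines (assumed format) on stdin.
# A test that failed in every run is consistent; one that failed in some runs is flaky.
categorize() {
  awk '
    { runs[$1]++; if ($2 == "fail") fails[$1]++ }
    END {
      for (t in fails) {
        kind = (fails[t] == runs[t]) ? "consistent" : "flaky"
        print kind, t
      }
    }
  ' | sort
}

# Two runs of three made-up tests.
printf '%s\n' 'login fail' 'cart pass' 'search fail' \
              'login fail' 'cart pass' 'search pass' | categorize
```

Tests that never failed (`cart` here) are left out of the output.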

### Parallel Execution Pattern

Commands that coordinate multiple simultaneous operations:

```markdown
---
description: Run comprehensive validation
allowed-tools: Bash(*), Read
---

# Comprehensive Validation

Running validations in parallel...

Starting:
- Code quality checks
- Security scanning
- Dependency audit
- Performance profiling

This will take 2-3 minutes. I'll monitor all processes
and report when complete.

[Poll each process and report progress]

All validations complete. Summary:
- Quality: PASS (0 issues)
- Security: WARN (2 minor issues)
- Dependencies: PASS
- Performance: PASS (baseline met)

Details:
[Collated results from all checks]
```
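
A minimal sketch using background jobs and `wait`; `run_parallel`, the two stub checks, and the `.log`/`.status` file layout are assumptions:

```shell
#!/bin/sh
# run_parallel LOGDIR CHECK... (hypothetical helper): run all checks concurrently.
run_parallel() {
  logs=$1
  shift
  for check in "$@"; do
    # Each job writes to its own files, so outputs never interleave.
    (
      if "$check" > "$logs/$check.log" 2>&1; then echo PASS; else echo FAIL; fi \
        > "$logs/$check.status"
    ) &
  done
  wait  # block until every background job has exited
  for check in "$@"; do
    echo "$check: $(cat "$logs/$check.status")"
  done
}

# Stubs standing in for real tools.
quality() { echo "no issues"; }
security() { echo "issues found"; return 1; }

run_parallel "$(mktemp -d)" quality security
```

The summary is printed in argument order regardless of which check finishes first, and the `.log` files supply the details.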

## Workflow State Management

### Using .local.md Files

Store workflow state in a plugin-specific file such as `.claude/plugin-name-workflow.local.md`:

```markdown
---
workflow: deployment
stage: testing
started: 2025-01-15T10:30:00Z
environment: staging
branch: feature/new-api
commit: abc123def
tests_passed: false
build_complete: false
---

# Deployment Workflow State

Current stage: Testing
Started: 2025-01-15 10:30 UTC

Completed steps:
- ✅ Validation
- ✅ Branch check
- ⏳ Testing (in progress)

Pending steps:
- Build
- Deploy
- Smoke tests
```

**Reading state in commands:**

```markdown
---
description: Continue deployment workflow
allowed-tools: Read, Write
---

Reading workflow state from .claude/plugin-name-workflow.local.md...

Current stage: @.claude/plugin-name-workflow.local.md

[Parse YAML frontmatter to determine next step]

Next action based on state: [determined action]
```
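
An `@` reference includes the whole file; a script can extract a single field instead. A minimal sketch, assuming flat `key: value` frontmatter and a hypothetical `state_get` helper (it is not a general YAML parser):

```shell
#!/bin/sh
# state_get FILE KEY (hypothetical helper): print one frontmatter value.
# Assumes flat "key: value" lines between the first two "---" markers.
state_get() {
  awk -v key="$2" '
    /^---$/ { if (++fence == 2) exit; next }
    fence == 1 && index($0, key ": ") == 1 {
      print substr($0, length(key) + 3)  # skip the key, the colon, and the space
      exit
    }
  ' "$1"
}

state=$(mktemp)
printf '%s\n' '---' 'stage: testing' 'started: 2025-01-15T10:30:00Z' '---' \
              'note: body text' > "$state"

state_get "$state" stage  # prints "testing"
```

Parsing stops at the closing `---`, so lines in the body are never mistaken for state.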

### Workflow Recovery

Handle interrupted workflows:

```markdown
---
description: Resume deployment workflow
allowed-tools: Read
---

# Resume Deployment

Checking for interrupted workflow...

State file: @.claude/plugin-name-workflow.local.md

**Workflow found:**
- Started: [timestamp]
- Environment: [env]
- Last completed: [step]

**Recovery options:**
1. Resume from last step
2. Restart from beginning
3. Abort and clean up

Which would you like? (1/2/3)
```
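
A resume command needs two facts: whether a state file exists, and which step finished last. A minimal sketch, assuming completed steps are listed in order with the `- ✅` prefix from the state file format; `resume_status` is a hypothetical name:

```shell
#!/bin/sh
# resume_status FILE (hypothetical helper): report the last completed step.
resume_status() {
  if [ ! -f "$1" ]; then
    echo "no workflow found"
    return 0
  fi
  # Assumes completed steps appear in order, so the last match is the latest.
  last=$(sed -n 's/^- ✅ //p' "$1" | tail -n 1)
  echo "last completed: ${last:-none}"
}

state=$(mktemp)
printf '%s\n' '- ✅ Validation' '- ✅ Branch check' '- ⏳ Testing (in progress)' > "$state"

resume_status "$state"  # prints "last completed: Branch check"
```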

## Workflow Coordination Patterns

### Cross-Command Communication

Commands that signal each other:

```markdown
---
description: Mark feature complete
allowed-tools: Write
---

# Mark Feature Complete

Writing completion marker...

Creating: .claude/feature-complete.flag

This signals other commands that feature is ready for:
- Integration testing (/integration-test will auto-detect)
- Documentation generation (/docs-generate will include)
- Release notes (/release-notes will add)

Feature marked complete.
```

**Other commands check for flag:**

```markdown
---
description: Generate release notes
allowed-tools: Read, Bash(git:*)
---

Checking for completed features...

if [ -f .claude/feature-complete.flag ]; then
  Feature ready for release notes
fi

[Include in release notes]
```
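
Both sides of the signal can also live in a script. A minimal sketch; the two function names are hypothetical, and storing a timestamp in the flag is an assumption:

```shell
#!/bin/sh
# mark_complete DIR (hypothetical helper): create the flag, storing a timestamp (assumed content).
mark_complete() {
  mkdir -p "$1" && date -u +%Y-%m-%dT%H:%M:%SZ > "$1/feature-complete.flag"
}

# feature_status DIR (hypothetical helper): print a word the prompt can branch on.
feature_status() {
  if [ -f "$1/feature-complete.flag" ]; then echo "ready"; else echo "not ready"; fi
}

dir="$(mktemp -d)/.claude"
feature_status "$dir"  # prints "not ready"
mark_complete "$dir"
feature_status "$dir"  # prints "ready"
```

Printing a word in both cases gives Claude something explicit to act on, which a silent `[ -f ... ]` test does not.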

### Workflow Locking

Prevent concurrent workflow execution:

```markdown
---
description: Start deployment
allowed-tools: Read, Write, Bash
---

# Start Deployment

Checking for active deployments...

if [ -f .claude/deployment.lock ]; then
  ERROR: Deployment already in progress
  Started: [timestamp from lock file]

  Cannot start concurrent deployment.
  Wait for completion or run /deployment-abort

  Exit.
fi

Creating deployment lock...

Deployment started. Lock created.
[Proceed with deployment]
```

**Lock cleanup:**

```markdown
---
description: Complete deployment
allowed-tools: Write, Bash
---

Deployment complete.

Removing deployment lock...
rm .claude/deployment.lock

Ready for next deployment.
```
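
Checking for the lock and then creating it leaves a gap in which two sessions can both see no lock. A minimal sketch that merges the two steps using the shell's `noclobber` option (`set -C`); the function names are hypothetical:

```shell
#!/bin/sh
# acquire_lock FILE (hypothetical helper): create the lock only if it does not exist.
acquire_lock() {
  mkdir -p "$(dirname "$1")" || return 1
  # With set -C, ">" fails instead of overwriting an existing file.
  # The subshell keeps the option from leaking into the caller.
  if (set -C; date -u +%Y-%m-%dT%H:%M:%SZ > "$1") 2>/dev/null; then
    echo "lock acquired"
  else
    echo "ERROR: Deployment already in progress (started: $(cat "$1"))"
    return 1
  fi
}

# release_lock FILE (hypothetical helper): -f makes a repeated release harmless.
release_lock() { rm -f "$1"; }

lock="$(mktemp -d)/.claude/deployment.lock"
acquire_lock "$lock"          # prints "lock acquired"
acquire_lock "$lock" || true  # refused: the lock already exists
release_lock "$lock"
```

A crashed session leaves the file behind, so `/deployment-abort` still needs to remove it.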

## Advanced Argument Handling

### Optional Arguments with Defaults

```markdown
---
description: Deploy with optional version
argument-hint: [environment] [version]
---

Environment: ${1:-staging}
Version: ${2:-latest}

Deploying ${2:-latest} to ${1:-staging}...

Note: Using defaults for missing arguments:
- Environment defaults to 'staging'
- Version defaults to 'latest'
```
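
The `${1:-default}` form is shell parameter expansion. A minimal sketch with a hypothetical `deploy_plan` helper and a placeholder version number:

```shell
#!/bin/sh
# deploy_plan [ENV] [VERSION] (hypothetical helper).
# ":-" substitutes the default when the argument is unset or empty.
deploy_plan() {
  echo "Deploying ${2:-latest} to ${1:-staging}"
}

deploy_plan             # prints "Deploying latest to staging"
deploy_plan production  # prints "Deploying latest to production"
deploy_plan "" 1.4.0    # prints "Deploying 1.4.0 to staging"
```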

### Argument Validation

```markdown
---
description: Deploy to validated environment
argument-hint: [environment]
---

Environment: $1

Validating environment...

valid_envs="dev staging production"
if ! echo "$valid_envs" | grep -w "$1" > /dev/null; then
  ERROR: Invalid environment '$1'
  Valid options: dev, staging, production
  Exit.
fi

Environment validated. Proceeding...
```
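
In a script, prefer an exact match: `grep -w` against a space-separated list also accepts input such as `dev staging`. A minimal sketch using `case`, with a hypothetical `validate_env` helper:

```shell
#!/bin/sh
# validate_env ENV (hypothetical helper): accept only the three exact names.
validate_env() {
  case "$1" in
    dev|staging|production)
      echo "valid: $1"
      ;;
    *)
      echo "ERROR: Invalid environment '$1'"
      echo "Valid options: dev, staging, production"
      return 1
      ;;
  esac
}

validate_env staging                # prints "valid: staging"
validate_env "dev staging" || true  # rejected
```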

### Argument Transformation

```markdown
---
description: Deploy with shorthand
argument-hint: [env-shorthand]
---

Input: $1

Expanding shorthand:
- d/dev → development
- s/stg → staging
- p/prod → production

case "$1" in
  d|dev) ENV="development";;
  s|stg) ENV="staging";;
  p|prod) ENV="production";;
  *) ENV="$1";;
esac

Deploying to: $ENV
```
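
The same mapping as a runnable function, for cases where a deploy script needs the expanded name. A minimal sketch; `expand_env` is a hypothetical name:

```shell
#!/bin/sh
# expand_env NAME (hypothetical helper): expand a shorthand, pass other input through.
expand_env() {
  case "$1" in
    d|dev)  echo development ;;
    s|stg)  echo staging ;;
    p|prod) echo production ;;
    *)      printf '%s\n' "$1" ;;
  esac
}

echo "Deploying to: $(expand_env p)"  # prints "Deploying to: production"
```

Unknown input passes through unchanged, so validate after expanding. The list of valid names must then contain `development` rather than `dev`.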

## Error Handling in Workflows

### Graceful Failure

```markdown
---
description: Resilient deployment workflow
---

# Deployment Workflow

Running steps with error handling...

## Step 1: Tests
!`npm test`

if [ $? -ne 0 ]; then
  ERROR: Tests failed

  Options:
  1. Fix tests and retry
  2. Skip tests (NOT recommended)
  3. Abort deployment

  What would you like to do?

  [Wait for user input before continuing]
fi

## Step 2: Build
[Continue only if Step 1 succeeded]
```
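
`$?` exists only inside the shell that ran the command. One option is to print the status as text. A minimal sketch with a hypothetical `report` wrapper and a stub in place of `npm test`:

```shell
#!/bin/sh
# report COMMAND... (hypothetical helper): run a command and print its exit status.
# The wrapper itself succeeds, so the failure arrives as readable output.
report() {
  if "$@" 2>&1; then code=0; else code=$?; fi
  echo "exit status: $code"
}

# Stub standing in for a failing test run.
report sh -c 'echo "1 test failed"; exit 3'
```

The prompt can then say: "If the exit status is not 0, show the options and wait."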

### Rollback on Failure

```markdown
---
description: Deployment with rollback
---

# Deploy with Rollback

Saving current state for rollback...
Previous version: !`current-version.sh`

Deploying new version...

!`deploy.sh`

if [ $? -ne 0 ]; then
  DEPLOYMENT FAILED

  Initiating automatic rollback...
  !`rollback.sh`

  Rolled back to previous version.
  Check logs for failure details.
fi

Deployment complete.
```
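
To guarantee the ordering, put the branch in one script. A minimal sketch; `deploy_with_rollback` and the stubs standing in for `deploy.sh` and `rollback.sh` are hypothetical:

```shell
#!/bin/sh
# deploy_with_rollback DEPLOY ROLLBACK (hypothetical helper):
# run ROLLBACK only when DEPLOY fails.
deploy_with_rollback() {
  if "$1"; then
    echo "Deployment complete."
    return 0
  fi
  echo "DEPLOYMENT FAILED"
  if "$2"; then
    echo "Rolled back to previous version."
  else
    echo "ROLLBACK FAILED: manual action needed"
  fi
  return 1  # the deployment failed even if the rollback worked
}

# Stubs standing in for deploy.sh and rollback.sh.
fake_deploy() { false; }
fake_rollback() { true; }

deploy_with_rollback fake_deploy fake_rollback || true
```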

### Checkpoint Recovery

```markdown
---
description: Workflow with checkpoints
---

# Multi-Stage Deployment

## Checkpoint 1: Validation
!`validate.sh`
echo "checkpoint:validation" >> .claude/deployment-checkpoints.log

## Checkpoint 2: Build
!`build.sh`
echo "checkpoint:build" >> .claude/deployment-checkpoints.log

## Checkpoint 3: Deploy
!`deploy.sh`
echo "checkpoint:deploy" >> .claude/deployment-checkpoints.log

If any step fails, resume with:
/deployment-resume [last-successful-checkpoint]
```
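
Resuming can be as simple as rerunning the sequence and skipping stages already in the log. A minimal sketch using the `checkpoint:name` log format; `run_checkpoint` is a hypothetical helper, and `true`/`false` stand in for the stage scripts:

```shell
#!/bin/sh
# run_checkpoint LOG NAME COMMAND... (hypothetical helper):
# skip a recorded stage, otherwise run it and record it on success.
run_checkpoint() {
  log=$1
  name=$2
  shift 2
  if grep -qxF "checkpoint:$name" "$log" 2>/dev/null; then
    echo "skip: $name"
    return 0
  fi
  "$@" || { echo "failed: $name"; return 1; }
  echo "checkpoint:$name" >> "$log"
  echo "done: $name"
}

ckpt="$(mktemp -d)/deployment-checkpoints.log"
run_checkpoint "$ckpt" validation true      # prints "done: validation"
run_checkpoint "$ckpt" build false || true  # prints "failed: build"

# Second attempt after fixing the build.
run_checkpoint "$ckpt" validation true      # prints "skip: validation"
run_checkpoint "$ckpt" build true           # prints "done: build"
```

Delete the log when a deployment finishes, or the next one will skip every stage.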

## Best Practices

### Workflow Design

1. **Clear progression**: Number steps, show current position
2. **Explicit state**: Write state to files instead of relying on conversation context
3. **User control**: Provide decision points
4. **Error recovery**: Stop on failure and offer retry, skip, or abort
5. **Progress indication**: Show what's done, what's pending

### Command Composition

1. **Single responsibility**: Each command does one thing well
2. **Composable design**: One command's output is usable as another's input
3. **Standard interfaces**: Consistent input/output formats
4. **Loose coupling**: Commands don't depend on each other's internals

### State Management

1. **Persistent state**: Use `.local.md` files
2. **Atomic updates**: Write a complete temporary file, then rename it over the state file
3. **State validation**: Check that the state file is well-formed and complete before using it
4. **Cleanup**: Remove stale state files
5. **Documentation**: Document state file formats
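
An atomic update can be sketched as write-then-rename, so a reader sees either the old file or the new one. A minimal sketch, assuming a hypothetical `set_stage` helper and stage names that are plain words:

```shell
#!/bin/sh
# set_stage FILE STAGE (hypothetical helper): replace the "stage:" line atomically.
# Assumes STAGE contains no characters special to sed, such as "/" or "&".
set_stage() {
  # Create the temporary file next to the target so mv is a same-filesystem rename.
  tmp=$(mktemp "$1.XXXXXX") || return 1
  if sed "s/^stage: .*/stage: $2/" "$1" > "$tmp"; then
    mv "$tmp" "$1"
  else
    rm -f "$tmp"  # leave the original state file untouched
    return 1
  fi
}

state="$(mktemp -d)/deployment-state.local.md"
printf '%s\n' '---' 'workflow: deployment' 'stage: initialized' '---' > "$state"
set_stage "$state" validated
grep '^stage:' "$state"  # prints "stage: validated"
```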

### Error Handling

1. **Fail fast**: Detect errors early
2. **Clear messages**: Explain what went wrong
3. **Recovery options**: Provide clear next steps
4. **State preservation**: Keep state for recovery
5. **Rollback capability**: Support undoing changes

## Example: Complete Deployment Workflow

### Initialize Command

```markdown
---
description: Initialize deployment
argument-hint: [environment]
allowed-tools: Write, Bash(git:*)
---

# Initialize Deployment to $1

Creating workflow state...

\`\`\`yaml
---
workflow: deployment
environment: $1
branch: !`git branch --show-current`
commit: !`git rev-parse HEAD`
stage: initialized
timestamp: !`date -u +%Y-%m-%dT%H:%M:%SZ`
---
\`\`\`

Written to .claude/deployment-state.local.md

Next: Run /deployment-validate
```

### Validation Command

```markdown
---
description: Validate deployment
allowed-tools: Read, Bash
---

Reading state: @.claude/deployment-state.local.md

Running validation...
- Branch check: PASS
- Tests: PASS
- Build: PASS

Updating state to 'validated'...

Next: Run /deployment-execute
```

### Execution Command

```markdown
---
description: Execute deployment
allowed-tools: Read, Bash, Write
---

Reading state: @.claude/deployment-state.local.md

Executing deployment to [environment]...

!`deploy.sh [environment]`

Deployment complete.
Updating state to 'completed'...

Cleanup: /deployment-cleanup
```

### Cleanup Command

```markdown
---
description: Clean up deployment
allowed-tools: Bash
---

Removing deployment state...
rm .claude/deployment-state.local.md

Deployment workflow complete.
```

This complete workflow demonstrates state management, sequential execution, error handling, and clean separation of concerns across multiple commands.
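
The commands assume they are run in order (`initialized`, `validated`, `completed`). A guard at the start of each step's script can enforce that. A minimal sketch with a hypothetical `require_stage` helper:

```shell
#!/bin/sh
# require_stage FILE EXPECTED (hypothetical helper): fail unless the state is at EXPECTED.
require_stage() {
  # A missing file or missing "stage:" line yields an empty value.
  actual=$(sed -n 's/^stage: //p' "$1" 2>/dev/null | head -n 1)
  if [ "$actual" = "$2" ]; then
    return 0
  fi
  echo "ERROR: expected stage '$2', found '${actual:-none}'"
  return 1
}

state=$(mktemp)
printf '%s\n' '---' 'stage: initialized' '---' > "$state"

# Trying to execute before validation is refused.
require_stage "$state" validated || echo "Run /deployment-validate first"
```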
