# Command Documentation Patterns

Strategies for writing commands that document themselves, stay maintainable, and are easy to use.

## Overview

Well-documented commands are easier to use, maintain, and distribute. Embed documentation in the command file itself so that users and maintainers have it at hand without looking elsewhere.

## Self-Documenting Command Structure

### Complete Command Template

```markdown
---
description: Clear, actionable description under 60 chars
argument-hint: [arg1] [arg2] [optional-arg]
allowed-tools: Read, Bash(git:*)
model: sonnet
---

<!--
COMMAND: command-name
VERSION: 1.0.0
AUTHOR: Team Name
LAST UPDATED: 2025-01-15

PURPOSE:
Detailed explanation of what this command does and why it exists.

USAGE:
  /command-name arg1 [arg2]

ARGUMENTS:
  arg1: Description of first argument (required)
  arg2: Description of second argument (optional, defaults to X)

EXAMPLES:
  /command-name feature-branch main
    → Compares feature-branch with main

  /command-name my-branch
    → Compares my-branch with current branch

REQUIREMENTS:
  - Git repository
  - Branch must exist
  - Permissions to read repository

RELATED COMMANDS:
  /other-command - Related functionality
  /another-command - Alternative approach

TROUBLESHOOTING:
  - If branch not found: Check branch name spelling
  - If permission denied: Check repository access

CHANGELOG:
  v1.0.0 (2025-01-15): Initial release
  v0.9.0 (2025-01-10): Beta version
-->

# Command Implementation

[Command prompt content here...]

[Explain what will happen...]

[Guide user through steps...]

[Provide clear output...]
```
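The template's 60-character limit on `description` is easy to check mechanically. This is a minimal sketch, assuming flat `key: value` frontmatter with no nesting; the helpers `parse_frontmatter` and `description_ok` are hypothetical names, not part of any plugin API.

```python
import re

MAX_DESCRIPTION = 60  # limit stated in the template's description line


def parse_frontmatter(text: str) -> dict[str, str]:
    """Hypothetical helper: read key/value pairs between the leading --- markers."""
    # Assumption: frontmatter is flat, one key per line.
    match = re.match(r"---\n(.*?)\n---(?:\n|$)", text, re.DOTALL)
    if not match:
        return {}
    fields = {}
    for line in match.group(1).splitlines():
        # Split on the first colon only, so values like Bash(git:*) survive.
        key, sep, value = line.partition(":")
        if sep:
            fields[key.strip()] = value.strip()
    return fields


def description_ok(text: str) -> bool:
    """Hypothetical helper: True if a description exists and is under the limit."""
    description = parse_frontmatter(text).get("description", "")
    return 0 < len(description) < MAX_DESCRIPTION
```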

### Documentation Comment Sections

**PURPOSE**: Why the command exists
- Problem it solves
- Use cases
- When to use it and when not to

**USAGE**: Basic syntax
- Command invocation pattern
- Required vs optional arguments
- Default values

**ARGUMENTS**: Detailed argument documentation
- Each argument described
- Type information
- Valid values/ranges
- Defaults

**EXAMPLES**: Concrete usage examples
- Common use cases
- Edge cases
- Expected outputs

**REQUIREMENTS**: Prerequisites
- Dependencies
- Permissions
- Environment setup

**RELATED COMMANDS**: Connections
- Similar commands
- Complementary commands
- Alternative approaches

**TROUBLESHOOTING**: Common issues
- Known problems
- Solutions
- Workarounds

**CHANGELOG**: Version history
- What changed when
- Breaking changes highlighted
- Migration guidance
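A small check can report which of these sections a command file lacks. The sketch assumes each section name sits alone on its line inside an HTML comment, followed by a colon, as in the template; `missing_sections` is a hypothetical helper.

```python
import re

SECTIONS = [
    "PURPOSE", "USAGE", "ARGUMENTS", "EXAMPLES", "REQUIREMENTS",
    "RELATED COMMANDS", "TROUBLESHOOTING", "CHANGELOG",
]


def missing_sections(text: str) -> list[str]:
    """Hypothetical helper: list documentation sections absent from the comments."""
    # Look only inside HTML comments so prompt text cannot satisfy the check.
    comments = "\n".join(re.findall(r"<!--(.*?)-->", text, re.DOTALL))
    # Assumption: a header is an uppercase name plus colon, alone on its line.
    found = set(re.findall(r"^([A-Z][A-Z ]*):[ \t]*$", comments, re.MULTILINE))
    return [name for name in SECTIONS if name not in found]
```

Simple commands may not need every section, so treat the result as a prompt for review rather than a hard failure.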

## In-Line Documentation Patterns

### Commented Sections

```markdown
---
description: Complex multi-step command
argument-hint: [branch1] [branch2]
allowed-tools: Bash(git:*)
---

<!-- SECTION 1: VALIDATION -->
<!-- This section checks prerequisites before proceeding -->

Checking prerequisites...
- Git repository: !`git rev-parse --git-dir 2>/dev/null`
- Branch exists: [validation logic]

<!-- SECTION 2: ANALYSIS -->
<!-- Analyzes the differences between branches -->

Analyzing differences between $1 and $2...
[Analysis logic...]

<!-- SECTION 3: RECOMMENDATIONS -->
<!-- Provides actionable recommendations -->

Based on the analysis, recommend:
[Recommendations...]

<!-- END: Next steps for user -->
```
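Consistent section markers also give maintainers a table of contents for free. This sketch assumes the `SECTION n: NAME` comment format used above; `outline` and `numbered_in_order` are hypothetical helpers.

```python
import re

# Assumption: each marker fits on one line, e.g. "SECTION 1: VALIDATION".
MARKER = re.compile(r"<!--\s*SECTION\s+(\d+):\s*(.+?)\s*-->")


def outline(text: str) -> list[tuple[int, int, str]]:
    """Hypothetical helper: return (line number, section number, name) tuples."""
    entries = []
    for lineno, line in enumerate(text.splitlines(), start=1):
        match = MARKER.search(line)
        if match:
            entries.append((lineno, int(match.group(1)), match.group(2)))
    return entries


def numbered_in_order(text: str) -> bool:
    """Hypothetical helper: True if sections run 1, 2, 3 with no gaps or repeats."""
    numbers = [number for _, number, _ in outline(text)]
    return numbers == list(range(1, len(numbers) + 1))
```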

### Inline Explanations

```markdown
---
description: Deployment command with inline docs
---

# Deploy to $1

## Pre-flight Checks

<!-- We check branch status to prevent deploying from wrong branch -->
Current branch: !`git branch --show-current`

<!-- Production deploys must come from main/master -->
if [ "$1" = "production" ] && [ "$(git branch --show-current)" != "main" ]; then
  ⚠️  WARNING: Not on main branch for production deploy
  This is unusual. Confirm this is intentional.
fi

<!-- Test status ensures we don't deploy broken code -->
Running tests: !`npm test`

✓ All checks passed

## Deployment

<!-- Actual deployment happens here -->
<!-- Uses blue-green strategy for zero-downtime -->
Deploying to $1 environment...
[Deployment steps...]

<!-- Post-deployment verification -->
Verifying deployment health...
[Health checks...]

Deployment complete!

## Next Steps

<!-- Guide user on what to do after deployment -->
1. Monitor logs: /logs $1
2. Run smoke tests: /smoke-test $1
3. Notify team: /notify-deployment $1
```
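When a rule such as "production deploys come from main/master" must be evaluated the same way every time, one option is to move it into a script the command calls. A minimal sketch, assuming `git` is on the `PATH`; `current_branch` and `preflight_warnings` are hypothetical names.

```python
import subprocess

RELEASE_BRANCHES = {"main", "master"}


def current_branch() -> str:
    """Hypothetical helper: branch name, or an empty string on a detached HEAD."""
    result = subprocess.run(
        ["git", "branch", "--show-current"],
        capture_output=True, text=True, check=True,
    )
    return result.stdout.strip()


def preflight_warnings(environment: str, branch: str) -> list[str]:
    """Hypothetical helper: warnings to show before deploying."""
    if environment == "production" and branch not in RELEASE_BRANCHES:
        where = branch or "a detached HEAD"
        return [f"WARNING: production deploy from {where}"]
    return []
```

Keeping the rule separate from the `git` call means it can be tested without a repository; a caller would combine them as `preflight_warnings(environment, current_branch())`.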

### Decision Point Documentation

```markdown
---
description: Interactive deployment command
argument-hint: [target] [new-version]
allowed-tools: Bash(cat:*)
---

# Interactive Deployment

## Configuration Review

Target: $1
Current version: !`cat version.txt`
New version: $2

<!-- DECISION POINT: User confirms configuration -->
<!-- This pause lets the user verify that everything is correct -->
<!-- We don't proceed automatically because deployment is risky -->

Review the above configuration.

**Continue with deployment?**
- Reply "yes" to proceed
- Reply "no" to cancel
- Reply "edit" to modify configuration

[Await user input before continuing...]

<!-- After user confirms, we proceed with deployment -->
<!-- All subsequent steps are automated -->

Proceeding with deployment...
```

## Help Text Patterns

### Built-in Help Command

Create a help subcommand for complex commands:

```markdown
---
description: Main command with help
argument-hint: [subcommand] [args]
---

# Command Processor

if [ "$1" = "help" ] || [ "$1" = "--help" ] || [ "$1" = "-h" ]; then
  **Command Help**

  USAGE:
    /command [subcommand] [args]

  SUBCOMMANDS:
    init [name]       Initialize new configuration
    deploy [env]      Deploy to environment
    status            Show current status
    rollback          Rollback last deployment
    help              Show this help

  EXAMPLES:
    /command init my-project
    /command deploy staging
    /command status
    /command rollback

  For detailed help on a subcommand:
    /command [subcommand] --help

  Exit.
fi

[Regular command processing...]
```
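Hand-written help drifts as subcommands change. One way to keep it in sync, sketched here under the assumption that a build step or helper script produces the text, is to render it from a single table; `wants_help` and `render_help` are hypothetical helpers.

```python
# Single source of truth: (usage, summary) pairs from the example above.
SUBCOMMANDS = [
    ("init [name]", "Initialize new configuration"),
    ("deploy [env]", "Deploy to environment"),
    ("status", "Show current status"),
    ("rollback", "Roll back last deployment"),
    ("help", "Show this help"),
]
HELP_WORDS = {"help", "--help", "-h"}


def wants_help(args: list[str]) -> bool:
    """Hypothetical helper: True if the first argument asks for help."""
    return bool(args) and args[0] in HELP_WORDS


def render_help(command: str) -> str:
    """Hypothetical helper: build aligned help text from SUBCOMMANDS."""
    # Pad to the longest usage string plus a four-space gutter.
    width = max(len(usage) for usage, _ in SUBCOMMANDS) + 4
    lines = ["USAGE:", f"  /{command} [subcommand] [args]", "", "SUBCOMMANDS:"]
    lines += [f"  {usage:<{width}}{summary}" for usage, summary in SUBCOMMANDS]
    return "\n".join(lines)
```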

### Contextual Help

Show targeted help when the user's input is missing or incomplete:

```markdown
---
description: Context-aware command
argument-hint: [operation] [target]
---

# Context-Aware Operation

if [ -z "$1" ]; then
  **No operation specified**

  Available operations:
  - analyze: Analyze target for issues
  - fix: Apply automatic fixes
  - report: Generate detailed report

  Usage: /command [operation] [target]

  Examples:
    /command analyze src/
    /command fix src/app.js
    /command report

  Run /command help for more details.

  Exit.
fi

[Command continues if operation provided...]
```
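The same idea extends from a missing operation to a mistyped one. This sketch adds fuzzy matching with the standard library's `difflib`, which is an assumption beyond the example above; `contextual_help` is a hypothetical helper.

```python
from difflib import get_close_matches
from typing import Optional

OPERATIONS = ["analyze", "fix", "report"]


def contextual_help(args: list[str]) -> Optional[str]:
    """Hypothetical helper: return a help message, or None if the input is valid."""
    available = "Available operations: " + ", ".join(OPERATIONS)
    if not args:
        return f"No operation specified. {available}"
    if args[0] in OPERATIONS:
        return None
    # Assumption: difflib's default similarity cutoff is good enough for typos.
    guesses = get_close_matches(args[0], OPERATIONS, n=1)
    if guesses:
        return f"Unknown operation '{args[0]}'. Did you mean '{guesses[0]}'?"
    return f"Unknown operation '{args[0]}'. {available}"
```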

## Error Message Documentation

### Helpful Error Messages

```markdown
---
description: Command with good error messages
---

# Validation Command

if [ -z "$1" ]; then
  ❌ ERROR: Missing required argument

  The 'file-path' argument is required.

  USAGE:
    /validate [file-path]

  EXAMPLE:
    /validate src/app.js

  Try again with a file path.

  Exit.
fi

if [ ! -f "$1" ]; then
  ❌ ERROR: File not found: $1

  The specified file does not exist or is not accessible.

  COMMON CAUSES:
  1. Typo in file path
  2. File was deleted or moved
  3. Insufficient permissions

  SUGGESTIONS:
  - Check spelling: $1
  - Verify file exists: ls -la $(dirname "$1")
  - Check permissions: ls -l "$1"

  Exit.
fi

[Command continues if validation passes...]
```
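Listing common causes helps; naming the actual cause helps more. A minimal sketch of a validation script that narrows the failure down, assuming the command passes it the raw path; `diagnose` and its messages are hypothetical.

```python
import os
from typing import Optional


def diagnose(path: str) -> Optional[str]:
    """Hypothetical helper: return the most specific problem, or None if usable."""
    if not path:
        return "Missing required argument: file-path"
    parent = os.path.dirname(path) or "."
    # Check from the outside in, so the first failure is the root cause.
    if not os.path.isdir(parent):
        return f"Directory not found: {parent}"
    if not os.path.exists(path):
        return f"File not found: {path}"
    if not os.path.isfile(path):
        return f"Not a regular file: {path}"
    if not os.access(path, os.R_OK):
        return f"Permission denied: {path}"
    return None
```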

### Error Recovery Guidance

```markdown
---
description: Command with recovery guidance
---

# Operation Command

Running operation...

!`risky-operation.sh`

if [ $? -ne 0 ]; then
  ❌ OPERATION FAILED

  The operation encountered an error and could not complete.

  WHAT HAPPENED:
  The risky-operation.sh script returned a non-zero exit code.

  WHAT THIS MEANS:
  - Changes may be partially applied
  - System may be in inconsistent state
  - Manual intervention may be needed

  RECOVERY STEPS:
  1. Check operation logs: cat /tmp/operation.log
  2. Verify system state: /check-state
  3. If needed, rollback: /rollback-operation
  4. Fix underlying issue
  5. Retry operation: /retry-operation

  NEED HELP?
  - Check troubleshooting guide: /help troubleshooting
  - Contact support with error code: ERR_OP_FAILED_001

  Exit.
fi
```
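Recovery guidance is more useful when the outcome of the operation appears as plain text the prompt can refer to. This sketch wraps the risky step and reports its status; the `STATUS:` / `EXIT CODE:` format, the five-line stderr tail, and the name `run_and_report` are assumptions for illustration.

```python
import subprocess
import sys


def run_and_report(argv: list[str]) -> str:
    """Hypothetical wrapper: run a program and summarize the outcome as text."""
    try:
        result = subprocess.run(argv, capture_output=True, text=True)
    except OSError as error:
        # The program never started, so it made no changes to roll back.
        return f"STATUS: not started\nDETAIL: {error}"
    status = "ok" if result.returncode == 0 else "failed"
    # Assumption: the last five stderr lines are enough context for recovery.
    tail = result.stderr.strip().splitlines()[-5:]
    return "\n".join([f"STATUS: {status}", f"EXIT CODE: {result.returncode}", *tail])


print(run_and_report([sys.executable, "-c", "raise SystemExit(3)"]))
# STATUS: failed
# EXIT CODE: 3
```

Separating "not started" from "failed" lets the command skip the rollback advice when nothing ran.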

## Usage Example Documentation

### Embedded Examples

````markdown
---
description: Command with embedded examples
---

# Feature Command

This command performs feature analysis with multiple options.

## Basic Usage

```
/feature analyze src/
```

Analyzes all files in the src/ directory for feature usage.

## Advanced Usage

```
/feature analyze src/ --detailed
```

Provides detailed analysis including:
- Feature breakdown by file
- Usage patterns
- Optimization suggestions

## Use Cases

**Use Case 1: Quick overview**
```
/feature analyze .
```
Get a high-level feature summary of the entire project.

**Use Case 2: Specific directory**
```
/feature analyze src/components
```
Limit the analysis to the components directory.

**Use Case 3: Comparison**
```
/feature analyze src/ --compare baseline.json
```
Compare current features against a baseline.

---

Now processing your request...

[Command implementation...]
````
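Embedded examples go stale when flags are renamed. This sketch extracts every example invocation and reports flags the command no longer supports, assuming each example sits on its own line and that you maintain the set of known flags; `find_examples` and `unknown_flags` are hypothetical helpers.

```python
import shlex


def find_examples(text: str, command: str) -> list[list[str]]:
    """Hypothetical helper: argument lists of every /command example line."""
    prefix = f"/{command}"
    examples = []
    for raw in text.splitlines():
        line = raw.strip()
        # Require a word boundary so /feature does not match /feature-extra.
        if line == prefix or line.startswith(prefix + " "):
            examples.append(shlex.split(line)[1:])
    return examples


def unknown_flags(text: str, command: str, known: set[str]) -> set[str]:
    """Hypothetical helper: long flags used in examples but absent from `known`."""
    used = {arg for args in find_examples(text, command)
            for arg in args if arg.startswith("--")}
    return used - known
```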

### Example-Driven Documentation

````markdown
---
description: Example-heavy command
---

# Transformation Command

## What This Does

Transforms data from one format to another.

## Examples First

### Example 1: JSON to YAML
**Input:** `data.json`
```json
{"name": "test", "value": 42}
```

**Command:** `/transform data.json yaml`

**Output:** `data.yaml`
```yaml
name: test
value: 42
```

### Example 2: CSV to JSON
**Input:** `data.csv`
```csv
name,value
test,42
```

**Command:** `/transform data.csv json`

**Output:** `data.json`
```json
[{"name": "test", "value": "42"}]
```

### Example 3: With Options
**Command:** `/transform data.json yaml --pretty --sort-keys`

**Result:** Formatted YAML with sorted keys

---

## Your Transformation

File: $1
Format: $2

[Perform transformation...]
````
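Input/output pairs like these double as test cases. As a sketch, assuming the transformation does no type inference, the following reproduces Example 2; `csv_to_json` is a hypothetical stand-in for whatever the command actually runs.

```python
import csv
import io
import json


def csv_to_json(text: str) -> str:
    """Hypothetical stand-in: convert CSV text to a JSON array of objects."""
    # DictReader uses the first row as keys and leaves every value a string.
    rows = list(csv.DictReader(io.StringIO(text)))
    return json.dumps(rows)


print(csv_to_json("name,value\ntest,42\n"))
# [{"name": "test", "value": "42"}]
```

CSV carries no type information, which is why the documented output shows `"42"` as a string while the JSON input in Example 1 keeps `42` as a number.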

## Maintenance Documentation

### Version and Changelog

```markdown
<!--
VERSION: 2.1.0
LAST UPDATED: 2025-01-15
AUTHOR: DevOps Team

CHANGELOG:
  v2.1.0 (2025-01-15):
    - Added support for YAML configuration
    - Improved error messages
    - Fixed bug with special characters in arguments

  v2.0.0 (2025-01-01):
    - BREAKING: Changed argument order
    - BREAKING: Removed deprecated --old-flag
    - Added new validation checks
    - Migration guide: /migration-v2

  v1.5.0 (2024-12-15):
    - Added --verbose flag
    - Improved performance by 50%

  v1.0.0 (2024-12-01):
    - Initial stable release

MIGRATION NOTES:
  From v1.x to v2.0:
    Old: /command arg1 arg2 --old-flag
    New: /command arg2 arg1

  The --old-flag is removed. Use --new-flag instead.

DEPRECATION WARNINGS:
  - The --legacy-mode flag is deprecated as of v2.1.0
  - Will be removed in v3.0.0 (estimated 2025-06-01)
  - Use --modern-mode instead

KNOWN ISSUES:
  - #123: Slow performance with large files (workaround: use --stream flag)
  - #456: Special characters on Windows (fix planned for v2.2.0)
-->
```
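The `VERSION` line and the changelog are updated by hand and can disagree. A minimal consistency check, assuming three-part numeric versions and the newest-first `vX.Y.Z (date):` entry format shown above; `changelog_problems` is a hypothetical helper.

```python
import re

VERSION = re.compile(r"^VERSION:[ \t]*(\d+\.\d+\.\d+)", re.MULTILINE)
# Assumption: entries are indented and look like "v2.1.0 (2025-01-15):".
ENTRY = re.compile(r"^[ \t]+v(\d+\.\d+\.\d+) \(\d{4}-\d{2}-\d{2}\):", re.MULTILINE)


def changelog_problems(text: str) -> list[str]:
    """Hypothetical helper: report mismatches between VERSION and the changelog."""
    declared = VERSION.search(text)
    entries = ENTRY.findall(text)
    if not declared or not entries:
        return ["missing VERSION line or changelog entries"]
    problems = []
    if entries[0] != declared.group(1):
        problems.append(f"VERSION is {declared.group(1)} but top entry is {entries[0]}")
    # Compare integer tuples so that 1.10.0 sorts after 1.9.0.
    keys = [tuple(map(int, entry.split("."))) for entry in entries]
    if keys != sorted(keys, reverse=True):
        problems.append("entries are not ordered newest first")
    return problems
```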

### Maintenance Notes

```markdown
<!--
MAINTENANCE NOTES:

CODE STRUCTURE:
  - Lines 1-50: Argument parsing and validation
  - Lines 51-100: Main processing logic
  - Lines 101-150: Output formatting
  - Lines 151-200: Error handling

DEPENDENCIES:
  - Requires git 2.x or later
  - Uses jq for JSON processing
  - Needs bash 4.0+ for associative arrays

PERFORMANCE:
  - Fast path for small inputs (< 1MB)
  - Streams large files to avoid memory issues
  - Caches results in /tmp for 1 hour

SECURITY CONSIDERATIONS:
  - Validates all inputs to prevent injection
  - Uses allowed-tools to limit Bash access
  - No credentials in command file

TESTING:
  - Unit tests: tests/command-test.sh
  - Integration tests: tests/integration/
  - Manual test checklist: tests/manual-checklist.md

FUTURE IMPROVEMENTS:
  - TODO: Add support for TOML format
  - TODO: Implement parallel processing
  - TODO: Add progress bar for large files

RELATED FILES:
  - lib/parser.sh: Shared parsing logic
  - lib/formatter.sh: Output formatting
  - config/defaults.yml: Default configuration
-->
```
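Paths listed in maintenance notes break silently when files move. This sketch checks the `RELATED FILES` entries against disk, assuming the `- path: description` layout above and paths relative to the plugin root; `related_files` and `missing_files` are hypothetical helpers.

```python
import re
from pathlib import Path


def related_files(text: str) -> list[str]:
    """Hypothetical helper: paths listed under the RELATED FILES header."""
    # Capture the run of indented bullet lines directly after the header.
    section = re.search(r"^RELATED FILES:\n((?:[ \t]+- .*\n?)+)", text, re.MULTILINE)
    if not section:
        return []
    # Assumption: paths contain no spaces or colons.
    return re.findall(r"^[ \t]+- ([^:\s]+):", section.group(1), re.MULTILINE)


def missing_files(text: str, root: Path) -> list[str]:
    """Hypothetical helper: listed paths that do not exist under `root`."""
    return [path for path in related_files(text) if not (root / path).exists()]
```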

## README Documentation

Give each command a companion README that covers installation, configuration, and support:

````markdown
# Command Name

Brief description of what the command does.

## Installation

This command is part of the [plugin-name] plugin.

Install with:
```
/plugin install plugin-name
```

## Usage

Basic usage:
```
/command-name [arg1] [arg2]
```

## Arguments

- `arg1`: Description (required)
- `arg2`: Description (optional, defaults to X)

## Examples

### Example 1: Basic Usage
```
/command-name value1 value2
```

Description of what happens.

### Example 2: Advanced Usage
```
/command-name value1 --option
```

Description of advanced feature.

## Configuration

Optional configuration file: `.claude/command-name.local.md`

```markdown
---
default_arg: value
enable_feature: true
---
```

## Requirements

- Git 2.x or later
- jq (for JSON processing)
- Node.js 14+ (optional, for advanced features)

## Troubleshooting

### Issue: Command not found

**Solution:** Ensure plugin is installed and enabled.

### Issue: Permission denied

**Solution:** Check file permissions and allowed-tools setting.

## Contributing

Contributions welcome! See [CONTRIBUTING.md](CONTRIBUTING.md).

## License

MIT License - See [LICENSE](LICENSE).

## Support

- Issues: https://github.com/user/plugin/issues
- Docs: https://docs.example.com
- Email: support@example.com
````
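Because the README calls the configuration file optional, whatever reads it needs defaults to fall back on. A minimal sketch, assuming flat string and boolean settings; the default values and the names `parse_settings` and `load_settings` are hypothetical.

```python
from pathlib import Path

# Assumption: these default values are invented for illustration.
DEFAULTS = {"default_arg": "value", "enable_feature": False}
BOOLEANS = {"true": True, "false": False}


def parse_settings(text: str) -> dict:
    """Hypothetical helper: read settings between the leading --- markers."""
    lines = text.splitlines()
    if not lines or lines[0].strip() != "---":
        return {}
    settings = {}
    for line in lines[1:]:
        if line.strip() == "---":
            break
        key, sep, raw = line.partition(":")
        if sep:
            value = raw.strip()
            settings[key.strip()] = BOOLEANS.get(value, value)
    return settings


def load_settings(path: Path) -> dict:
    """Hypothetical helper: overlay the file's settings on DEFAULTS."""
    text = path.read_text(encoding="utf-8") if path.is_file() else ""
    return {**DEFAULTS, **parse_settings(text)}
```

Document each default in the README's Configuration section so users know what they get without the file.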

## Best Practices

### Documentation Principles

1. **Write for your future self**: Assume you'll forget details
2. **Examples before explanations**: Show, then tell
3. **Progressive disclosure**: Put basic information first and details later
4. **Keep it current**: Update docs when code changes
5. **Test your docs**: Verify examples actually work

### Documentation Locations

1. **In command file**: Core usage, examples, inline explanations
2. **README**: Installation, configuration, troubleshooting
3. **Separate docs**: Detailed guides, tutorials, API reference
4. **Comments**: Implementation details for maintainers

### Documentation Style

1. **Clear and concise**: No unnecessary words
2. **Active voice**: "Run the command", not "The command can be run"
3. **Consistent terminology**: Use the same terms throughout
4. **Well formatted**: Use headings, lists, and code blocks
5. **Accessible**: Assume the reader is a beginner

### Documentation Maintenance

1. **Version everything**: Track what changed when
2. **Deprecate gracefully**: Warn before removing features
3. **Migration guides**: Help users upgrade
4. **Archive old docs**: Keep old versions accessible
5. **Review regularly**: Ensure docs match reality
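Graceful deprecation can be sketched as a small table that warns first and errors only after removal. The flag names and versions reuse the earlier changelog example; the table layout and `deprecation_messages` are hypothetical.

```python
# Hypothetical layout: flag -> (deprecated in, removed in, replacement).
DEPRECATIONS = {
    "--legacy-mode": ((2, 1, 0), (3, 0, 0), "--modern-mode"),
}


def deprecation_messages(args: list[str], version: tuple[int, int, int]) -> list[str]:
    """Hypothetical helper: warn about deprecated flags, reject removed ones."""
    messages = []
    for flag in args:
        if flag not in DEPRECATIONS:
            continue
        deprecated_in, removed_in, replacement = DEPRECATIONS[flag]
        removed = ".".join(map(str, removed_in))
        if version >= removed_in:
            messages.append(f"ERROR: {flag} was removed in v{removed}; use {replacement}")
        elif version >= deprecated_in:
            messages.append(f"WARNING: {flag} will be removed in v{removed}; use {replacement}")
    return messages
```

Every message names the replacement, so it also serves as a one-line migration guide.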

## Documentation Checklist

Before releasing a command:

- [ ] Description in frontmatter is clear
- [ ] `argument-hint` documents all arguments
- [ ] Usage examples in comments
- [ ] Common use cases shown
- [ ] Error messages are helpful
- [ ] Requirements documented
- [ ] Related commands listed
- [ ] Changelog maintained
- [ ] Version number updated
- [ ] README created/updated
- [ ] Examples actually work
- [ ] Troubleshooting section complete
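Some checklist items can be automated. This sketch covers the `argument-hint` item by comparing bracketed placeholders with the positional arguments the file uses, assuming one `[placeholder]` per position; `undocumented_arguments` is a hypothetical helper.

```python
import re


def undocumented_arguments(text: str) -> list[int]:
    """Hypothetical helper: positions used as $N but not covered by the hint."""
    hint = re.search(r"^argument-hint:(.*)$", text, re.MULTILINE)
    # Assumption: the Nth [placeholder] in the hint documents $N.
    documented = len(re.findall(r"\[[^\]]+\]", hint.group(1))) if hint else 0
    # This also matches literal text such as "$5", so review any hits by hand.
    used = {int(number) for number in re.findall(r"\$(\d+)", text)}
    return sorted(number for number in used if number > documented)
```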

Good documentation makes commands self-service: users answer their own questions, and maintainers field fewer support requests.
