# Command Frontmatter Reference

Complete reference for YAML frontmatter fields in slash commands.

## Frontmatter Overview

YAML frontmatter is optional metadata at the start of command files:

```markdown
---
description: Brief description
allowed-tools: Read, Write
model: sonnet
argument-hint: [arg1] [arg2]
---

Command prompt content here...
```

All fields are optional. Commands work without any frontmatter.
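
To make the boundary between frontmatter and prompt concrete, here is a minimal sketch of how a command file could be split. The `split_frontmatter` helper is hypothetical, and it assumes that frontmatter exists only when the first line is `---`; it is not the parser Claude Code uses.

```python
def split_frontmatter(text: str) -> tuple[str, str]:
    """Hypothetical helper: return (frontmatter, prompt) for a command file."""
    lines = text.splitlines()
    # Assumption: frontmatter exists only if the first line is "---".
    if not lines or lines[0].strip() != "---":
        return "", text.strip()
    # The next "---" line closes the frontmatter; the rest is the prompt.
    for i, line in enumerate(lines[1:], start=1):
        if line.strip() == "---":
            return "\n".join(lines[1:i]), "\n".join(lines[i + 1:]).strip()
    raise ValueError("frontmatter is missing its closing '---'")


command = "---\nmodel: sonnet\n---\n\nReview this code."
print(split_frontmatter(command))  # ('model: sonnet', 'Review this code.')
```

A file without a leading `---` is treated as all prompt, which matches the rule that frontmatter is optional.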

## Field Specifications

### description

**Type:** String
**Required:** No
**Default:** First line of command prompt
**Recommended Max Length:** ~60 characters, for clean `/help` display

**Purpose:** Describes what the command does, shown in `/help` output

**Examples:**
```yaml
description: Review code for security issues
```
```yaml
description: Deploy to staging environment
```
```yaml
description: Generate API documentation
```

**Best practices:**
- Keep under 60 characters for clean display
- Start with a verb (Review, Deploy, Generate)
- Be specific about what the command does
- Avoid the redundant words "command" and "slash command"

**Good:**
- ✅ "Review PR for code quality and security"
- ✅ "Deploy application to specified environment"
- ✅ "Generate comprehensive API documentation"

**Bad:**
- ❌ "This command reviews PRs" (unnecessary "This command")
- ❌ "Review" (too vague)
- ❌ "A command that reviews pull requests for code quality, security issues, and best practices" (too long)

### allowed-tools

**Type:** String or Array of strings
**Required:** No
**Default:** Inherits from conversation permissions

**Purpose:** Restricts or specifies which tools the command can use

**Formats:**

**Single tool:**
```yaml
allowed-tools: Read
```

**Multiple tools (comma-separated):**
```yaml
allowed-tools: Read, Write, Edit
```

**Multiple tools (array):**
```yaml
allowed-tools:
  - Read
  - Write
  - Bash(git:*)
```

**Tool Patterns:**

**Specific tools:**
```yaml
allowed-tools: Read, Grep, Edit
```

**Bash with command filter:**
```yaml
# Alternatives: keep one line, since duplicate keys are invalid YAML
allowed-tools: Bash(git:*)           # Only git commands
# allowed-tools: Bash(npm:*)         # Only npm commands
# allowed-tools: Bash(docker:*)      # Only docker commands
```

**All tools (not recommended):**
```yaml
allowed-tools: "*"
```

**When to use:**

1. **Security:** Restrict the command to safe operations
   ```yaml
   allowed-tools: Read, Grep  # Read-only command
   ```

2. **Clarity:** Document required tools
   ```yaml
   allowed-tools: Bash(git:*), Read
   ```

3. **Bash execution:** Permit inline bash calls (such as `` !`git diff` ``) whose output is included in the prompt
   ```yaml
   allowed-tools: Bash(git status:*), Bash(git diff:*)
   ```

**Best practices:**
- Be as restrictive as possible
- Use command filters for Bash (e.g., `Bash(git:*)`, not `Bash(*)`)
- Specify the field only when the command needs permissions that differ from the conversation's
- Document why specific tools are needed
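
Because `allowed-tools` accepts either a string or an array, a review script can normalize both forms before looking for overly broad entries. In this sketch, `normalize_tools` and `broad_tools` are hypothetical names, the input is assumed to be the already-parsed YAML value, and command filters are assumed to contain no commas.

```python
from typing import Union

# Entries this reference discourages: all tools, or Bash without a filter.
BROAD_ENTRIES = {"*", "Bash", "Bash(*)"}


def normalize_tools(value: Union[str, list[str]]) -> list[str]:
    """Hypothetical helper: turn either format into a list of tool entries."""
    # Assumption: command filters never contain a comma.
    entries = value.split(",") if isinstance(value, str) else value
    return [entry.strip() for entry in entries if entry.strip()]


def broad_tools(value: Union[str, list[str]]) -> list[str]:
    """Hypothetical check: return the entries that grant unrestricted access."""
    return [tool for tool in normalize_tools(value) if tool in BROAD_ENTRIES]


print(normalize_tools("Bash(git:*), Read"))  # ['Bash(git:*)', 'Read']
print(broad_tools(["Read", "Bash"]))  # ['Bash']
```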

### model

**Type:** String
**Required:** No
**Default:** Inherits from conversation
**Values:** `sonnet`, `opus`, `haiku`

**Purpose:** Specifies which Claude model executes the command

**Examples:**
```yaml
model: haiku    # Fast, efficient for simple tasks
```
```yaml
model: sonnet   # Balanced performance
```
```yaml
model: opus     # Maximum capability for complex tasks
```

**When to use:**

**Use `haiku` for:**
- Simple, formulaic commands
- Tasks that need fast execution
- Low-complexity tasks
- Frequent invocations

```yaml
---
description: Format code file
model: haiku
---
```

**Use `sonnet` for:**
- Standard commands
- A balance of speed and quality
- Most common use cases

```yaml
---
description: Review code changes
model: sonnet
---
```

**Use `opus` for:**
- Complex analysis
- Architectural decisions
- Deep code understanding
- Critical tasks

```yaml
---
description: Analyze system architecture
model: opus
---
```

**Best practices:**
- Omit the field unless the command needs a specific model
- Use `haiku` for speed when possible
- Reserve `opus` for genuinely complex tasks
- Test with different models to find the right balance
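
The inheritance rule for `model` can be sketched as a small lookup. The `resolve_model` function is hypothetical, and it assumes that only the three values listed in this reference are accepted and that any other value is an error.

```python
from typing import Optional

# Assumption: only the values listed in this reference are accepted.
VALID_MODELS = {"sonnet", "opus", "haiku"}


def resolve_model(command_model: Optional[str], conversation_model: str) -> str:
    """Hypothetical helper: pick the model that runs the command."""
    # No `model` field: inherit from the conversation.
    if command_model is None:
        return conversation_model
    if command_model not in VALID_MODELS:
        raise ValueError(f"invalid model: {command_model}")
    return command_model


print(resolve_model(None, "opus"))  # opus
print(resolve_model("haiku", "opus"))  # haiku
```

Omitting the field follows whatever model the conversation uses; it does not force `sonnet`.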

### argument-hint

**Type:** String
**Required:** No
**Default:** None

**Purpose:** Documents the expected arguments for users and autocomplete

**Format:**
```yaml
argument-hint: [arg1] [arg2] [optional-arg]
```

**Examples:**

**Single argument:**
```yaml
argument-hint: [pr-number]
```

**Multiple required arguments:**
```yaml
argument-hint: [environment] [version]
```

**Optional arguments:**
```yaml
argument-hint: [file-path] [options]
```

**Descriptive names:**
```yaml
argument-hint: [source-branch] [target-branch] [commit-message]
```

**Best practices:**
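- Wrap each argument in square brackets `[]`
- Use descriptive names (not `arg1`, `arg2`)
- State in the description which arguments are optional, since brackets look the same for both kinds
- Match the order of the positional arguments (`$1`, `$2`, ...) in the command
- Keep the hint concise but clear
- Quote the value (`"[environment] [version]"`) if the file goes through a strict YAML parser, which reads `[a]` as a list and rejects `[a] [b]`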

**Examples by pattern:**

**Simple command:**
```markdown
---
description: Fix issue by number
argument-hint: [issue-number]
---

Fix issue #$1...
```

**Multi-argument:**
```markdown
---
description: Deploy to environment
argument-hint: [app-name] [environment] [version]
---

Deploy $1 to $2 using version $3...
```

**With options:**
```markdown
---
description: Run tests with options
argument-hint: [test-pattern] [options]
---

Run tests matching $1 with options: $2
```
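
The patterns above pair the Nth bracketed name with `$N` in the prompt. This sketch checks that pairing and previews the substitution. Both helper names are hypothetical, and the sample arguments are made up.

```python
import re


def hint_matches_prompt(hint: str, prompt: str) -> bool:
    """Hypothetical check: hint names line up with $1..$N in the prompt."""
    names = re.findall(r"\[([^\]]+)\]", hint)
    used = sorted({int(n) for n in re.findall(r"\$(\d+)", prompt)})
    return used == list(range(1, len(names) + 1))


def expand(prompt: str, args: list[str]) -> str:
    """Hypothetical preview: replace each $N with the Nth argument."""

    def lookup(match: re.Match) -> str:
        index = int(match.group(1)) - 1
        return args[index]

    return re.sub(r"\$(\d+)", lookup, prompt)


hint = "[app-name] [environment] [version]"
prompt = "Deploy $1 to $2 using version $3..."
print(hint_matches_prompt(hint, prompt))  # True
print(expand(prompt, ["api", "staging", "1.2.0"]))
# Deploy api to staging using version 1.2.0...
```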

### disable-model-invocation

**Type:** Boolean
**Required:** No
**Default:** false

**Purpose:** Prevents the SlashCommand tool from invoking the command programmatically

**Examples:**
```yaml
disable-model-invocation: true
```

**When to use:**

1. **Manual-only commands:** Commands requiring user judgment
   ```yaml
   ---
   description: Approve deployment to production
   disable-model-invocation: true
   ---
   ```

2. **Destructive operations:** Commands with irreversible effects
   ```yaml
   ---
   description: Delete all test data
   disable-model-invocation: true
   ---
   ```

3. **Interactive workflows:** Commands needing user input
   ```yaml
   ---
   description: Walk through setup wizard
   disable-model-invocation: true
   ---
   ```

**Default behavior (false):**
- The command is available to the SlashCommand tool
- Claude can invoke it programmatically
- Users can still invoke it manually

**When true:**
- The command runs only when a user types `/command`
- It is not available to the SlashCommand tool
- This is safer for sensitive operations
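
The two behaviors reduce to one rule, sketched here with a hypothetical `can_invoke` function. The caller labels `"user"` and `"model"`, the command names, and the parsed-dictionary input are assumptions made for illustration.

```python
def can_invoke(frontmatter: dict, caller: str) -> bool:
    """Hypothetical rule: may this caller ("user" or "model") run the command?"""
    # Manual invocation is allowed regardless of the flag.
    if caller == "user":
        return True
    # The flag defaults to false, so the model is allowed unless it is set.
    return not frontmatter.get("disable-model-invocation", False)


# Hypothetical command names mapped to their parsed frontmatter.
commands = {
    "review": {},
    "approve-deploy": {"disable-model-invocation": True},
}
model_visible = [name for name, fm in commands.items() if can_invoke(fm, "model")]
print(model_visible)  # ['review']
```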

**Best practices:**
- Use sparingly (it limits Claude's autonomy)
- Document the reason in a comment inside the command
- If a task is always manual, consider whether it needs to be a command at all

## Complete Examples

### Minimal Command

No frontmatter needed:

```markdown
Review this code for common issues and suggest improvements.
```

### Simple Command

Just description:

```markdown
---
description: Review code for issues
---

Review this code for common issues and suggest improvements.
```

### Standard Command

Description and tools:

```markdown
---
description: Review Git changes
allowed-tools: Bash(git:*), Read
---

Current changes: !`git diff --name-only`

Review each changed file for:
- Code quality
- Potential bugs
- Best practices
```
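
In this example the inline `git diff` call depends on the `Bash(git:*)` filter. The sketch below lists inline calls that no filter covers. The `uncovered_calls` name is hypothetical, and it assumes that `Bash(prefix:*)` matches any command starting with `prefix`; the real permission matching may be stricter, for example with chained shell commands.

```python
import re


def uncovered_calls(allowed_tools: str, prompt: str) -> list[str]:
    """Hypothetical check: inline bash calls not matched by a Bash filter."""
    # Collect the prefix from each Bash(prefix:*) entry.
    prefixes = re.findall(r"Bash\(([^)]*):\*\)", allowed_tools)
    # Collect each command written as !`command` in the prompt.
    calls = re.findall(r"!`([^`]+)`", prompt)
    # Assumption: a filter matches the bare prefix or the prefix plus arguments.
    return [
        call
        for call in calls
        if not any(call == p or call.startswith(p + " ") for p in prefixes)
    ]


prompt = "Current changes: !`git diff --name-only`"
print(uncovered_calls("Bash(git:*), Read", prompt))  # []
print(uncovered_calls("Bash(git status:*)", prompt))  # ['git diff --name-only']
```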

### Complex Command

All common fields:

```markdown
---
description: Deploy application to environment
argument-hint: [app-name] [environment] [version]
allowed-tools: Bash(kubectl:*), Bash(helm:*), Read
model: sonnet
---

Deploy $1 to $2 environment using version $3

Pre-deployment checks:
- Verify $2 configuration
- Check cluster status: !`kubectl cluster-info`
- Validate version $3 exists

Proceed with the deployment, following the deployment runbook.
```

### Manual-Only Command

Restricted invocation:

```markdown
---
description: Approve production deployment
argument-hint: [deployment-id]
disable-model-invocation: true
allowed-tools: Bash(gh:*)
---

<!--
MANUAL APPROVAL REQUIRED
This command requires human judgment and cannot be automated.
-->

Review deployment $1 for production approval:

Deployment details: !`gh api /deployments/$1`

Verify:
- All tests passed
- Security scan clean
- Stakeholder approval
- Rollback plan ready

Type "APPROVED" to confirm deployment.
```

## Validation

### Common Errors

**Invalid YAML syntax:**
```yaml
---
description: Missing quote
allowed-tools: Read, Write
model: sonnet
---  # ❌ Missing closing quote above
```

**Fix:** Close the quote, then validate the YAML syntax

**Incorrect tool specification:**
```yaml
allowed-tools: Bash  # ❌ Missing command filter
```

**Fix:** Use `Bash(git:*)` format

**Invalid model name:**
```yaml
model: gpt4  # ❌ Not a valid Claude model
```

**Fix:** Use `sonnet`, `opus`, or `haiku`

### Validation Checklist

Before committing a command:
- [ ] YAML syntax is valid
- [ ] `description` is under 60 characters
- [ ] `allowed-tools` uses a supported format
- [ ] `model`, if specified, is a valid value
- [ ] `argument-hint` matches the positional arguments
- [ ] `disable-model-invocation` is set only where needed
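
Most of the checklist can be automated before a commit. This is a minimal sketch with hypothetical `parse_flat` and `validate` functions. It assumes flat `key: value` frontmatter with no arrays or comments, so it catches an unclosed quote but does not replace a full YAML parser.

```python
import re

# Assumption: only the values listed in this reference are accepted.
VALID_MODELS = {"sonnet", "opus", "haiku"}


def parse_flat(frontmatter: str) -> dict[str, str]:
    """Hypothetical parser for flat `key: value` lines (no arrays or comments)."""
    fields = {}
    for line in frontmatter.splitlines():
        if not line.strip():
            continue
        key, sep, value = line.partition(":")
        if not sep:
            raise ValueError(f"expected 'key: value': {line}")
        key, value = key.strip(), value.strip()
        # A value that opens with a quote must close with the same quote.
        if value[:1] in ('"', "'"):
            if len(value) < 2 or value[-1] != value[0]:
                raise ValueError(f"unclosed quote in {key}")
            value = value[1:-1]
        fields[key] = value
    return fields


def validate(frontmatter: str, prompt: str) -> list[str]:
    """Hypothetical checklist runner: return one message per failed item."""
    try:
        fields = parse_flat(frontmatter)
    except ValueError as error:
        return [str(error)]

    problems = []
    if len(fields.get("description", "")) >= 60:
        problems.append("description is too long")
    tools = [t.strip() for t in fields.get("allowed-tools", "").split(",")]
    if "Bash" in tools:
        problems.append("Bash has no command filter")
    if "model" in fields and fields["model"] not in VALID_MODELS:
        problems.append("invalid model")
    # The number of hint names should equal the highest $N in the prompt.
    hint_count = len(re.findall(r"\[[^\]]+\]", fields.get("argument-hint", "")))
    highest = max((int(n) for n in re.findall(r"\$(\d+)", prompt)), default=0)
    if hint_count != highest:
        problems.append("argument-hint does not match positional arguments")
    if fields.get("disable-model-invocation", "false") not in ("true", "false"):
        problems.append("disable-model-invocation must be true or false")
    return problems


print(validate("allowed-tools: Bash\nmodel: gpt4", "Review this code."))
# ['Bash has no command filter', 'invalid model']
```

Whether `disable-model-invocation` is appropriate for a given command remains a judgment call; the sketch checks only that the value is a boolean.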

## Best Practices Summary

1. **Start minimal:** Add frontmatter only when needed
2. **Document arguments:** Always set `argument-hint` when a command takes arguments
3. **Restrict tools:** Use the most restrictive `allowed-tools` value that works
4. **Choose the right model:** Use `haiku` for speed, `opus` for complexity
5. **Use manual-only sparingly:** Set `disable-model-invocation` only when necessary
6. **Clear descriptions:** Make commands discoverable in `/help`
7. **Test thoroughly:** Verify frontmatter works as expected
