# Interactive Command Patterns

A guide to creating commands that collect user input and decisions through the AskUserQuestion tool.

## Overview

Some commands need user input that doesn't work well with simple arguments. For example:
- Choosing between multiple complex options with trade-offs
- Selecting multiple items from a list
- Making decisions that require explanation
- Gathering preferences or configuration interactively

For these cases, use the **AskUserQuestion tool** within command execution rather than relying on command arguments.

## When to Use AskUserQuestion

### Use AskUserQuestion When:

1. **Multiple choice decisions** with explanations needed
2. **Complex options** that require context to choose
3. **Multi-select scenarios** (choosing multiple items)
4. **Preference gathering** for configuration
5. **Interactive workflows** that adapt based on answers

### Use Command Arguments When:

1. **Simple values** (file paths, numbers, names)
2. **Known inputs** the user already has
3. **Scriptable workflows** that must run without prompts
4. **Fast invocations** where prompting would slow the user down

## AskUserQuestion Basics

### Tool Parameters

```typescript
// Input object passed to the AskUserQuestion tool
const toolInput = {
  questions: [
    {
      question: "Which authentication method should we use?",
      header: "Auth method",  // Short label (max 12 chars)
      multiSelect: false,     // true for multiple selection
      options: [              // 2-4 options per question
        {
          label: "OAuth 2.0",
          description: "Industry standard, supports multiple providers"
        },
        {
          label: "JWT",
          description: "Stateless, good for APIs"
        },
        {
          label: "Session",
          description: "Traditional, server-side state"
        }
      ]
    }
  ]
};
```

**Key points:**
- Users can always choose "Other" to provide custom input (automatic)
- `multiSelect: true` allows selecting multiple options
- Each question takes 2-4 options
- Each tool call takes 1-4 questions
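The numeric limits above can be checked mechanically while drafting a command. This is a minimal sketch: the field names come from the parameter example, while the `Question` and `QuestionOption` types and the `findLimitViolations` helper are hypothetical and not part of the tool.

```typescript
// Hypothetical types that mirror the parameter example.
interface QuestionOption {
  label: string;
  description: string;
}

interface Question {
  question: string;
  header: string;
  multiSelect: boolean;
  options: QuestionOption[];
}

// Hypothetical helper: returns one message per limit the draft breaks.
function findLimitViolations(questions: Question[]): string[] {
  const problems: string[] = [];
  if (questions.length < 1 || questions.length > 4) {
    problems.push(`expected 1-4 questions, got ${questions.length}`);
  }
  for (const q of questions) {
    if (q.header.length > 12) {
      problems.push(`header "${q.header}" exceeds 12 characters`);
    }
    if (q.options.length < 2 || q.options.length > 4) {
      problems.push(`"${q.header}" needs 2-4 options, got ${q.options.length}`);
    }
  }
  return problems;
}

// A draft with a 14-character header and a single option breaks two limits.
const draft: Question = {
  question: "Which authentication method should we use?",
  header: "Authentication",
  multiSelect: false,
  options: [{ label: "JWT", description: "Stateless, good for APIs" }],
};
console.log(findLimitViolations([draft]).join("\n"));
```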

## Command Pattern for User Interaction

### Basic Interactive Command

```markdown
---
description: Interactive setup command
allowed-tools: AskUserQuestion, Write
---

# Interactive Plugin Setup

This command will guide you through configuring the plugin with a series of questions.

## Step 1: Gather Configuration

Use the AskUserQuestion tool to ask:

**Question 1 - Deployment target:**
- header: "Deploy to"
- question: "Which deployment platform will you use?"
- options:
  - AWS (Amazon Web Services with ECS/EKS)
  - GCP (Google Cloud with GKE)
  - Azure (Microsoft Azure with AKS)
  - Local (Docker on local machine)

**Question 2 - Environment strategy:**
- header: "Environments"
- question: "How many environments do you need?"
- options:
  - Single (Just production)
  - Standard (Dev, Staging, Production)
  - Complete (Dev, QA, Staging, Production)

**Question 3 - Features to enable:**
- header: "Features"
- question: "Which features do you want to enable?"
- multiSelect: true
- options:
  - Auto-scaling (Automatic resource scaling)
  - Monitoring (Health checks and metrics)
  - CI/CD (Automated deployment pipeline)
  - Backups (Automated database backups)

## Step 2: Process Answers

Based on the answers received from AskUserQuestion:

1. Parse the deployment target choice
2. Set up environment-specific configuration
3. Enable selected features
4. Generate configuration files

## Step 3: Generate Configuration

Create `.claude/plugin-name.local.md` with:

~~~markdown
---
deployment_target: [answer from Q1]
environments: [answer from Q2]
features:
  auto_scaling: [true if selected in Q3, otherwise false]
  monitoring: [true if selected in Q3, otherwise false]
  ci_cd: [true if selected in Q3, otherwise false]
  backups: [true if selected in Q3, otherwise false]
---

# Plugin Configuration

Generated: [timestamp]
Target: [deployment_target]
Environments: [environments]
~~~

## Step 4: Confirm and Next Steps

Confirm that the configuration file was created and tell the user what to do next.
```
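Steps 2 and 3 map three answers onto a settings file. The command itself stays plain Markdown; the sketch below only spells out that mapping. It assumes the answers have already been collected into a hypothetical `SetupAnswers` shape, with the multi-select answer as an array of labels, and `renderConfig` is likewise a hypothetical name.

```typescript
// Assumed shape of the collected answers (not the tool's documented output).
interface SetupAnswers {
  deployTo: string;
  environments: string;
  features: string[];
}

// Option label from Question 3 -> frontmatter key from Step 3.
const FEATURE_KEYS: [string, string][] = [
  ["Auto-scaling", "auto_scaling"],
  ["Monitoring", "monitoring"],
  ["CI/CD", "ci_cd"],
  ["Backups", "backups"],
];

// Hypothetical helper: builds the text of the settings file.
function renderConfig(answers: SetupAnswers, timestamp: string): string {
  // Every feature gets an explicit true or false.
  const featureLines = FEATURE_KEYS.map(
    ([label, key]) => `  ${key}: ${answers.features.includes(label)}`,
  );
  return [
    "---",
    // JSON.stringify produces a double-quoted, escaped value for the frontmatter.
    `deployment_target: ${JSON.stringify(answers.deployTo)}`,
    `environments: ${JSON.stringify(answers.environments)}`,
    "features:",
    ...featureLines,
    "---",
    "",
    "# Plugin Configuration",
    "",
    `Generated: ${timestamp}`,
    `Target: ${answers.deployTo}`,
    `Environments: ${answers.environments}`,
  ].join("\n");
}

const configText = renderConfig(
  { deployTo: "GCP", environments: "Standard", features: ["Monitoring"] },
  new Date().toISOString(),
);
console.log(configText);
```

Quoting the string values matters because a free-text "Other" answer may contain a colon or `#`, either of which can change how unquoted YAML is parsed.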

### Multi-Stage Interactive Workflow

```markdown
---
description: Multi-stage interactive workflow
allowed-tools: AskUserQuestion, Read, Write, Bash
---

# Multi-Stage Deployment Setup

This command walks through deployment setup in stages, adapting based on your answers.

## Stage 1: Basic Configuration

Use AskUserQuestion to ask about deployment basics, including whether the deployment is "Simple" or "Advanced".

Based on answers, determine which additional questions to ask.

## Stage 2: Advanced Options (Conditional)

If user selected "Advanced" deployment in Stage 1:

Use AskUserQuestion to ask about:
- Load balancing strategy
- Caching configuration
- Security hardening options

If user selected "Simple" deployment:
- Skip advanced questions
- Use sensible defaults

## Stage 3: Confirmation

Show summary of all selections.

Use AskUserQuestion for final confirmation:
- header: "Confirm"
- question: "Does this configuration look correct?"
- options:
  - Yes (Proceed with setup)
  - No (Start over)
  - Modify (Let me adjust specific settings)

If "No", return to Stage 1. If "Modify", ask which setting to change, then confirm again.

## Stage 4: Execute Setup

Based on confirmed configuration, execute setup steps.
```
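The four stages form a small state machine, and writing out the transitions helps reveal branches the command text forgets to cover. In this sketch the stage names and `nextStage` are hypothetical, and routing a free-text confirmation answer to the modify step is an assumption.

```typescript
// Hypothetical stage names for the workflow.
type Stage = "basic" | "advanced" | "confirm" | "modify" | "execute";

// Given the current stage and the user's answer, pick the next stage.
function nextStage(current: Stage, answer: string): Stage {
  switch (current) {
    case "basic":
      // Only "Advanced" unlocks Stage 2; anything else uses defaults.
      return answer === "Advanced" ? "advanced" : "confirm";
    case "advanced":
    case "modify":
      // Any change is confirmed again before execution.
      return "confirm";
    case "confirm":
      if (answer === "Yes") return "execute";
      if (answer === "No") return "basic";
      // Assumption: "Modify" and free-text answers both mean "adjust something".
      return "modify";
    case "execute":
      return "execute";
  }
}

console.log(nextStage("basic", "Simple")); // confirm
```

The only path into `execute` from another stage is an explicit "Yes", so no unexpected answer can start the setup.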

## Interactive Question Design

### Question Structure

**Good questions:**
```markdown
Question: "Which database should we use for this project?"
Header: "Database"
Options:
  - PostgreSQL (Relational, ACID compliant, best for complex queries)
  - MongoDB (Document store, flexible schema, best for rapid iteration)
  - Redis (In-memory, fast, best for caching and sessions)
```

**Poor questions:**
```markdown
Question: "Database?"  // Too vague
Header: "DB"  // Unclear abbreviation
Options:
  - Option 1  // Not descriptive
  - Option 2
```
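These examples write each option as `Label (Description)`, which corresponds to the `label` and `description` fields of the tool input. A minimal sketch of that correspondence, using a hypothetical `parseOption` helper, also shows why the poor example falls short: its options carry no description at all.

```typescript
interface QuestionOption {
  label: string;
  description: string;
}

// Hypothetical helper: turns "- Label (Description)" into an option object.
function parseOption(line: string): QuestionOption {
  // Optional bullet, shortest label before "(", description up to the final ")".
  const match = /^\s*-?\s*(.+?)\s*\((.+)\)\s*$/.exec(line);
  if (!match) {
    throw new Error(`option has no description: ${line.trim()}`);
  }
  return { label: match[1], description: match[2] };
}

const redis = parseOption("  - Redis (In-memory, fast, best for caching and sessions)");
console.log(redis.label); // Redis
```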

### Option Design Best Practices

**Clear labels:**
- Use 1-5 words
- Specific and descriptive
- No jargon without context

**Helpful descriptions:**
- Explain what the option means
- Mention key benefits or trade-offs
- Help the user make an informed decision
- Keep to 1-2 sentences

**Appropriate number:**
- 2-4 options per question
- Don't overwhelm with too many choices
- Group related options
- Don't add your own "Other" option; it is provided automatically
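The countable guidelines here (label length, description length, no duplicate "Other") can be sketched as a lint pass. `lintOption` is a hypothetical helper, and its sentence count is a rough heuristic that abbreviations such as "e.g." would inflate.

```typescript
// Hypothetical helper: checks one option against the design guidelines.
function lintOption(label: string, description: string): string[] {
  const problems: string[] = [];

  const words = label.split(/\s+/).filter((w) => w.length > 0).length;
  if (words < 1 || words > 5) {
    problems.push("label should be 1-5 words");
  }
  if (label.trim().toLowerCase() === "other") {
    problems.push('"Other" is provided automatically');
  }

  // Heuristic: a sentence ends at ".", "!" or "?" followed by whitespace or end of text.
  const sentences = description
    .split(/[.!?]+(?:\s+|$)/)
    .filter((s) => s.trim().length > 0).length;
  if (sentences < 1 || sentences > 2) {
    problems.push("description should be 1-2 sentences");
  }
  return problems;
}

console.log(lintOption("JWT", "Stateless, good for APIs").length); // 0
```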

### Multi-Select Questions

**When to use multiSelect:**

```markdown
Use AskUserQuestion for enabling features:

Question: "Which features do you want to enable?"
Header: "Features"
multiSelect: true  // Allow selecting multiple
Options:
  - Logging (Detailed operation logs)
  - Metrics (Performance monitoring)
  - Alerts (Error notifications)
  - Backups (Automatic backups)
```

The user can select any combination: none, some, or all.

**When NOT to use multiSelect:**

```markdown
Question: "Which authentication method?"
multiSelect: false  // Only one auth method makes sense
```

Mutually exclusive choices should not use multiSelect.
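A multi-select answer needs more handling than a single choice: each offered option is either on or off, and "Other" can add text that matches no option. Multi-select answers join the selected labels with commas; `splitSelections` is a hypothetical name.

```typescript
interface SplitResult {
  flags: Record<string, boolean>; // one entry per offered option
  custom: string[];               // entries that match no offered label
}

// Hypothetical helper; the answer is a string of labels joined with commas.
function splitSelections(offered: string[], answer: string): SplitResult {
  const selected = answer.split(",").map((s) => s.trim()).filter((s) => s !== "");
  const flags: Record<string, boolean> = {};
  for (const label of offered) {
    flags[label] = selected.includes(label);
  }
  // Anything not offered is treated as free text from "Other".
  const custom = selected.filter((s) => !offered.includes(s));
  return { flags, custom };
}

const picked = splitSelections(
  ["Logging", "Metrics", "Alerts", "Backups"],
  "Metrics, Tracing",
);
console.log(picked.custom.join(", ")); // Tracing
```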

## Command Patterns with AskUserQuestion

### Pattern 1: Simple Yes/No Decision

```markdown
---
description: Command with confirmation
allowed-tools: AskUserQuestion, Bash
---

# Destructive Operation

This operation will delete all cached data.

Use AskUserQuestion to confirm:

Question: "This will delete all cached data. Are you sure?"
Header: "Confirm"
Options:
  - Yes (Proceed with deletion)
  - No (Cancel operation)

If user selects "Yes":
  Execute deletion
  Report completion

If user selects "No":
  Cancel operation
  Exit without changes
```
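Because "Other" is always available, a yes/no question can return more than two values. A cautious reading of this pattern runs the destructive step only on an exact "Yes". The sketch below uses a hypothetical `runIfConfirmed` helper and an in-memory array as a stand-in for the cache.

```typescript
// Hypothetical helper: runs the action only on an explicit "Yes".
function runIfConfirmed(answer: string | undefined, action: () => void): string {
  if (answer !== "Yes") {
    // Covers "No", free text from "Other", and a missing answer.
    return "Cancelled: no changes made";
  }
  action();
  return "Deletion complete";
}

// Stand-in for cached data.
const cachedKeys = ["user:1", "user:2"];
const clearCache = () => {
  cachedKeys.length = 0;
};

console.log(runIfConfirmed("only the old entries", clearCache)); // Cancelled: no changes made
```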

### Pattern 2: Multiple Configuration Questions

```markdown
---
description: Multi-question configuration
allowed-tools: AskUserQuestion, Write
---

# Project Configuration Setup

Gather configuration through multiple questions.

Use AskUserQuestion with multiple questions in one call:

**Question 1:**
- question: "Which programming language?"
- header: "Language"
- options: Python, TypeScript, Go, Rust

**Question 2:**
- question: "Which test framework?"
- header: "Testing"
- options: Jest, PyTest, Go Test, Cargo Test
  (Adapt based on language from Q1)

**Question 3:**
- question: "Which CI/CD platform?"
- header: "CI/CD"
- options: GitHub Actions, GitLab CI, CircleCI

**Question 4:**
- question: "Which features do you need?"
- header: "Features"
- multiSelect: true
- options: Linting, Type checking, Code coverage, Security scanning

Process all answers together to generate cohesive configuration.
```
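The user may pick a test framework that does not fit the language. One way to catch this while processing the answers is sketched here; the pairing table follows the options listed in the pattern, and `suggestFramework` is a hypothetical name.

```typescript
// Framework offered in Question 2 for each language in Question 1.
const FRAMEWORK_FOR = new Map<string, string>([
  ["python", "pytest"],
  ["typescript", "jest"],
  ["go", "go test"],
  ["rust", "cargo test"],
]);

// Hypothetical helper: returns the matching framework when the pair disagrees,
// or null when the pair agrees or the language is not in the table.
function suggestFramework(language: string, framework: string): string | null {
  const expected = FRAMEWORK_FOR.get(language.toLowerCase());
  if (expected === undefined || expected === framework.toLowerCase()) {
    return null;
  }
  return expected;
}

console.log(suggestFramework("Rust", "Jest")); // cargo test
```

A non-null result is a cue to ask a follow-up question rather than to override the user's choice silently.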

### Pattern 3: Conditional Question Flow

```markdown
---
description: Conditional interactive workflow
allowed-tools: AskUserQuestion, Read, Write
---

# Adaptive Configuration

## Question 1: Deployment Complexity

Use AskUserQuestion:

Question: "How complex is your deployment?"
Header: "Complexity"
Options:
  - Simple (Single server, straightforward)
  - Standard (Multiple servers, load balancing)
  - Complex (Microservices, orchestration)

## Conditional Questions Based on Answer

If answer is "Simple":
  - No additional questions
  - Use minimal configuration

If answer is "Standard":
  - Ask about load balancing strategy
  - Ask about scaling policy

If answer is "Complex":
  - Ask about orchestration platform (Kubernetes, Docker Swarm)
  - Ask about service mesh (Istio, Linkerd, None)
  - Ask about monitoring (Prometheus, Datadog, CloudWatch)
  - Ask about logging aggregation

## Process Conditional Answers

Generate configuration appropriate for selected complexity level.
```
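The branches in this pattern amount to a lookup from the first answer to a list of follow-up topics. A minimal sketch, where `followUpsFor` is hypothetical and returning `null` for an unrecognized answer is an assumed convention:

```typescript
// Follow-up topics per complexity level, taken from the pattern.
const FOLLOW_UPS = new Map<string, string[]>([
  ["Simple", []],
  ["Standard", ["load balancing strategy", "scaling policy"]],
  ["Complex", ["orchestration platform", "service mesh", "monitoring", "logging aggregation"]],
]);

// Hypothetical helper. An empty array means "ask nothing more";
// null (assumed convention) means the answer was free text and needs clarifying.
function followUpsFor(complexity: string): string[] | null {
  return FOLLOW_UPS.get(complexity) ?? null;
}

console.log(JSON.stringify(followUpsFor("Simple"))); // []
```

The largest branch has four topics, so each branch fits in a single follow-up call.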

### Pattern 4: Iterative Collection

```markdown
---
description: Collect multiple items iteratively
allowed-tools: AskUserQuestion, Write
---

# Collect Team Members

We'll collect team member information for the project.

## Question: How many team members?

Use AskUserQuestion:

Question: "How many team members should we set up?"
Header: "Team size"
Options:
  - 2 people
  - 3 people
  - 4 people
  - 6 people

## Iterate Through Team Members

For each team member (1 to N based on answer):

Use AskUserQuestion for member details:

Question: "What role for team member [number]?"
Header: "Role"
Options:
  - Frontend Developer
  - Backend Developer
  - DevOps Engineer
  - QA Engineer
  - Designer

Store each member's information.

## Generate Team Configuration

After collecting all N members, create team configuration file with all members and their roles.
```
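The role questions do not depend on each other, so they could be grouped up to four per call instead of asked one call at a time. This sketch of that variation assumes the size answer starts with a number, as the "N people" labels do; `planRoleCalls` is a hypothetical helper.

```typescript
const MAX_QUESTIONS_PER_CALL = 4;

// Hypothetical helper: returns one array of question texts per tool call.
function planRoleCalls(sizeAnswer: string): string[][] {
  // parseInt reads the leading digits of labels such as "6 people".
  const size = parseInt(sizeAnswer, 10);
  if (!Number.isInteger(size) || size < 1) {
    throw new Error(`cannot read a team size from "${sizeAnswer}"`);
  }
  const calls: string[][] = [];
  for (let start = 1; start <= size; start += MAX_QUESTIONS_PER_CALL) {
    const last = Math.min(start + MAX_QUESTIONS_PER_CALL - 1, size);
    const batch: string[] = [];
    for (let n = start; n <= last; n++) {
      batch.push(`What role for team member ${n}?`);
    }
    calls.push(batch);
  }
  return calls;
}

console.log(planRoleCalls("6 people").map((c) => c.length).join(", ")); // 4, 2
```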

### Pattern 5: Dependency Selection

```markdown
---
description: Select dependencies with multi-select
allowed-tools: AskUserQuestion
---

# Configure Project Dependencies

## Question: Required Libraries

Use AskUserQuestion with multiSelect:

Question: "Which libraries does your project need?"
Header: "Dependencies"
multiSelect: true
Options:
  - React (UI framework)
  - Express (Web server)
  - TypeORM (Database ORM)
  - Jest (Testing framework)
  - Axios (HTTP client)

User can select any combination.

## Process Selections

For each selected library:
- Add to package.json dependencies
- Generate sample configuration
- Create usage examples
- Update documentation
```
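Five libraries exceed the four-option limit of a single question, so longer lists have to be spread across several questions. Grouping by theme reads best; when no theme is obvious, an even split avoids leaving one option on its own. `splitOptions` below is a hypothetical helper for that fallback.

```typescript
// Hypothetical helper: splits a list into evenly sized groups of 2-4 items.
function splitOptions<T>(items: T[]): T[][] {
  if (items.length < 2) {
    throw new Error("a question needs at least 2 options");
  }
  const groupCount = Math.ceil(items.length / 4);
  const base = Math.floor(items.length / groupCount);
  const extra = items.length % groupCount; // the first `extra` groups get one more item
  const groups: T[][] = [];
  let start = 0;
  for (let g = 0; g < groupCount; g++) {
    const size = base + (g < extra ? 1 : 0);
    groups.push(items.slice(start, start + size));
    start += size;
  }
  return groups;
}

const libraryGroups = splitOptions(["React", "Express", "TypeORM", "Jest", "Axios"]);
console.log(libraryGroups.map((g) => g.length).join(", ")); // 3, 2
```

Plain chunking by four would turn five items into groups of 4 and 1, and the second group would fall below the two-option minimum.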

## Best Practices for Interactive Commands

### Question Design

1. **Clear and specific**: Question should be unambiguous
2. **Concise header**: Max 12 characters for clean display
3. **Helpful options**: Labels are clear, descriptions explain trade-offs
4. **Appropriate count**: 2-4 options per question, 1-4 questions per call
5. **Logical order**: Questions flow naturally

### Error Handling

```markdown
# Handle AskUserQuestion Responses

After calling AskUserQuestion, verify answers received:

If answers are empty or invalid:
  Something went wrong gathering responses.

  Please try again or provide configuration manually:
  [Show alternative approach]

  Exit.

If answers look correct:
  Process as expected
```
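"Empty or invalid" is easier to act on when the check names the affected questions. Answers are keyed by question text, multi-select answers join labels with commas, and `missingAnswers` is a hypothetical helper.

```typescript
// Answer shape: question text -> label (single-select) or comma-joined labels (multi-select).
type Answers = Record<string, string | undefined>;

// Hypothetical helper: lists the questions that have no usable answer.
function missingAnswers(questions: string[], answers: Answers): string[] {
  return questions.filter((question) => {
    const value = answers[question];
    if (value === undefined) return true;
    return value.trim() === "";
  });
}

const gaps = missingAnswers(
  [
    "Which programming language?",
    "Which test framework?",
    "Which CI/CD platform?",
    "Which features do you need?",
  ],
  {
    "Which programming language?": "Go",
    "Which test framework?": " ",
    "Which features do you need?": "Linting, Type checking",
  },
);
console.log(gaps.join(", ")); // Which test framework?, Which CI/CD platform?
```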

### Progressive Disclosure

```markdown
# Start Simple, Get Detailed as Needed

## Question 1: Setup Type

Use AskUserQuestion:

Question: "How would you like to set up?"
Header: "Setup type"
Options:
  - Quick (Use recommended defaults)
  - Custom (Configure all options)
  - Guided (Step-by-step with explanations)

If "Quick":
  Apply defaults, minimal questions

If "Custom":
  Ask all available configuration questions

If "Guided":
  Ask questions with extra explanation
  Provide recommendations along the way
```
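One way to read the three modes is as different views of the same settings list. In this sketch the `Setting` type, `buildPrompts`, and the two sample settings are hypothetical, and "minimal questions" is taken to mean asking only for settings that have no default.

```typescript
type SetupMode = "Quick" | "Custom" | "Guided";

// Hypothetical description of one configurable setting.
interface Setting {
  question: string;
  help: string;
  defaultValue?: string;
}

function buildPrompts(mode: SetupMode, settings: Setting[]): string[] {
  // Assumption: Quick asks only for settings without a default.
  const toAsk =
    mode === "Quick" ? settings.filter((s) => s.defaultValue === undefined) : settings;
  return toAsk.map((s) => {
    if (mode !== "Guided") return s.question;
    // Guided prepends the explanation and, when known, the recommendation.
    const hint = s.defaultValue === undefined ? "" : ` Recommended: ${s.defaultValue}.`;
    return `${s.help}${hint} ${s.question}`;
  });
}

// Hypothetical sample settings.
const sampleSettings: Setting[] = [
  { question: "Which platform?", help: "Where the app runs." },
  { question: "Which log level?", help: "How much gets logged.", defaultValue: "info" },
];
console.log(buildPrompts("Quick", sampleSettings).join(" | ")); // Which platform?
```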

### Multi-Select Guidelines

**Good multi-select use:**
```markdown
Question: "Which features do you want to enable?"
multiSelect: true
Options:
  - Logging
  - Metrics
  - Alerts
  - Backups

Reason: User might want any combination
```

**Bad multi-select use:**
```markdown
Question: "Which database engine?"
multiSelect: true  // ❌ Should be single-select

Reason: Can only use one database engine
```

## Advanced Patterns

### Validation Loop

```markdown
---
description: Interactive with validation
allowed-tools: AskUserQuestion, Bash
---

# Setup with Validation

## Gather Configuration

Use AskUserQuestion to collect settings.

## Validate Configuration

Check if configuration is valid:
- Required dependencies available?
- Settings compatible with each other?
- No conflicts detected?

If validation fails:
  Show validation errors

  Use AskUserQuestion to ask:

  Question: "Configuration has issues. What would you like to do?"
  Header: "Next step"
  Options:
    - Fix (Adjust settings to resolve issues)
    - Override (Proceed despite warnings)
    - Cancel (Abort setup)

  On "Fix", gather settings again and revalidate; on "Override", proceed; on "Cancel", exit.
```
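The control flow of this loop can be sketched as follows. The callbacks stand in for the AskUserQuestion and validation steps; all names and the three-attempt cap are assumptions added for illustration.

```typescript
type Outcome = "valid" | "overridden" | "cancelled";

// Hypothetical helper: gather, validate, and let the user decide on failure.
function validationLoop<T>(
  gather: () => T,
  validate: (config: T) => string[],
  askNextStep: (errors: string[]) => string,
  maxAttempts = 3, // assumed cap so the loop always ends
): Outcome {
  for (let attempt = 1; attempt <= maxAttempts; attempt++) {
    const errors = validate(gather());
    if (errors.length === 0) return "valid";
    const choice = askNextStep(errors);
    if (choice === "Override") return "overridden";
    // "Cancel" and unrecognized answers both stop the loop.
    if (choice !== "Fix") return "cancelled";
  }
  return "cancelled";
}

// Scripted run: the first port is rejected, the user picks "Fix", the second passes.
const ports = [80, 8080];
const outcome = validationLoop(
  () => ports.shift() ?? 0,
  (port) => (port >= 1024 ? [] : [`port ${port} is below 1024`]),
  () => "Fix",
);
console.log(outcome); // valid
```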

### Build Configuration Incrementally

```markdown
---
description: Incremental configuration builder
allowed-tools: AskUserQuestion, Write, Read
---

# Incremental Setup

## Phase 1: Core Settings

Use AskUserQuestion for core settings.

Save to `.claude/config-partial.yml`

## Phase 2: Review Core Settings

Show user the core settings:

Based on these core settings, you need to configure:
- [Setting A] (because you chose [X])
- [Setting B] (because you chose [Y])

Ready to continue?

## Phase 3: Detailed Settings

Use AskUserQuestion for settings based on Phase 1 answers.

Merge with core settings.

## Phase 4: Final Review

Present complete configuration.

Use AskUserQuestion for confirmation:

Question: "Is this configuration correct?"
Header: "Confirm"
Options:
  - Yes (Save and apply)
  - No (Start over)
  - Modify (Edit specific settings)
```
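The merge in Phase 3 has to decide what happens when both phases set the same key. This sketch assumes flat string settings and lets the later answer win, while recording each overridden key so the final review can point it out. `mergeSettings` and the sample keys are hypothetical.

```typescript
// Assumption: settings are flat key/value pairs.
type Settings = Record<string, string>;

// Hypothetical helper: Phase 3 values replace Phase 1 values on conflict.
function mergeSettings(core: Settings, detailed: Settings) {
  const overridden = Object.keys(detailed).filter(
    (key) => core[key] !== undefined && core[key] !== detailed[key],
  );
  const merged: Settings = { ...core, ...detailed };
  return { merged, overridden };
}

// Hypothetical sample keys.
const review = mergeSettings(
  { database: "PostgreSQL", replicas: "1" },
  { replicas: "3", pool_size: "10" },
);
console.log(review.overridden.join(", ")); // replicas
```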

### Dynamic Options Based on Context

```markdown
---
description: Context-aware questions
allowed-tools: AskUserQuestion, Bash, Read
---

# Context-Aware Setup

## Detect Current State

Check existing configuration (replace these placeholder scripts with your own):
- Current language: !`detect-language.sh`
- Existing frameworks: !`detect-frameworks.sh`
- Available tools: !`check-tools.sh`

## Ask Context-Appropriate Questions

Based on detected language, ask relevant questions.

If language is TypeScript:

  Use AskUserQuestion:

  Question: "Which TypeScript features should we enable?"
  Header: "TS features"
  multiSelect: true
  Options:
    - Strict Mode (Maximum type safety)
    - Decorators (Experimental decorator support)
    - Path Mapping (Module path aliases)

If language is Python:

  Use AskUserQuestion:

  Question: "Which Python tools should we configure?"
  Header: "Python tools"
  multiSelect: true
  Options:
    - Type Hints (mypy for type checking)
    - Black (Code formatting)
    - Pylint (Linting and style)

Questions adapt to project context.
```
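Selecting the question from the detection output is another lookup. This sketch assumes the detection script prints a bare language name, possibly with a trailing newline; `questionFor` and the header texts are hypothetical.

```typescript
interface ContextQuestion {
  question: string;
  header: string;
  multiSelect: boolean;
  optionLabels: string[];
}

// Question texts and labels follow the pattern; headers are illustrative.
const BY_LANGUAGE = new Map<string, ContextQuestion>([
  ["typescript", {
    question: "Which TypeScript features should we enable?",
    header: "TS features",
    multiSelect: true,
    optionLabels: ["Strict Mode", "Decorators", "Path Mapping"],
  }],
  ["python", {
    question: "Which Python tools should we configure?",
    header: "Python tools",
    multiSelect: true,
    optionLabels: ["Type Hints", "Black", "Pylint"],
  }],
]);

// Hypothetical helper: normalizes script output, then looks up the question.
function questionFor(detected: string): ContextQuestion | undefined {
  return BY_LANGUAGE.get(detected.trim().toLowerCase());
}

console.log(questionFor("Python\n")?.header); // Python tools
```

An `undefined` result marks a case the command text does not cover, so it is worth stating a fallback, such as asking the user for the language.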

## Real-World Example: Multi-Agent Swarm Launch

**From multi-agent-swarm plugin:**

```markdown
---
description: Launch multi-agent swarm
allowed-tools: AskUserQuestion, Read, Write, Bash
---

# Launch Multi-Agent Swarm

## Interactive Mode (No Task List Provided)

If the user didn't provide a task list file, help create one interactively.

### Question 1: Agent Count

Use AskUserQuestion:

Question: "How many agents should we launch?"
Header: "Agent count"
Options:
  - 2 agents (Best for simple projects)
  - 3 agents (Good for medium projects)
  - 4 agents (Standard team size)
  - 6 agents (Large projects)
  - 8 agents (Complex multi-component projects)

### Question 2: Task Definition Approach

Use AskUserQuestion:

Question: "How would you like to define tasks?"
Header: "Task setup"
Options:
  - File (I have a task list file ready)
  - Guided (Help me create tasks interactively)
  - Custom (Other approach)

If "File":
  Ask for file path
  Validate file exists and has correct format

If "Guided":
  Enter iterative task creation mode (see below)

### Question 3: Coordination Mode

Use AskUserQuestion:

Question: "How should agents coordinate?"
Header: "Coordination"
Options:
  - Team Leader (One agent coordinates others)
  - Collaborative (Agents coordinate as peers)
  - Autonomous (Independent work, minimal coordination)

### Iterative Task Creation (If "Guided" Selected)

For each agent (1 to N from Question 1):

**Question A: Agent Name**
Question: "What should we call agent [number]?"
Header: "Agent name"
Options:
  - auth-agent
  - api-agent
  - ui-agent
  - db-agent
  (Provide relevant suggestions based on common patterns)

**Question B: Task Type**
Question: "What task for [agent-name]?"
Header: "Task type"
Options:
  - Authentication (User auth, JWT, OAuth)
  - API Endpoints (REST/GraphQL APIs)
  - UI Components (Frontend components)
  - Database (Schema, migrations, queries)
  - Testing (Test suites and coverage)
  - Documentation (Docs, README, guides)

**Question C: Dependencies**
Question: "What does [agent-name] depend on?"
Header: "Dependencies"
multiSelect: true
Options:
  - [List of previously defined agents]
  - No dependencies

**Question D: Base Branch**
Question: "Which base branch for PR?"
Header: "PR base"
Options:
  - main
  - staging
  - develop

Store all task information for each agent.

### Generate Task List File

After collecting all agent task details:

1. Ask for project name
2. Generate task list in proper format
3. Save to `.daisy/swarm/tasks.md`
4. Show user the file path
5. Proceed with launch using generated task list
```
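Question C builds its options at run time, so it has to stay within the 2-4 limit as agents accumulate. A minimal sketch with hypothetical helper names; offering the three most recent agents and letting a named agent outrank "No dependencies" are both assumptions.

```typescript
const NO_DEPS = "No dependencies";

// Hypothetical helper: options for Question C, or null to skip the question.
function dependencyOptions(earlierAgents: string[]): string[] | null {
  // The first agent would have only one option, below the two-option minimum.
  if (earlierAgents.length === 0) return null;
  // Assumption: offer the three most recent agents; older ones go through "Other".
  return [...earlierAgents.slice(-3), NO_DEPS];
}

// Assumption: if agents and "No dependencies" are both selected, keep the agents.
function resolveDependencies(selected: string[]): string[] {
  return selected.filter((s) => s !== NO_DEPS);
}

const offered = dependencyOptions(["auth-agent", "api-agent", "ui-agent", "db-agent"]);
console.log(offered?.join(", ")); // api-agent, ui-agent, db-agent, No dependencies
```

Offering only earlier agents also keeps the listed choices free of cycles; names typed through "Other" still need checking.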

## Best Practices

### Question Writing

1. **Be specific**: "Which database?" not "Choose option?"
2. **Explain trade-offs**: Describe pros/cons in option descriptions
3. **Provide context**: Question text should stand alone
4. **Guide decisions**: Help the user make an informed choice
5. **Keep concise**: Header max 12 chars, descriptions 1-2 sentences

### Option Design

1. **Meaningful labels**: Specific, clear names
2. **Informative descriptions**: Explain what each option does
3. **Show trade-offs**: Help the user understand the implications
4. **Consistent detail**: Explain all options to the same depth
5. **2-4 options**: Not too few, not too many

### Flow Design

1. **Logical order**: Questions flow naturally
2. **Build on previous**: Later questions use earlier answers
3. **Minimize questions**: Ask only what's needed
4. **Group related**: Ask related questions together
5. **Show progress**: Indicate where the user is in the flow

### User Experience

1. **Set expectations**: Tell the user what the command will ask and do
2. **Explain why**: Help the user understand the purpose of each question
3. **Provide defaults**: Suggest recommended options
4. **Allow escape**: Let the user cancel or restart
5. **Confirm actions**: Summarize before executing

## Common Patterns

### Pattern: Feature Selection

```markdown
Use AskUserQuestion:

Question: "Which features do you need?"
Header: "Features"
multiSelect: true
Options:
  - Authentication
  - Authorization
  - Rate Limiting
  - Caching
```

### Pattern: Environment Configuration

```markdown
Use AskUserQuestion:

Question: "Which environment is this?"
Header: "Environment"
Options:
  - Development (Local development)
  - Staging (Pre-production testing)
  - Production (Live environment)
```

### Pattern: Priority Selection

```markdown
Use AskUserQuestion:

Question: "What's the priority for this task?"
Header: "Priority"
Options:
  - Critical (Must be done immediately)
  - High (Important, do soon)
  - Medium (Standard priority)
  - Low (Nice to have)
```

### Pattern: Scope Selection

```markdown
Use AskUserQuestion:

Question: "What scope should we analyze?"
Header: "Scope"
Options:
  - Current file (Just this file)
  - Current directory (All files in directory)
  - Entire project (Full codebase scan)
```

## Combining Arguments and Questions

### Use Both Appropriately

**Arguments for known values:**
```markdown
---
argument-hint: [project-name]
allowed-tools: AskUserQuestion, Write
---

Setup for project: $1

Now gather additional configuration...

Use AskUserQuestion for options that require explanation.
```

**Questions for complex choices:**
```markdown
Project name from argument: $1

Now use AskUserQuestion to choose:
- Architecture pattern
- Technology stack
- Deployment strategy

These require explanation, so questions work better than arguments.
```
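Combining the two can also mean skipping any question the arguments already answer, which keeps the command scriptable. The `key=value` convention, the topic keys, and `planInvocation` in this sketch are hypothetical; only the leading project name comes from the examples above.

```typescript
// Hypothetical keys for the three choices that need explanation.
const TOPICS = ["architecture", "stack", "deployment"];

// Hypothetical helper: the first argument is the project name ($1);
// later key=value arguments (assumed convention) pre-answer a topic.
function planInvocation(args: string[]) {
  const [project, ...rest] = args;
  const known = rest.filter((a) => a.includes("=")).map((a) => a.split("=")[0]);
  const toAsk = TOPICS.filter((topic) => !known.includes(topic));
  return { project, toAsk };
}

const plan = planInvocation(["my-app", "stack=node"]);
console.log(plan.toAsk.join(", ")); // architecture, deployment
```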

## Troubleshooting

**Questions not appearing:**
- Verify that `AskUserQuestion` is listed in `allowed-tools`
- Check that each question has `question`, `header`, `multiSelect`, and `options`
- Ensure each options array has 2-4 items

**User can't make a selection:**
- Check that option labels are clear
- Verify that descriptions explain the differences between options
- Consider whether there are too many options
- Ensure the `multiSelect` setting matches the question

**Flow feels confusing:**
- Reduce the number of questions
- Group related questions
- Add explanation between stages
- Show progress through the workflow

AskUserQuestion turns a command into an interactive wizard for complex decisions, while arguments remain the better fit for straightforward inputs.
