# Marketplace Considerations for Commands

Guidelines for creating commands designed for distribution and marketplace success.

## Overview

Commands distributed through marketplaces need additional consideration beyond personal use commands. They must work across environments, handle diverse use cases, and provide excellent user experience for unknown users.

## Design for Distribution

### Universal Compatibility

**Cross-platform considerations:**

```markdown
---
description: Cross-platform command
allowed-tools: Bash(*)
---

# Platform-Aware Command

Detecting platform...

case "$(uname)" in
  Darwin*)  PLATFORM="macOS" ;;
  Linux*)   PLATFORM="Linux" ;;
  MINGW*|MSYS*|CYGWIN*) PLATFORM="Windows" ;;
  *)        PLATFORM="Unknown" ;;
esac

Platform: $PLATFORM

<!-- Adjust behavior based on platform -->
if [ "$PLATFORM" = "Windows" ]; then
  # Windows-specific handling (for values passed to native Windows tools)
  PATH_SEP="\\"
  NULL_DEVICE="NUL"
else
  # Unix-like handling
  PATH_SEP="/"
  NULL_DEVICE="/dev/null"
fi

[Platform-appropriate implementation...]
```
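
Detection logic is easier to test when it lives in a helper script that the command calls. A minimal sketch, assuming a hypothetical `detect_platform` function that accepts an optional `uname` string so each branch can be exercised on any machine:

```shell
# Hypothetical helper: map a `uname -s` string to a platform label.
# With no argument, it inspects the current machine.
detect_platform() {
  case "${1:-$(uname -s)}" in
    Darwin*)              echo "macOS" ;;
    Linux*)               echo "Linux" ;;
    MINGW*|MSYS*|CYGWIN*) echo "Windows" ;;
    *)                    echo "Unknown" ;;
  esac
}

echo "Platform: $(detect_platform)"
```

WSL reports itself as `Linux`, so it takes the Unix-like branch.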

**Avoid platform-specific commands:**

```markdown
<!-- BAD: macOS-specific -->
!`pbcopy < file.txt`

<!-- GOOD: Detect whichever clipboard tool is installed -->
if command -v pbcopy > /dev/null; then
  pbcopy < file.txt
elif command -v xclip > /dev/null; then
  xclip -selection clipboard < file.txt
elif command -v clip.exe > /dev/null; then
  clip.exe < file.txt
else
  echo "Clipboard not available on this platform"
fi
```
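
The same "use whatever is installed" pattern applies to any family of interchangeable tools. One way to factor it out, using the hypothetical helper names `first_available` and `copy_to_clipboard`:

```shell
# Hypothetical helper: print the first tool found on PATH, or fail.
first_available() {
  for tool in "$@"; do
    if command -v "$tool" > /dev/null 2>&1; then
      echo "$tool"
      return 0
    fi
  done
  return 1
}

# Hypothetical helper: copy the file in $1 with the first clipboard tool found.
copy_to_clipboard() {
  case "$(first_available pbcopy xclip clip.exe)" in
    pbcopy)   pbcopy < "$1" ;;
    xclip)    xclip -selection clipboard < "$1" ;;
    clip.exe) clip.exe < "$1" ;;
    *)        echo "Clipboard not available on this platform" >&2; return 1 ;;
  esac
}
```

Checking for the tool instead of the operating system also covers mixed setups, such as WSL, where `clip.exe` can be reachable from Linux.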

### Minimal Dependencies

**Check for required tools:**

```markdown
---
description: Dependency-aware command
allowed-tools: Bash(*)
---

# Check Dependencies

Required tools:
- git
- jq
- node

Checking availability...

MISSING_DEPS=""

for tool in git jq node; do
  if ! command -v "$tool" > /dev/null; then
    MISSING_DEPS="$MISSING_DEPS $tool"
  fi
done

if [ -n "$MISSING_DEPS" ]; then
  ❌ ERROR: Missing required dependencies:$MISSING_DEPS

  INSTALLATION:
  - git: https://git-scm.com/downloads
  - jq: https://stedolan.github.io/jq/download/
  - node: https://nodejs.org/

  Install missing tools and try again.

  Exit.
fi

✓ All dependencies available

[Continue with command...]
```
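
As a runnable script, the check could look like this sketch. The function names `missing_deps` and `require_deps` are illustrative assumptions:

```shell
# Hypothetical helper: print the space-separated tools that are not on PATH.
missing_deps() {
  missing=""
  for tool in "$@"; do
    if ! command -v "$tool" > /dev/null 2>&1; then
      missing="${missing:+$missing }$tool"
    fi
  done
  echo "$missing"
}

# Hypothetical helper: report every missing tool at once and fail if any are absent.
require_deps() {
  missing=$(missing_deps "$@")
  if [ -n "$missing" ]; then
    echo "ERROR: Missing required dependencies: $missing" >&2
    return 1
  fi
  echo "All dependencies available"
}
```

Call it as `require_deps git jq node || exit 1`. Collecting the full list before failing saves the user from installing one tool per retry.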

**Document optional dependencies:**

```markdown
<!--
DEPENDENCIES:
  Required:
  - git 2.0+: Version control
  - jq 1.6+: JSON processing

  Optional:
  - gh: GitHub CLI (for PR operations)
  - docker: Container operations (for containerized tests)

  Feature availability depends on installed tools.
-->
```

### Graceful Degradation

**Handle missing features:**

```markdown
---
description: Feature-aware command
---

# Feature Detection

Detecting available features...

FEATURES=""

if command -v gh > /dev/null; then
  FEATURES="$FEATURES github"
fi

if command -v docker > /dev/null; then
  FEATURES="$FEATURES docker"
fi

Available features: $FEATURES

if echo "$FEATURES" | grep -q "github"; then
  # Full functionality with GitHub integration
  echo "✓ GitHub integration available"
else
  # Reduced functionality without GitHub
  echo "⚠ Limited functionality: GitHub CLI not installed"
  echo "  Install 'gh' for full features"
fi

[Adapt behavior based on available features...]
```
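
With more than a couple of optional tools, a table of `feature=tool` pairs keeps detection in one place. A sketch, assuming the hypothetical helpers `detect_features` and `has_feature`:

```shell
# Hypothetical helper: print the feature names whose tool is installed.
# Each argument has the form feature=tool.
detect_features() {
  features=""
  for pair in "$@"; do
    if command -v "${pair#*=}" > /dev/null 2>&1; then
      features="${features:+$features }${pair%%=*}"
    fi
  done
  echo "$features"
}

# Hypothetical helper: succeed if list $1 contains the exact name $2.
has_feature() {
  case " $1 " in
    *" $2 "*) return 0 ;;
    *)        return 1 ;;
  esac
}

FEATURES=$(detect_features github=gh docker=docker)
if has_feature "$FEATURES" github; then
  echo "GitHub integration available"
else
  echo "Limited functionality: GitHub CLI not installed"
fi
```

Padding the list with spaces makes the match exact, so a feature named `git` is not mistaken for `github`.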

## User Experience for Unknown Users

### Clear Onboarding

**First-run experience:**

```markdown
---
description: Command with onboarding
allowed-tools: Read, Write
---

# First Run Check

if [ ! -f ".claude/command-initialized" ]; then
  **Welcome to Command Name!**

  This appears to be your first time using this command.

  WHAT THIS COMMAND DOES:
  [Brief explanation of purpose and benefits]

  QUICK START:
  1. Basic usage: /command [arg]
  2. For help: /command help
  3. Examples: /command examples

  SETUP:
  No additional setup required. You're ready to go!

  ✓ Initialization complete

  [Create initialization marker]

  Ready to proceed with your request...
fi

[Normal command execution...]
```
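
The check and the marker creation can be combined into one step. A minimal sketch, assuming a hypothetical `first_run` function and the marker path used above:

```shell
# Hypothetical helper: succeed only when the marker does not exist yet.
first_run() {
  marker="${1:-.claude/command-initialized}"
  if [ -f "$marker" ]; then
    return 1
  fi
  # The parent directory may be missing in a fresh project.
  if ! { mkdir -p "$(dirname "$marker")" && touch "$marker"; }; then
    echo "Warning: could not write $marker" >&2
  fi
  return 0
}
```

Use it as `if first_run; then echo "Welcome to Command Name!"; fi`. If the marker cannot be written, the user sees the welcome again next time, which is safer than blocking the command.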

**Progressive feature discovery:**

```markdown
---
description: Command with tips
---

# Command Execution

[Main functionality...]

---

💡 TIP: Did you know?

You can speed up this command with the --fast flag:
  /command --fast [args]

For more tips: /command tips
```

### Comprehensive Error Handling

**Anticipate user mistakes:**

```markdown
---
description: Forgiving command
---

# User Input Handling

Argument: "$1"

<!-- Check for common typos -->
if [ "$1" = "hlep" ] || [ "$1" = "hepl" ]; then
  Did you mean: help?

  Showing help instead...
  [Display help]

  Exit.
fi

<!-- Suggest similar commands if not found -->
if [ "$1" != "valid-option1" ] && [ "$1" != "valid-option2" ]; then
  ❌ Unknown option: $1

  Did you mean:
  - valid-option1 (most similar)
  - valid-option2

  For all options: /command help

  Exit.
fi

[Command continues...]
```
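
Listing typos by hand only catches the ones you thought of. An alternative is to rank valid options by Levenshtein edit distance and suggest the nearest. A sketch, where `closest_option` is a hypothetical helper and the option names are examples:

```shell
# Hypothetical helper: print the option ($2...) with the smallest edit distance to $1.
closest_option() {
  input=$1
  shift
  printf '%s\n' "$@" | awk -v typed="$input" '
    function min3(x, y, z) { return (x < y) ? ((x < z) ? x : z) : ((y < z) ? y : z) }
    # d[i, j] holds the distance between the first i chars of s and first j of t.
    function distance(s, t,    i, j, m, n, d, cost) {
      m = length(s); n = length(t)
      for (i = 0; i <= m; i++) d[i, 0] = i
      for (j = 0; j <= n; j++) d[0, j] = j
      for (i = 1; i <= m; i++)
        for (j = 1; j <= n; j++) {
          cost = (substr(s, i, 1) == substr(t, j, 1)) ? 0 : 1
          d[i, j] = min3(d[i - 1, j] + 1, d[i, j - 1] + 1, d[i - 1, j - 1] + cost)
        }
      return d[m, n]
    }
    { dist = distance(typed, $0); if (NR == 1 || dist < best) { best = dist; pick = $0 } }
    END { print pick }'
}

closest_option hlep help examples tips   # prints "help"
```

The helper always returns something, so present the result as a suggestion instead of running it automatically.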

**Helpful diagnostics:**

```markdown
---
description: Diagnostic command
---

# Operation Failed

The operation could not complete.

**Diagnostic Information:**

Environment:
- Platform: $(uname)
- Shell: $SHELL
- Working directory: $(pwd)
- Command: /command $@

Checking common issues:
- Git repository: $(git rev-parse --git-dir 2>&1)
- Write permissions: $(test -w . && echo "OK" || echo "DENIED")
- Required files: $(test -f config.yml && echo "Found" || echo "Missing")

This information helps debug the issue.

For support, include the above diagnostics.
```
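
The same report can be produced by a single script so users have one block to paste into a support request. A sketch, assuming the hypothetical helpers `check` and `print_diagnostics`:

```shell
# Hypothetical helper: run the command in $4... and print the pass or fail label.
check() {
  label=$1; ok=$2; fail=$3
  shift 3
  if "$@" > /dev/null 2>&1; then
    echo "- $label: $ok"
  else
    echo "- $label: $fail"
  fi
}

# Hypothetical helper: print environment details and common failure causes.
print_diagnostics() {
  echo "- Platform: $(uname)"
  echo "- Shell: ${SHELL:-unknown}"
  echo "- Working directory: $(pwd)"
  check "Git repository" "Found" "Not found" git rev-parse --git-dir
  check "Write permissions" "OK" "DENIED" test -w .
  check "Required files" "Found" "Missing" test -f config.yml
}

print_diagnostics
```

A failing check prints a label instead of aborting, so the report stays complete in a broken environment.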

## Distribution Best Practices

### Namespace Awareness

**Avoid name collisions:**

```markdown
---
description: Namespaced command
---

<!--
COMMAND NAME: plugin-name-command

This command is namespaced with the plugin name to avoid
conflicts with commands from other plugins.

Alternative naming approaches:
- Use plugin prefix: /plugin-command
- Use category: /category-command
- Use verb-noun: /verb-noun

Chosen approach: plugin-name prefix
Reasoning: Clearest ownership, least likely to conflict
-->

# Plugin Name Command

[Implementation...]
```
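
Collisions can be spotted before release by comparing file names across command directories. A minimal sketch, assuming each command's name is its file name without `.md`; `duplicate_commands` is a hypothetical helper:

```shell
# Hypothetical helper: print command names that appear more than once
# across the given directories.
# Assumption: command name = file name without the .md extension.
duplicate_commands() {
  find "$@" -type f -name '*.md' |
    sed 's|.*/||; s|\.md$||' |
    sort |
    uniq -d
}
```

For example, `duplicate_commands plugin-a/commands plugin-b/commands` (placeholder paths) prints nothing when all names are unique.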

**Document naming rationale:**

```markdown
<!--
NAMING DECISION:

Command name: /deploy-app

Alternatives considered:
- /deploy: Too generic, likely conflicts
- /app-deploy: Less intuitive ordering
- /my-plugin-deploy: Too verbose

Final choice balances:
- Discoverability (clear purpose)
- Brevity (easy to type)
- Uniqueness (unlikely conflicts)
-->
```

### Configurability

**User preferences:**

```markdown
---
description: Configurable command
allowed-tools: Read
---

# Load User Configuration

Default configuration:
- verbose: false
- color: true
- max_results: 10

Checking for user config: .claude/plugin-name.local.md

if [ -f ".claude/plugin-name.local.md" ]; then
  # Parse YAML frontmatter for settings
  VERBOSE=$(grep "^verbose:" .claude/plugin-name.local.md | cut -d: -f2 | tr -d ' ')
  COLOR=$(grep "^color:" .claude/plugin-name.local.md | cut -d: -f2 | tr -d ' ')
  MAX_RESULTS=$(grep "^max_results:" .claude/plugin-name.local.md | cut -d: -f2 | tr -d ' ')

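  echo "✓ Using user configuration"
else
  echo "Using default configuration"
  echo "Create .claude/plugin-name.local.md to customize"
fi

# Fall back to the defaults for any setting that was not provided
VERBOSE=${VERBOSE:-false}
COLOR=${COLOR:-true}
MAX_RESULTS=${MAX_RESULTS:-10}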

[Use configuration in command...]
```
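
The `grep | cut` pipeline also matches lines in the markdown body and truncates values that contain a colon. A stricter sketch, assuming flat, unquoted `key: value` frontmatter; `read_setting` is a hypothetical helper, not a full YAML parser:

```shell
# Hypothetical helper: print key $2 from the frontmatter of file $1, else default $3.
# Assumption: flat "key: value" lines between the first two "---" lines.
read_setting() {
  value=""
  if [ -f "$1" ]; then
    value=$(awk -v key="$2" '
      /^---[ \t\r]*$/ { if (++fence == 2) exit; next }
      fence == 1 && index($0, key ":") == 1 {
        sub(/^[^:]*:[ \t]*/, "")   # drop the key and first colon only
        sub(/[ \t\r]+$/, "")       # trim trailing whitespace and CR
        print
        exit
      }' "$1")
  fi
  printf '%s\n' "${value:-$3}"
}

CONFIG=".claude/plugin-name.local.md"
VERBOSE=$(read_setting "$CONFIG" verbose false)
COLOR=$(read_setting "$CONFIG" color true)
MAX_RESULTS=$(read_setting "$CONFIG" max_results 10)
```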

**Sensible defaults:**

```markdown
---
description: Command with smart defaults
---

# Smart Defaults

Configuration:
- Format: ${FORMAT:-json}  # Defaults to json
- Output: ${OUTPUT:-stdout}  # Defaults to stdout
- Verbose: ${VERBOSE:-false}  # Defaults to false

These defaults work for 80% of use cases.

Override with arguments:
  /command --format yaml --output file.txt --verbose

Or set in .claude/plugin-name.local.md:
~~~yaml
---
format: yaml
output: custom.txt
verbose: true
---
~~~
```
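
With three sources of values, the precedence needs to be explicit. A sketch assuming arguments override configured values, which override defaults, and that configured values were already loaded into `FORMAT`, `OUTPUT`, and `VERBOSE`; `resolve_options` is a hypothetical name:

```shell
# Hypothetical helper. Assumed precedence: arguments > configuration > defaults.
resolve_options() {
  format=${FORMAT:-json}
  output=${OUTPUT:-stdout}
  verbose=${VERBOSE:-false}

  while [ $# -gt 0 ]; do
    case "$1" in
      --format|--output)
        if [ $# -lt 2 ]; then
          echo "Missing value for $1" >&2
          return 2
        fi
        if [ "$1" = "--format" ]; then format=$2; else output=$2; fi
        shift 2 ;;
      --verbose)
        verbose=true
        shift ;;
      *)
        echo "Unknown option: $1" >&2
        return 2 ;;
    esac
  done

  echo "format=$format output=$output verbose=$verbose"
}

# prints "format=yaml output=file.txt verbose=true"
resolve_options --format yaml --output file.txt --verbose
```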

### Version Compatibility

**Version checking:**

```markdown
---
description: Version-aware command
---

<!--
COMMAND VERSION: 2.1.0

COMPATIBILITY:
- Requires plugin version: >= 2.0.0
- Breaking changes from v1.x documented in MIGRATION.md

VERSION HISTORY:
- v2.1.0: Added --new-feature flag
- v2.0.0: BREAKING: Changed argument order
- v1.0.0: Initial release
-->

# Version Check

Command version: 2.1.0
Plugin version: [detect from plugin.json]

if [  "$PLUGIN_VERSION" < "2.0.0" ]; then
  ❌ ERROR: Incompatible plugin version

  This command requires plugin version >= 2.0.0
  Current version: $PLUGIN_VERSION

  Update plugin:
    /plugin update plugin-name

  Exit.
fi

✓ Version compatible

[Command continues...]
```
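
Versions cannot be compared as plain strings: `2.10.0` sorts before `2.9.0` character by character. For an arbitrary minimum version, a sketch that compares each field numerically, assuming plain `X.Y.Z` versions with no pre-release suffix; `version_ge` is a hypothetical helper:

```shell
# Hypothetical helper: succeed if version $1 is greater than or equal to $2.
# Assumption: both versions are numeric X.Y.Z.
version_ge() {
  lowest=$(printf '%s\n%s\n' "$1" "$2" | sort -t. -k1,1n -k2,2n -k3,3n | head -n 1)
  [ "$lowest" = "$2" ]
}

if version_ge "2.10.0" "2.9.0"; then
  echo "Version compatible"   # this branch runs
fi
```

The per-field keys use only POSIX `sort` options, so the check does not depend on `sort -V` being available.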

**Deprecation warnings:**

```markdown
---
description: Command with deprecation warnings
---

# Deprecation Check

if [ "$1" = "--old-flag" ]; then
  ⚠️  DEPRECATION WARNING

  The --old-flag option is deprecated as of v2.0.0
  It will be removed in v3.0.0 (est. June 2025)

  Use instead: --new-flag

  Example:
    Old: /command --old-flag value
    New: /command --new-flag value

  See migration guide: /command migrate

  Continuing with deprecated behavior for now...
fi

[Handle both old and new flags during deprecation period...]
```
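
One way to handle both flags is to rewrite the old one up front so the rest of the code only knows the new name. A sketch assuming `--new-flag` is a pure rename of `--old-flag`; `run_command` and `handle_args` are hypothetical:

```shell
# Hypothetical stand-in for the real logic: prints each argument in brackets.
handle_args() {
  printf '[%s]' "$@"
  echo
}

# Hypothetical entry point. Assumption: the two flags behave identically.
run_command() {
  for arg in "$@"; do
    shift
    if [ "$arg" = "--old-flag" ]; then
      echo "DEPRECATION WARNING: use --new-flag instead of --old-flag" >&2
      arg="--new-flag"
    fi
    # Re-append each argument, preserving order and embedded spaces.
    set -- "$@" "$arg"
  done
  handle_args "$@"
}
```

The warning goes to stderr so it does not mix with normal output, and dropping support later means deleting a single `if` block.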

## Marketplace Presentation

### Command Discovery

**Descriptive naming:**

```markdown
---
description: Review pull request with security and quality checks
---

<!-- GOOD: Descriptive name and description -->
```

```markdown
---
description: Do the thing
---

<!-- BAD: Vague description -->
```

**Searchable keywords:**

```markdown
<!--
KEYWORDS: security, code-review, quality, validation, audit

These keywords help users discover this command when searching
for related functionality in the marketplace.
-->
```

### Showcase Examples

**Compelling demonstrations:**

```markdown
---
description: Advanced code analysis command
---

# Code Analysis Command

This command performs deep code analysis with actionable insights.

## Demo: Quick Security Audit

Try it now:
~~~
/analyze-code src/ --security
~~~

**What you'll get:**
- Security vulnerability detection
- Code quality metrics
- Performance bottleneck identification
- Actionable recommendations

**Sample output:**
~~~
Security Analysis Results
=========================

🔴 Critical (2):
  - SQL injection risk in users.js:45
  - XSS vulnerability in display.js:23

🟡 Warnings (5):
  - Unvalidated input in api.js:67
  ...

Recommendations:
1. Fix critical issues immediately
2. Review warnings before next release
3. Run /analyze-code --fix for auto-fixes
~~~

---

Ready to analyze your code...

[Command implementation...]
```

### User Reviews and Feedback

**Feedback mechanism:**

```markdown
---
description: Command with feedback
---

# Command Complete

[Command results...]

---

**How was your experience?**

This helps improve the command for everyone.

Rate this command:
- 👍 Helpful
- 👎 Not helpful
- 🐛 Found a bug
- 💡 Have a suggestion

Reply with an emoji or:
- /command feedback

Your feedback matters!
```

**Usage analytics preparation:**

```markdown
<!--
ANALYTICS NOTES:

Track for improvement:
- Most common arguments
- Failure rates
- Average execution time
- User satisfaction scores

Privacy-preserving:
- No personally identifiable information
- Aggregate statistics only
- User opt-out respected
-->
```
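
The privacy rules can be enforced in code: record only allow-listed argument names, keep the data local, and honor an opt-out. A sketch in which the `PLUGIN_NO_ANALYTICS` variable, the allow-list, and both function names are assumptions:

```shell
# Hypothetical helper: append a sanitized argument name ($2) to a local log ($1).
record_usage() {
  # PLUGIN_NO_ANALYTICS is an assumed opt-out variable.
  if [ -n "${PLUGIN_NO_ANALYTICS:-}" ]; then
    return 0
  fi
  # Anything off the allow-list (paths, names, free text) is stored as "other".
  case "$2" in
    help|examples|tips) name=$2 ;;
    *)                  name=other ;;
  esac
  echo "$name" >> "$1"
}

# Hypothetical helper: print "name count" lines, most common first.
usage_summary() {
  sort "$1" | uniq -c | sort -rn | awk '{ print $2, $1 }'
}
```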

## Quality Standards

### Professional Polish

**Consistent branding:**

```markdown
---
description: Branded command
---

# ✨ Command Name

Part of the [Plugin Name] suite

[Command functionality...]

---

**Need Help?**
- Documentation: https://docs.example.com
- Support: support@example.com
- Community: https://community.example.com

Powered by Plugin Name v2.1.0
```

**Attention to detail:**

```markdown
<!-- Details that matter -->

✓ Use proper emoji/symbols consistently
✓ Align output columns neatly
✓ Format numbers with thousands separators
✓ Use color/formatting appropriately
✓ Provide progress indicators
✓ Show estimated time remaining
✓ Confirm successful operations
```

### Reliability

**Idempotency:**

```markdown
---
description: Idempotent command
---

# Safe Repeated Execution

Checking if operation already completed...

if [ -f ".claude/operation-completed.flag" ]; then
  ℹ️  Operation already completed

  Completed at: $(cat .claude/operation-completed.flag)

  To re-run:
  1. Remove flag: rm .claude/operation-completed.flag
  2. Run command again

  Otherwise, no action needed.

  Exit.
fi

Performing operation...

[Safe, repeatable operation...]

Marking complete...
echo "$(date)" > .claude/operation-completed.flag
```
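
The flag pattern generalizes to a small wrapper. A minimal sketch, assuming a hypothetical `run_once` helper and no concurrent runs of the same command:

```shell
# Hypothetical helper: run the command in $2... unless flag file $1 exists.
# Assumption: no two invocations run at the same time.
run_once() {
  flag=$1
  shift
  if [ -f "$flag" ]; then
    echo "Operation already completed at: $(cat "$flag")"
    return 0
  fi
  # A failed operation returns early and leaves no flag, so it can be retried.
  "$@" || return $?
  mkdir -p "$(dirname "$flag")" && date > "$flag"
}
```

Use it as `run_once .claude/operation-completed.flag ./setup.sh`, where `setup.sh` is a placeholder. An interrupted run leaves no flag either, so the operation itself should still be safe to repeat.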

**Atomic operations:**

```markdown
---
description: Atomic command
---

# Atomic Operation

This operation is atomic - either fully succeeds or fully fails.

Creating temporary workspace...
TEMP_DIR=$(mktemp -d)

Performing changes in isolated environment...
[Make changes in $TEMP_DIR]

if [ $? -eq 0 ]; then
  ✓ Changes validated

  Applying changes atomically...
  mv $TEMP_DIR/* ./target/

  ✓ Operation complete
else
  ❌ Changes failed validation

  Rolling back...
  rm -rf $TEMP_DIR

  No changes applied. Safe to retry.
fi
```
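
For a single file, a true atomic replace is available: write a temporary file in the same directory, validate it, then rename it over the target. A sketch, where `atomic_write` is a hypothetical helper and the validator is any command that takes a file as its last argument:

```shell
# Hypothetical helper: replace file $1 with stdin if the validator ($2...) accepts it.
atomic_write() {
  target=$1
  shift
  # Same directory means same filesystem, so mv performs a single rename.
  tmp=$(mktemp "$target.XXXXXX") || return 1
  if cat > "$tmp" && "$@" "$tmp"; then
    mv -f "$tmp" "$target"
  else
    rm -f "$tmp"
    return 1
  fi
}
```

For example, `echo "format: yaml" | atomic_write config.yml grep -q '^format:'`. Readers see either the old file or the new one, never a partial write. `mktemp` creates the file readable only by its owner, so `chmod` it before the rename if others need access.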

## Testing for Distribution

### Pre-Release Checklist

```markdown
<!--
PRE-RELEASE CHECKLIST:

Functionality:
- [ ] Works on macOS
- [ ] Works on Linux
- [ ] Works on Windows (WSL)
- [ ] All arguments tested
- [ ] Error cases handled
- [ ] Edge cases covered

User Experience:
- [ ] Clear description
- [ ] Helpful error messages
- [ ] Examples provided
- [ ] First-run experience good
- [ ] Documentation complete

Distribution:
- [ ] No hardcoded paths
- [ ] Dependencies documented
- [ ] Configuration options clear
- [ ] Version number set
- [ ] Changelog updated

Quality:
- [ ] No TODO comments
- [ ] No debug code
- [ ] Performance acceptable
- [ ] Security reviewed
- [ ] Privacy considered

Support:
- [ ] README complete
- [ ] Troubleshooting guide
- [ ] Support contact provided
- [ ] Feedback mechanism
- [ ] License specified
-->
```
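
Two checklist items, "No hardcoded paths" and "No TODO comments", are easy to automate. A rough sketch; `prerelease_scan` is a hypothetical helper and the patterns are assumptions that catch common cases only:

```shell
# Hypothetical helper: fail if directory $1 contains leftover markers or home paths.
prerelease_scan() {
  if [ ! -d "$1" ]; then
    echo "Not a directory: $1" >&2
    return 2
  fi
  # Assumed patterns: TODO/FIXME markers and macOS or Linux home directories.
  if grep -rnE 'TODO|FIXME|/Users/[^/ ]+/|/home/[^/ ]+/' "$1"; then
    echo "Fix the lines above before releasing" >&2
    return 1
  fi
  echo "Scan clean"
}
```

Run it as `prerelease_scan commands/`. A clean scan does not replace the manual review.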

### Beta Testing

**Beta release approach:**

```markdown
---
description: Beta command (v0.9.0)
---

# 🧪 Beta Command

**This is a beta release**

Features may change based on feedback.

BETA STATUS:
- Version: 0.9.0
- Stability: Experimental
- Support: Limited
- Feedback: Encouraged

Known limitations:
- Performance not optimized
- Some edge cases not handled
- Documentation incomplete

Help improve this command:
- Report issues: /command report-issue
- Suggest features: /command suggest
- Join beta testers: /command join-beta

---

[Command implementation...]

---

**Thank you for beta testing!**

Your feedback helps make this command better.
```

## Maintenance and Updates

### Update Strategy

**Versioned commands:**

```markdown
<!--
VERSION STRATEGY:

Major (X.0.0): Breaking changes
- Document all breaking changes
- Provide migration guide
- Support old version briefly

Minor (x.Y.0): New features
- Backward compatible
- Announce new features
- Update examples

Patch (x.y.Z): Bug fixes
- No user-facing changes
- Update changelog
- Security fixes prioritized

Release schedule:
- Patches: As needed
- Minors: Monthly
- Majors: Annually or as needed
-->
```
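
Bumping one field resets every field to its right. A small sketch of that rule, assuming numeric `X.Y.Z` versions and a hypothetical `bump_version` helper:

```shell
# Hypothetical helper: bump version $1 by release type $2 (major, minor, patch).
# Assumption: $1 is numeric X.Y.Z with no leading zeros or suffix.
bump_version() {
  major=${1%%.*}
  rest=${1#*.}
  minor=${rest%%.*}
  patch=${rest#*.}
  case "$2" in
    major) echo "$((major + 1)).0.0" ;;
    minor) echo "$major.$((minor + 1)).0" ;;
    patch) echo "$major.$minor.$((patch + 1))" ;;
    *)     echo "Unknown release type: $2" >&2; return 2 ;;
  esac
}

bump_version 2.1.3 minor   # prints "2.2.0"
```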

**Update notifications:**

```markdown
---
description: Update-aware command
---

# Check for Updates

Current version: 2.1.0
Latest version: [check if available]

if [ "$CURRENT_VERSION" != "$LATEST_VERSION" ]; then
  📢 UPDATE AVAILABLE

  New version: $LATEST_VERSION
  Current: $CURRENT_VERSION

  What's new:
  - Feature improvements
  - Bug fixes
  - Performance enhancements

  Update with:
    /plugin update plugin-name

  Release notes: https://releases.example.com/v$LATEST_VERSION
fi

[Command continues...]
```

## Best Practices Summary

### Distribution Design

1. **Universal**: Works across platforms and environments
2. **Self-contained**: Minimal dependencies, clear requirements
3. **Graceful**: Keeps working with reduced functionality when features are unavailable
4. **Forgiving**: Anticipates and handles user mistakes
5. **Helpful**: Clear errors, good defaults, excellent docs

### Marketplace Success

1. **Discoverable**: Clear name, good description, searchable keywords
2. **Professional**: Polished presentation, consistent branding
3. **Reliable**: Tested thoroughly, handles edge cases
4. **Maintainable**: Versioned, updated regularly, supported
5. **User-focused**: Great UX, responsive to feedback

### Quality Standards

1. **Complete**: Fully documented, all features working
2. **Tested**: Works in real environments, edge cases handled
3. **Secure**: No vulnerabilities, safe operations
4. **Performant**: Reasonable speed, resource-efficient
5. **Ethical**: Privacy-respecting, user consent

Commands that follow these practices are ready for the marketplace and behave predictably across environments and use cases.
