# Plugin-Specific Command Features Reference

This reference covers features and patterns specific to commands bundled in Claude Code plugins.

## Table of Contents

- [Plugin Command Discovery](#plugin-command-discovery)
- [CLAUDE_PLUGIN_ROOT Environment Variable](#claude_plugin_root-environment-variable)
- [Plugin Command Patterns](#plugin-command-patterns)
- [Integration with Plugin Components](#integration-with-plugin-components)
- [Validation Patterns](#validation-patterns)
- [Best Practices Summary](#best-practices-summary)

## Plugin Command Discovery

### Auto-Discovery

Claude Code automatically discovers commands in the `commands/` directory at the plugin root:

```
plugin-name/
├── commands/              # Auto-discovered commands
│   ├── foo.md            # /foo (plugin:plugin-name)
│   └── bar.md            # /bar (plugin:plugin-name)
└── plugin.json           # Plugin manifest
```

**Key points:**
- Commands are discovered at plugin load time
- No manual registration required
- Commands appear in `/help` with "(plugin:plugin-name)" label
- Subdirectories create namespaces

### Namespaced Plugin Commands

Organize commands in subdirectories for logical grouping:

```
plugin-name/
└── commands/
    ├── review/
    │   ├── security.md    # /security (plugin:plugin-name:review)
    │   └── style.md       # /style (plugin:plugin-name:review)
    └── deploy/
        ├── staging.md     # /staging (plugin:plugin-name:deploy)
        └── prod.md        # /prod (plugin:plugin-name:deploy)
```

**Namespace behavior:**
- The subdirectory name becomes the namespace
- The namespace appears as "(plugin:plugin-name:namespace)" in `/help`
- Namespaces keep related commands together
- Use them when a plugin has 5+ commands
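The mapping from file path to `/help` label can be sketched in shell. This only mirrors the labels shown in the directory trees, assuming at most one level of subdirectories; `command_label` is a hypothetical helper, not Claude Code's own discovery logic.

```shell
# Hypothetical helper: print the command name and /help label for one file.
# $1 = plugin name, $2 = path relative to commands/
# Assumption: at most one subdirectory level.
command_label() {
  name=$(basename "$2" .md)
  dir=$(dirname "$2")
  if [ "$dir" = "." ]; then
    # Top-level file: no namespace
    printf '/%s (plugin:%s)\n' "$name" "$1"
  else
    # The subdirectory name becomes the namespace
    printf '/%s (plugin:%s:%s)\n' "$name" "$1" "$dir"
  fi
}

command_label plugin-name foo.md              # /foo (plugin:plugin-name)
command_label plugin-name review/security.md  # /security (plugin:plugin-name:review)
```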

### Command Naming Conventions

**Plugin command names should:**
1. Be descriptive and action-oriented
2. Avoid conflicts with common command names
3. Use hyphens for multi-word names
4. Consider prefixing with plugin name for uniqueness

**Examples:**
```
Good:
- /mylyn-sync          (plugin-specific prefix)
- /analyze-performance (descriptive action)
- /docker-compose-up   (clear purpose)

Avoid:
- /test               (conflicts with common name)
- /run                (too generic)
- /do-stuff           (not descriptive)
```
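The mechanical parts of these conventions can be checked with a small script. A minimal sketch, assuming lowercase hyphenated names and a deny list containing only `test` and `run`; `check_command_name` is a hypothetical helper.

```shell
# Hypothetical helper: check a command name (without the leading slash).
check_command_name() {
  # Assumption: the deny list holds only the generic names from the examples.
  case "$1" in
    test|run) echo "too generic: $1"; return 1 ;;
  esac
  # Assumption: lowercase words and digits joined by single hyphens.
  if printf '%s\n' "$1" | LC_ALL=C grep -Eq '^[a-z0-9]+(-[a-z0-9]+)*$'; then
    echo "ok: $1"
  else
    echo "use lowercase and hyphens: $1"
    return 1
  fi
}

check_command_name mylyn-sync    # ok: mylyn-sync
check_command_name run || true   # too generic: run
```

A check like this cannot judge descriptiveness: `do-stuff` passes, so names still need a human review.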

## CLAUDE_PLUGIN_ROOT Environment Variable

### Purpose

`${CLAUDE_PLUGIN_ROOT}` is a special environment variable available in plugin commands that resolves to the absolute path of the plugin directory.

**Why it matters:**
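- Keeps paths portable, since the install location differs between machines
- Lets commands reference bundled files and scripts regardless of the current working directory
- Removes the need to hardcode absolute paths
- Is essential for commands that rely on multiple plugin files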

### Basic Usage

Reference files within your plugin:

```markdown
---
description: Analyze using plugin script
allowed-tools: Bash(node:*), Read
---

Run analysis: !`node "${CLAUDE_PLUGIN_ROOT}/scripts/analyze.js"`

Read template: @${CLAUDE_PLUGIN_ROOT}/templates/report.md
```

**Expands to:**
```
Run analysis: !`node "/path/to/plugins/plugin-name/scripts/analyze.js"`

Read template: @/path/to/plugins/plugin-name/templates/report.md
```

### Common Patterns

#### 1. Executing Plugin Scripts

```markdown
---
description: Run custom linter from plugin
allowed-tools: Bash(node:*)
---

Lint results: !`node "${CLAUDE_PLUGIN_ROOT}/bin/lint.js" "$1"`

Review the linting output and suggest fixes.
```
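A bundled script often needs sibling files such as templates. The sketch below avoids assuming that `CLAUDE_PLUGIN_ROOT` is exported into the script's environment: it uses the variable when set and otherwise derives the root from the script's own path. It assumes the script sits one directory below the plugin root; `plugin_root` is a hypothetical helper.

```shell
# Hypothetical helper: print the plugin root.
# $1 = path of the running script
plugin_root() {
  if [ -n "${CLAUDE_PLUGIN_ROOT:-}" ]; then
    printf '%s\n' "$CLAUDE_PLUGIN_ROOT"
  else
    # Assumption: the script lives one level down, e.g. bin/ or scripts/.
    (CDPATH='' cd -- "$(dirname -- "$1")/.." && pwd)
  fi
}

root=$(plugin_root "$0")
echo "Templates: $root/templates"
```

The fallback also lets you run the script directly from a terminal while developing the plugin.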

#### 2. Loading Configuration Files

```markdown
---
description: Deploy using plugin configuration
allowed-tools: Read, Bash(*)
---

Configuration: @${CLAUDE_PLUGIN_ROOT}/config/deploy-config.json

Deploy application using the configuration above for $1 environment.
```

#### 3. Accessing Plugin Resources

```markdown
---
description: Generate report from template
---

Use this template: @${CLAUDE_PLUGIN_ROOT}/templates/api-report.md

Generate a report for @$1 following the template format.
```

#### 4. Multi-Step Plugin Workflows

```markdown
---
description: Complete plugin workflow
allowed-tools: Bash(*), Read
---

Step 1 - Prepare: !`bash "${CLAUDE_PLUGIN_ROOT}/scripts/prepare.sh" "$1"`
Step 2 - Config: @${CLAUDE_PLUGIN_ROOT}/config/$1.json
Step 3 - Execute: !`"${CLAUDE_PLUGIN_ROOT}/bin/execute" "$1"`

Review results and report status.
```

### Best Practices

1. **Always use for plugin-internal paths:**
   ```markdown
   # Good
   @${CLAUDE_PLUGIN_ROOT}/templates/foo.md

   # Bad
   @./templates/foo.md  # Relative to current directory, not plugin
   ```

2. **Validate file existence:**
   ```markdown
   ---
   description: Use plugin config if exists
   allowed-tools: Bash(test:*), Read
   ---

   !`test -f ${CLAUDE_PLUGIN_ROOT}/config.json && echo "exists" || echo "missing"`

   If config exists, load it: @${CLAUDE_PLUGIN_ROOT}/config.json
   Otherwise, use defaults...
   ```

3. **Document plugin file structure:**
   ```markdown
   <!--
   Plugin structure:
   ${CLAUDE_PLUGIN_ROOT}/
   ├── scripts/analyze.js  (analysis script)
   ├── templates/          (report templates)
   └── config/             (configuration files)
   -->
   ```

4. **Combine with arguments:**
   ```markdown
   Run: !`"${CLAUDE_PLUGIN_ROOT}/bin/process.sh" "$1" "$2"`
   ```

### Troubleshooting

**Variable not expanding:**
- Ensure the command is loaded from a plugin
- Check that `allowed-tools` permits the Bash command being run
- Verify the syntax is exact: `${CLAUDE_PLUGIN_ROOT}`

**File not found errors:**
- Verify the file exists in the plugin directory
- Check that the path is correct relative to the plugin root
- Ensure file permissions allow reading or execution
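These checks can be run in order to find which one fails. A minimal sketch; `diagnose_path` and its `exec` option are hypothetical names chosen for illustration.

```shell
# Hypothetical helper: report the first problem found with a plugin file.
# $1 = plugin root, $2 = relative path, $3 = "exec" to require execute permission
diagnose_path() {
  target="$1/$2"
  if [ -z "$1" ]; then
    echo "root is empty: variable did not expand"
  elif [ ! -e "$target" ]; then
    echo "missing: $target"
  elif [ ! -r "$target" ]; then
    echo "not readable: $target"
  elif [ "${3:-}" = "exec" ] && [ ! -x "$target" ]; then
    echo "not executable: $target"
  else
    echo "ok: $target"
  fi
}

diagnose_path "${CLAUDE_PLUGIN_ROOT:-}" bin/execute exec
```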

**Path with spaces:**
- Bash commands automatically handle spaces
- File references work with spaces in paths
- No special quoting needed

## Plugin Command Patterns

### Pattern 1: Configuration-Based Commands

Commands that load plugin-specific configuration:

```markdown
---
description: Deploy using plugin settings
allowed-tools: Read, Bash(*)
---

Load configuration: @${CLAUDE_PLUGIN_ROOT}/deploy-config.json

Deploy to $1 environment using:
1. Configuration settings above
2. Current git branch: !`git branch --show-current`
3. Application version: !`cat package.json | grep version`

Execute deployment and monitor progress.
```

**When to use:** Commands that need consistent settings across invocations

### Pattern 2: Template-Based Generation

Commands that use plugin templates:

```markdown
---
description: Generate documentation from template
argument-hint: [component-name]
---

Template: @${CLAUDE_PLUGIN_ROOT}/templates/component-docs.md

Generate documentation for $1 component following the template structure.
Include:
- Component purpose and usage
- API reference
- Examples
- Testing guidelines
```

**When to use:** Standardized output generation
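One way to confirm that generated output follows the template is to compare section headings. A minimal sketch, assuming the template marks required sections with `## ` headings that must appear verbatim; `missing_sections` and the sample files are hypothetical.

```shell
# Hypothetical helper: print template headings absent from the generated file.
# $1 = template, $2 = generated document
missing_sections() {
  # Assumption: every "## " heading in the template is required verbatim.
  grep '^## ' "$1" | while IFS= read -r heading; do
    grep -Fxq -- "$heading" "$2" || printf '%s\n' "$heading"
  done
}

# Sample files for demonstration
work=$(mktemp -d)
printf '## API Reference\n## Examples\n' > "$work/template.md"
printf '# Button\n## API Reference\nDetails\n' > "$work/output.md"

missing_sections "$work/template.md" "$work/output.md"   # ## Examples
```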

### Pattern 3: Multi-Script Workflow

Commands that orchestrate multiple plugin scripts:

```markdown
---
description: Complete build and test workflow
allowed-tools: Bash(*)
---

Build: !`bash "${CLAUDE_PLUGIN_ROOT}/scripts/build.sh"`
Validate: !`bash "${CLAUDE_PLUGIN_ROOT}/scripts/validate.sh"`
Test: !`bash "${CLAUDE_PLUGIN_ROOT}/scripts/test.sh"`

Review all outputs and report:
1. Build status
2. Validation results
3. Test results
4. Recommended next steps
```

**When to use:** Complex plugin workflows with multiple steps
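When later steps only make sense after earlier ones succeed, a single wrapper script can enforce the order and stop at the first failure. A minimal sketch, assuming each step is a `<name>.sh` file that signals failure with a non-zero exit status; `run_steps` and the stub scripts are hypothetical.

```shell
# Hypothetical helper: run scripts in order, stopping at the first failure.
# $1 = scripts directory, remaining arguments = step names
run_steps() {
  dir=$1
  shift
  for step in "$@"; do
    if bash "$dir/$step.sh"; then
      echo "$step: PASS"
    else
      rc=$?   # exit status of the failed script
      echo "$step: FAIL (exit $rc)"
      return "$rc"
    fi
  done
}

# Stub scripts standing in for the plugin's scripts/ directory
scripts=$(mktemp -d)
echo 'exit 0' > "$scripts/build.sh"
echo 'exit 3' > "$scripts/validate.sh"
echo 'exit 0' > "$scripts/test.sh"

# Prints "build: PASS" then "validate: FAIL (exit 3)"; test never runs.
run_steps "$scripts" build validate test || true
```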

### Pattern 4: Environment-Aware Commands

Commands that adapt to the target environment:

```markdown
---
description: Deploy based on environment
argument-hint: [dev|staging|prod]
allowed-tools: Bash(echo:*)
---

Environment config: @${CLAUDE_PLUGIN_ROOT}/config/$1.json

Environment check: !`echo "Deploying to: $1"`

Deploy application using $1 environment configuration.
Verify deployment and run smoke tests.
```

**When to use:** Commands that behave differently per environment
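Because the argument becomes part of a file path, a value such as `../secrets` could point outside `config/`. A minimal sketch of resolving the path defensively, assuming one `config/<env>.json` file per environment; `resolve_config` is a hypothetical helper.

```shell
# Hypothetical helper: print the config path for an environment.
# $1 = plugin root, $2 = environment name
resolve_config() {
  # Reject empty names, path separators, and names starting with a dot.
  case "$2" in
    ''|*/*|.*) echo "invalid environment name: '$2'" >&2; return 1 ;;
  esac
  # Assumption: each environment has a config/<env>.json file.
  if [ -f "$1/config/$2.json" ]; then
    printf '%s\n' "$1/config/$2.json"
  else
    echo "no config for environment: $2" >&2
    return 1
  fi
}

# Sample plugin root with a single environment
demo=$(mktemp -d)
mkdir "$demo/config"
echo '{}' > "$demo/config/dev.json"

resolve_config "$demo" dev
```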

### Pattern 5: Plugin Data Management

Commands that manage plugin-specific data:

```markdown
---
description: Save analysis results to plugin cache
allowed-tools: Bash(*), Read, Write
---

Cache directory: ${CLAUDE_PLUGIN_ROOT}/cache/

Analyze @$1 and save results to cache:
!`mkdir -p "${CLAUDE_PLUGIN_ROOT}/cache" && date > "${CLAUDE_PLUGIN_ROOT}/cache/last-run.txt"`

Store analysis for future reference and comparison.
```

**When to use:** Commands that need persistent data storage
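Comparing against an earlier run requires keeping the previous result. A minimal sketch that stores the two most recent results per key, assuming the cache directory is writable and keys are plain file names; the function names and the `.latest`/`.previous` suffixes are hypothetical.

```shell
# Hypothetical helper: save stdin as the latest result, keeping one older copy.
# $1 = cache directory, $2 = key (assumed to be a plain file name)
save_result() {
  mkdir -p "$1"
  if [ -f "$1/$2.latest" ]; then
    mv "$1/$2.latest" "$1/$2.previous"
  fi
  cat > "$1/$2.latest"
}

# Hypothetical helper: compare the two most recent results byte for byte.
compare_runs() {
  if [ ! -f "$1/$2.previous" ]; then
    echo "first run"
  elif cmp -s "$1/$2.previous" "$1/$2.latest"; then
    echo "unchanged"
  else
    echo "changed"
  fi
}

cache="$(mktemp -d)/cache"
echo "3 issues" | save_result "$cache" app
compare_runs "$cache" app   # first run
echo "1 issue" | save_result "$cache" app
compare_runs "$cache" app   # changed
```

Check whether files under the plugin directory survive a plugin update before relying on them for long-lived data.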

## Integration with Plugin Components

### Invoking Plugin Agents

Commands can trigger plugin agents using the Task tool:

```markdown
---
description: Deep analysis using plugin agent
argument-hint: [file-path]
---

Initiate deep code analysis of @$1 using the code-analyzer agent.

The agent will:
1. Analyze code structure
2. Identify patterns
3. Suggest improvements
4. Generate detailed report

Note: This uses the Task tool to launch the plugin's code-analyzer agent.
```

**Key points:**
- The agent must be defined in the plugin's `agents/` directory
- Claude launches the named agent through the Task tool
- The agent has access to the same plugin resources

### Invoking Plugin Skills

Commands can reference plugin skills for specialized knowledge:

```markdown
---
description: API documentation with best practices
argument-hint: [api-file]
---

Document the API in @$1 following our API documentation standards.

Use the api-docs-standards skill to ensure documentation includes:
- Endpoint descriptions
- Parameter specifications
- Response formats
- Error codes
- Usage examples

Note: This leverages the plugin's api-docs-standards skill for consistency.
```

**Key points:**
- The skill must be defined in the plugin's `skills/` directory
- Mention the skill by name to signal that Claude should invoke it
- Skills provide specialized domain knowledge

### Coordinating with Plugin Hooks

Commands can be designed to work with plugin hooks:

```markdown
---
description: Commit with pre-commit validation
argument-hint: [path] [message]
allowed-tools: Bash(git:*)
---

Stage changes: !`git add "$1"`

Commit changes: !`git commit -m "$2"`

Note: This commit will trigger the plugin's pre-commit hook for validation.
Review hook output for any issues.
```

**Key points:**
- Hooks execute automatically on events
- Commands can prepare state for hooks
- Document hook interaction in command
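One simple way for a command to prepare state for a hook is a marker file that the command writes and the hook consumes. This is a sketch of the idea only: the function names and marker location are hypothetical, and it assumes a hook blocks an action by exiting with status 2.

```shell
# Hypothetical command side: record that validation has run.
mark_validated() {
  mkdir -p "$(dirname "$1")"
  date > "$1"
}

# Hypothetical hook side: allow the action once per marker.
hook_check() {
  if [ -f "$1" ]; then
    rm -f "$1"   # consume the marker so each action needs fresh validation
    return 0
  fi
  echo "Run the validation command first." >&2
  return 2       # assumption: status 2 tells the caller to block the action
}

marker="$(mktemp -d)/state/validated"
mark_validated "$marker"
hook_check "$marker" && echo "allowed"   # allowed
```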

### Multi-Component Plugin Commands

Commands that coordinate multiple plugin components:

```markdown
---
description: Comprehensive code review workflow
argument-hint: [file-path]
allowed-tools: Bash(node:*), Read
---

File to review: @$1

Execute comprehensive review:

1. **Static Analysis** (via plugin scripts)
   !`node "${CLAUDE_PLUGIN_ROOT}/scripts/lint.js" "$1"`

2. **Deep Review** (via plugin agent)
   Launch the code-reviewer agent for detailed analysis.

3. **Best Practices** (via plugin skill)
   Use the code-standards skill to ensure compliance.

4. **Documentation** (via plugin template)
   Template: @${CLAUDE_PLUGIN_ROOT}/templates/review-report.md

Generate final report combining all outputs.
```

**When to use:** Complex workflows leveraging multiple plugin capabilities

## Validation Patterns

### Input Validation

Commands should validate inputs before processing:

```markdown
---
description: Deploy to environment with validation
argument-hint: [environment]
---

Validate environment: !`echo "$1" | grep -E "^(dev|staging|prod)$" || echo "INVALID"`

$IF($1 in [dev, staging, prod],
  Deploy to $1 environment using validated configuration,
  ERROR: Invalid environment '$1'. Must be one of: dev, staging, prod
)
```

**Validation approaches:**
1. Bash validation using grep/test
2. Inline validation in prompt
3. Script-based validation
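Script-based validation moves the rule out of the prompt so several commands can share it. A minimal sketch using the same three environments; `validate_env` and the `OK:`/`INVALID:` prefixes are hypothetical conventions.

```shell
# Hypothetical helper: accept only known environment names.
validate_env() {
  case "$1" in
    dev|staging|prod)
      echo "OK: $1"
      ;;
    *)
      # Print to stdout so the message appears in the command's output.
      echo "INVALID: '$1' must be one of: dev, staging, prod"
      return 1
      ;;
  esac
}

validate_env staging      # OK: staging
validate_env qa || true   # INVALID: 'qa' must be one of: dev, staging, prod
```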

### File Existence Checks

Verify required files exist:

```markdown
---
description: Process configuration file
argument-hint: [config-file]
allowed-tools: Bash(test:*), Bash(echo:*), Read
---

Check file: !`test -f "$1" && echo "EXISTS" || echo "MISSING"`

Process configuration if file exists: @$1

If file doesn't exist, explain:
- Expected location
- Required format
- How to create it
```

### Required Arguments

Validate that required arguments were provided:

```markdown
---
description: Create deployment with version
argument-hint: [environment] [version]
---

Validate inputs: !`test -n "$1" -a -n "$2" && echo "OK" || echo "MISSING"`

$IF($1 AND $2,
  Deploy version $2 to $1 environment,
  ERROR: Both environment and version required. Usage: /deploy [env] [version]
)
```
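For commands with more arguments, the same check generalizes to a loop. A minimal sketch, assuming a missing argument arrives as an empty string; `require_args` is a hypothetical helper.

```shell
# Hypothetical helper: fail with a usage line if any value is empty.
# $1 = usage text, remaining arguments = values to check
require_args() {
  usage=$1
  shift
  for value in "$@"; do
    # Assumption: an omitted argument is passed as "".
    if [ -z "$value" ]; then
      echo "MISSING. Usage: $usage"
      return 1
    fi
  done
  echo "OK"
}

require_args "/deploy [env] [version]" prod 1.2.0        # OK
require_args "/deploy [env] [version]" prod "" || true   # MISSING. Usage: /deploy [env] [version]
```

Quote each value when calling it; an unquoted empty value disappears and is never checked.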

### Plugin Resource Validation

Verify that plugin resources are available:

```markdown
---
description: Run analysis with plugin tools
allowed-tools: Bash(test:*)
---

Validate plugin setup:
- Config exists: !`test -f ${CLAUDE_PLUGIN_ROOT}/config.json && echo "✓" || echo "✗"`
- Scripts exist: !`test -d ${CLAUDE_PLUGIN_ROOT}/scripts && echo "✓" || echo "✗"`
- Tools available: !`test -x ${CLAUDE_PLUGIN_ROOT}/bin/analyze && echo "✓" || echo "✗"`

If all checks pass, proceed with analysis.
Otherwise, report missing components and installation steps.
```

### Output Validation

Validate command execution results:

```markdown
---
description: Build and validate output
allowed-tools: Bash(*)
---

Build: !`bash ${CLAUDE_PLUGIN_ROOT}/scripts/build.sh`

Validate output:
- Exit code: !`echo $?`
- Output exists: !`test -d dist && echo "✓" || echo "✗"`
- File count: !`find dist -type f | wc -l`

Report build status and any validation failures.
```
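`$?` holds the status of the previous command in the same shell, so it is most reliable to capture it in the invocation that runs the build. A minimal sketch that gathers all three checks in one place; `build_report` and the stand-in build command are hypothetical.

```shell
# Hypothetical helper: run a build command, then report on its output.
# $1 = output directory, remaining arguments = build command
build_report() {
  out=$1
  shift
  rc=0
  "$@" || rc=$?   # capture the status immediately after the build
  echo "Exit code: $rc"
  if [ -d "$out" ]; then
    # tr strips the padding that some wc implementations add
    echo "File count: $(find "$out" -type f | wc -l | tr -d ' ')"
  else
    echo "Output missing: $out"
  fi
}

# Stand-in build that creates one file
dist=$(mktemp -d)
build_report "$dist" touch "$dist/app.js"
```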

### Graceful Error Handling

Handle errors gracefully with helpful messages:

```markdown
---
description: Process file with error handling
argument-hint: [file-path]
allowed-tools: Bash(node:*), Bash(echo:*)
---

Try processing: !`node "${CLAUDE_PLUGIN_ROOT}/scripts/process.js" "$1" 2>&1 || echo "ERROR: $?"`

If processing succeeded:
- Report results
- Suggest next steps

If processing failed:
- Explain likely causes
- Provide troubleshooting steps
- Suggest alternative approaches
```
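A bare exit code gives Claude little to explain. POSIX shells use status 127 for a command that was not found and 126 for one that could not be executed, so a wrapper can turn those into hints. A minimal sketch; `run_and_explain` and its messages are hypothetical.

```shell
# Hypothetical helper: run a command and append a one-line summary.
run_and_explain() {
  rc=0
  "$@" 2>&1 || rc=$?   # merge stderr into stdout so errors are visible
  case "$rc" in
    0)   echo "SUCCESS" ;;
    126) echo "ERROR: found but not executable (check permissions)" ;;
    127) echo "ERROR: command not found (check dependencies)" ;;
    *)   echo "ERROR: exited with status $rc" ;;
  esac
}

run_and_explain true    # SUCCESS
run_and_explain false   # ERROR: exited with status 1
```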

## Best Practices Summary

### Plugin Commands Should:

1. **Use `${CLAUDE_PLUGIN_ROOT}` for all plugin-internal paths**
   - Scripts, templates, configuration, resources

2. **Validate inputs early**
   - Check required arguments
   - Verify file existence
   - Validate argument formats

3. **Document plugin structure**
   - Explain required files
   - Document script purposes
   - Clarify dependencies

4. **Integrate with plugin components**
   - Reference agents for complex tasks
   - Use skills for specialized knowledge
   - Coordinate with hooks when relevant

5. **Provide helpful error messages**
   - Explain what went wrong
   - Suggest how to fix
   - Offer alternatives

6. **Handle edge cases**
   - Missing files
   - Invalid arguments
   - Failed script execution
   - Missing dependencies

7. **Keep commands focused**
   - One clear purpose per command
   - Delegate complex logic to scripts
   - Use agents for multi-step workflows

8. **Test across installations**
   - Verify paths work everywhere
   - Test with different arguments
   - Validate error cases

---

For general command development, see the main `SKILL.md`.
For command examples, see the `examples/` directory.
