# Command Testing Strategies

Comprehensive strategies for testing slash commands before deployment and distribution.

## Overview

Testing confirms that commands work correctly, handle edge cases, and provide a good user experience. A systematic approach catches issues early and builds confidence in command reliability.

## Testing Levels

### Level 1: Syntax and Structure Validation

**What to test:**
- YAML frontmatter syntax
- Markdown format
- File location and naming

**How to test:**

```bash
# Validate YAML frontmatter
head -n 20 .claude/commands/my-command.md | grep -A 10 "^---"

# Check for closing frontmatter marker
head -n 20 .claude/commands/my-command.md | grep -c "^---" # Should be 2

# Verify file has .md extension
ls .claude/commands/*.md

# Check file is in correct location
test -f .claude/commands/my-command.md && echo "Found" || echo "Missing"
```

**Automated validation script:**

```bash
#!/bin/bash
# validate-command.sh

COMMAND_FILE="$1"

if [ ! -f "$COMMAND_FILE" ]; then
  echo "ERROR: File not found: $COMMAND_FILE"
  exit 1
fi

# Check .md extension
if [[ ! "$COMMAND_FILE" =~ \.md$ ]]; then
  echo "ERROR: File must have .md extension"
  exit 1
fi

# Validate YAML frontmatter if present
if head -n 1 "$COMMAND_FILE" | grep -q "^---"; then
  # Count frontmatter markers
  MARKERS=$(head -n 50 "$COMMAND_FILE" | grep -c "^---")
  if [ "$MARKERS" -ne 2 ]; then
    echo "ERROR: Invalid YAML frontmatter (need exactly 2 '---' markers)"
    exit 1
  fi
  echo "✓ YAML frontmatter syntax valid"
fi

# Check for empty file
if [ ! -s "$COMMAND_FILE" ]; then
  echo "ERROR: File is empty"
  exit 1
fi

echo "✓ Command file structure valid"
```
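
The script above looks only at the `---` markers, not at what sits between them. A minimal sketch of a rough content lint follows, assuming simple `key: value` frontmatter. The function name `lint_frontmatter` is hypothetical, and this is a pattern check rather than a real YAML parser.

```bash
# lint_frontmatter FILE (hypothetical helper)
# Assumption: top-level frontmatter lines are "key: value" pairs.
lint_frontmatter() {
  awk '
    NR == 1 && $0 != "---" { exit }   # no frontmatter, nothing to check
    NR == 1 { next }                  # skip the opening marker
    $0 == "---" { exit }              # stop at the closing marker
    /^ *\t/ { print "line " NR ": tab used for indentation"; bad = 1; next }
    /^ *$/ || /^#/ || /^ / || /^- / { next }  # blank, comment, nested, or list line
    !/^[A-Za-z][A-Za-z0-9_-]*:( |$)/ { print "line " NR ": expected key: value"; bad = 1 }
    END { exit bad + 0 }              # non-zero status if any problem was printed
  ' "$1"
}

# Usage: lint_frontmatter .claude/commands/my-command.md
```

This catches two common slips, a missing colon and tab indentation, without adding a dependency.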

### Level 2: Frontmatter Field Validation

**What to test:**
- Field types correct
- Values in valid ranges
- Required fields present (if any)

**Validation script:**

```bash
#!/bin/bash
# validate-frontmatter.sh

COMMAND_FILE="$1"

# Extract YAML frontmatter
FRONTMATTER=$(sed -n '/^---$/,/^---$/p' "$COMMAND_FILE" | sed '1d;$d')

if [ -z "$FRONTMATTER" ]; then
  echo "No frontmatter to validate"
  exit 0
fi

# Check 'model' field if present
if echo "$FRONTMATTER" | grep -q "^model:"; then
  MODEL=$(echo "$FRONTMATTER" | grep "^model:" | cut -d: -f2 | tr -d ' ')
  if ! echo "sonnet opus haiku" | grep -qw "$MODEL"; then
    echo "ERROR: Invalid model '$MODEL' (must be sonnet, opus, or haiku)"
    exit 1
  fi
  echo "✓ Model field valid: $MODEL"
fi

# Check 'allowed-tools' field format
if echo "$FRONTMATTER" | grep -q "^allowed-tools:"; then
  echo "✓ allowed-tools field present"
  # Could add more sophisticated validation here
fi

# Check 'description' length
if echo "$FRONTMATTER" | grep -q "^description:"; then
  DESC=$(echo "$FRONTMATTER" | grep "^description:" | cut -d: -f2-)
  LENGTH=${#DESC}
  if [ "$LENGTH" -gt 80 ]; then
    echo "WARNING: Description length $LENGTH (recommend < 60 chars)"
  else
    echo "✓ Description length acceptable: $LENGTH chars"
  fi
fi

echo "✓ Frontmatter fields valid"
```
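
The `allowed-tools` branch only confirms the field exists. One way to extend it is sketched here, assuming a single-line, comma-separated value whose entries look like `Tool` or `Tool(filter)`, as in `Bash(echo:*), Bash(date:*)`. The name `check_allowed_tools` and the entry pattern are assumptions, not an official grammar.

```bash
# check_allowed_tools VALUE (hypothetical helper)
# Assumption: entries are "Tool" or "Tool(filter)" and filters contain no commas.
check_allowed_tools() {
  local bad
  # One trimmed entry per line; -n numbers the output so empty entries still show up
  bad=$(printf '%s\n' "$1" | tr ',' '\n' | sed 's/^ *//; s/ *$//' |
    grep -nvE '^[A-Za-z][A-Za-z0-9_-]*(\([^()]+\))?$' || true)

  if [ -n "$bad" ]; then
    printf 'ERROR: malformed allowed-tools entries:\n%s\n' "$bad"
    return 1
  fi
  echo "✓ allowed-tools entries well-formed"
}

# Usage inside validate-frontmatter.sh:
# check_allowed_tools "$(echo "$FRONTMATTER" | sed -n 's/^allowed-tools://p')" || exit 1
```

A YAML list value would be flagged by this check, so adjust the pattern if your commands use that form.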

### Level 3: Manual Command Invocation

**What to test:**
- Command appears in `/help`
- Command executes without errors
- Output is as expected

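**Test procedure** (here and in later examples, lines starting with `>` are typed at the Claude Code prompt, not in a shell):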

```bash
# 1. Start Claude Code
claude --debug

# 2. Check command appears in help
> /help
# Look for your command in the list

# 3. Invoke command without arguments
> /my-command
# Check for reasonable error or behavior

# 4. Invoke with valid arguments
> /my-command arg1 arg2
# Verify expected behavior

# 5. Check debug logs (in a second terminal)
tail -f ~/.claude/debug-logs/latest
# Look for errors or warnings
```
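
Lines scroll past quickly under `tail -f`. A small sketch for isolating what one invocation wrote, assuming the debug log is a plain text file and that problem lines contain "error" or "warn"; both helper names are hypothetical.

```bash
# log_mark LOG (hypothetical helper): print the current line count of the log
log_mark() {
  wc -l < "$1" | tr -d ' '
}

# new_problems LOG MARK (hypothetical helper): show suspicious lines added after MARK
# Assumption: problems are logged with the text "error" or "warn" in any case.
new_problems() {
  tail -n +"$(($2 + 1))" "$1" | grep -iE 'error|warn' || true
}

# Usage:
# mark=$(log_mark ~/.claude/debug-logs/latest)
# ...invoke /my-command in Claude Code...
# new_problems ~/.claude/debug-logs/latest "$mark"
```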

### Level 4: Argument Testing

**What to test:**
- Positional arguments work (`$1`, `$2`, etc.)
- `$ARGUMENTS` captures all arguments
- Missing arguments handled gracefully
- Invalid arguments detected

**Test matrix:**

| Test Case | Command | Expected Result |
|-----------|---------|-----------------|
| No args | `/cmd` | Graceful handling or useful message |
| One arg | `/cmd arg1` | `$1` substituted correctly |
| Two args | `/cmd arg1 arg2` | `$1` and `$2` substituted |
| Extra args | `/cmd a b c d` | All captured or extras ignored appropriately |
| Special chars | `/cmd "arg with spaces"` | Quotes handled correctly |
| Empty arg | `/cmd ""` | Empty string handled |

**Test script** (prints the cases to run by hand; it does not invoke the command):

```bash
#!/bin/bash
# test-command-arguments.sh

COMMAND="$1"

echo "Testing argument handling for /$COMMAND"
echo

echo "Test 1: No arguments"
echo "  Command: /$COMMAND"
echo "  Expected: [describe expected behavior]"
echo "  Manual test required"
echo

echo "Test 2: Single argument"
echo "  Command: /$COMMAND test-value"
echo "  Expected: 'test-value' appears in output"
echo "  Manual test required"
echo

echo "Test 3: Multiple arguments"
echo "  Command: /$COMMAND arg1 arg2 arg3"
echo "  Expected: All arguments used appropriately"
echo "  Manual test required"
echo

echo "Test 4: Special characters"
echo "  Command: /$COMMAND \"value with spaces\""
echo "  Expected: Entire phrase captured"
echo "  Manual test required"
```
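
Before running the matrix by hand, it can help to preview roughly what the prompt will look like after substitution. In this sketch `$1`, `$2` and so on map to positional arguments, and `$ARGUMENTS` is all arguments. Claude Code's own quoting and splitting rules may differ, and `preview_args` is a hypothetical name.

```bash
# preview_args FILE [ARG...] (hypothetical helper)
# Approximates substitution; pass a value for every placeholder the file uses.
preview_args() {
  local file="$1"
  shift
  awk '
    BEGIN {
      for (i = 1; i < ARGC; i++) {
        arg[i] = ARGV[i]
        all = all (i > 1 ? " " : "") ARGV[i]
      }
      ARGC = 1  # keep awk from opening the arguments as input files
    }
    {
      out = ""
      line = $0
      # Single left-to-right pass, so substituted values are never expanded again
      while (match(line, /\$(ARGUMENTS|[1-9])/)) {
        key = substr(line, RSTART + 1, RLENGTH - 1)
        out = out substr(line, 1, RSTART - 1) (key == "ARGUMENTS" ? all : arg[key])
        line = substr(line, RSTART + RLENGTH)
      }
      print out line
    }' "$@" < "$file"
}

# Usage: preview_args .claude/commands/my-command.md "value with spaces" arg2
```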

### Level 5: File Reference Testing

**What to test:**
- `@` syntax loads file contents
- Non-existent files handled
- Large files handled appropriately
- Multiple file references work

**Test procedure:**

```bash
# Assumes my-command references its arguments as files (for example, @$1 and @$2)

# Create test files
echo "Test content" > /tmp/test-file.txt
echo "Second file" > /tmp/test-file-2.txt

# Test single file reference
> /my-command /tmp/test-file.txt
# Verify file content is read

# Test non-existent file
> /my-command /tmp/nonexistent.txt
# Verify graceful error handling

# Test multiple files
> /my-command /tmp/test-file.txt /tmp/test-file-2.txt
# Verify both files processed

# Test large file
dd if=/dev/zero of=/tmp/large-file.bin bs=1M count=100
> /my-command /tmp/large-file.bin
# Verify reasonable behavior (may truncate or warn)

# Cleanup
rm /tmp/test-file*.txt /tmp/large-file.bin
```
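
Hard-coded `@` references can be checked without starting Claude Code. A minimal sketch, assuming references are whitespace-delimited paths relative to the current directory; `missing_refs` is a hypothetical name.

```bash
# missing_refs FILE (hypothetical helper): print static @ references that do not exist
# Assumption: a reference starts after whitespace (or at line start) and has no spaces.
missing_refs() {
  grep -oE '(^|[[:space:]])@[^[:space:]]+' "$1" |
    sed 's/^[[:space:]]*@//; s/[.,;:)]*$//' |  # drop the @ and trailing punctuation
    while IFS= read -r ref; do
      case "$ref" in
        *'$'*) continue ;;  # built from arguments (e.g. @$1), only known at run time
      esac
      [ -e "$ref" ] || printf '%s\n' "$ref"
    done
}

# Usage (from the project root): missing_refs .claude/commands/my-command.md
```

Requiring whitespace before the `@` keeps email addresses out of the results.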

### Level 6: Bash Execution Testing

**What to test:**
- `` !`...` `` commands execute correctly
- Command output included in prompt
- Command failures handled
- Security: only allowed commands run

**Test procedure:**

```bash
# Create test command with bash execution
cat > .claude/commands/test-bash.md << 'EOF'
---
description: Test bash execution
allowed-tools: Bash(echo:*), Bash(date:*)
---

Current date: !`date`
Test output: !`echo "Hello from bash"`

Analysis of output above...
EOF

# Test in Claude Code
> /test-bash
# Verify:
# 1. Date appears correctly
# 2. Echo output appears
# 3. No errors in debug logs

# Test with disallowed command (should fail or be blocked)
cat > .claude/commands/test-forbidden.md << 'EOF'
---
description: Test forbidden command
allowed-tools: Bash(echo:*)
---

Trying forbidden: !`ls -la /`
EOF

> /test-forbidden
# Verify: Permission denied or appropriate error
```
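
A mismatch like the one in `test-forbidden.md` can often be spotted statically by comparing each inline command against `allowed-tools`. This sketch compares only the first word of each command and assumes a single-line `allowed-tools` value, so it approximates the permission check rather than reproducing it. The name `uncovered_bash` is hypothetical.

```bash
# uncovered_bash FILE (hypothetical helper)
# Prints programs used inline that have no matching Bash(...) entry.
# Assumption: only the first word matters; pipes and subcommands are not inspected.
uncovered_bash() {
  local allowed
  allowed=$(grep -m 1 '^allowed-tools:' "$1" || true)

  grep -o '!`[^`]*`' "$1" | sed 's/^!`//; s/`$//' | awk '{ print $1 }' | sort -u |
    while IFS= read -r prog; do
      case "$allowed" in
        *"Bash($prog:"* | *"Bash($prog "* | *"Bash($prog)"*) ;;  # covered
        *) printf '%s\n' "$prog" ;;
      esac
    done
}

# Usage: uncovered_bash .claude/commands/test-forbidden.md
```

For the two files above, it prints nothing for `test-bash.md` and `ls` for `test-forbidden.md`.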

### Level 7: Integration Testing

**What to test:**
- Commands work with other plugin components
- Commands interact correctly with each other
- State management works across invocations
- Workflow commands execute in sequence

**Test scenarios:**

**Scenario 1: Command + Hook Integration**

```bash
# Setup: Command that triggers a hook
# Test: Invoke command, verify hook executes

# Command: .claude/commands/risky-operation.md
# Hook: PreToolUse that validates the operation

> /risky-operation
# Verify: Hook executes and validates before command completes
```
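
When this scenario fails, testing the hook on its own shows whether the hook or the command is at fault. The sketch assumes the hook reads a JSON payload on stdin and signals a block with exit status 2; check both against the hooks documentation. `risky_hook`, `run_hook_case`, and the sample payload are hypothetical.

```bash
# risky_hook (hypothetical stand-in for a PreToolUse hook script)
# Assumption: payload arrives on stdin and status 2 means "block".
risky_hook() {
  if grep -q 'rm -rf'; then
    echo "Blocked: rm -rf is not allowed" >&2
    return 2
  fi
  return 0
}

# run_hook_case EXPECTED_STATUS PAYLOAD (hypothetical helper)
run_hook_case() {
  local rc=0
  printf '%s\n' "$2" | risky_hook 2> /dev/null || rc=$?
  if [ "$rc" -eq "$1" ]; then
    echo "PASS (status $rc)"
  else
    echo "FAIL (expected $1, got $rc)"
    return 1
  fi
}

# Usage:
# run_hook_case 2 '{"tool_name":"Bash","tool_input":{"command":"rm -rf build"}}'
```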

**Scenario 2: Command Sequence**

```bash
# Setup: Multi-command workflow
> /workflow-init
# Verify: State file created

> /workflow-step2
# Verify: State file read, step 2 executes

> /workflow-complete
# Verify: State file cleaned up
```
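
The "Verify" steps in this sequence can be made repeatable with a small assertion run in a second terminal after each command. The helper name, the state file path, and its contents are assumptions; substitute whatever your workflow writes.

```bash
# assert_state present|absent FILE [TEXT] (hypothetical helper)
assert_state() {
  local expected="$1" file="$2" text="${3:-}" actual="absent"
  if [ -f "$file" ]; then actual="present"; fi

  if [ "$actual" != "$expected" ]; then
    echo "FAIL: $file is $actual, expected $expected"
    return 1
  fi
  # Optionally confirm the file contains a literal string
  if [ -n "$text" ] && ! grep -qF -e "$text" "$file"; then
    echo "FAIL: $file does not contain: $text"
    return 1
  fi
  echo "PASS: $file is $expected"
}

# Usage (path and contents are assumptions):
# after /workflow-init:     assert_state present .claude/workflow-state.md
# after /workflow-step2:    assert_state present .claude/workflow-state.md "step: 2"
# after /workflow-complete: assert_state absent .claude/workflow-state.md
```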

**Scenario 3: Command + MCP Integration**

```bash
# Setup: Command uses MCP tools
# Test: Verify MCP server accessible

> /mcp-command
# Verify:
# 1. MCP server starts (if stdio)
# 2. Tool calls succeed
# 3. Results included in output
```

## Automated Testing Approaches

### Command Test Suite

Create a test suite script:

```bash
#!/bin/bash
# test-commands.sh - Command test suite

TEST_DIR=".claude/commands"
FAILED_TESTS=0

# Expand to nothing (instead of the literal pattern) when no commands exist
shopt -s nullglob

echo "Command Test Suite"
echo "=================="
echo

for cmd_file in "$TEST_DIR"/*.md; do
  cmd_name=$(basename "$cmd_file" .md)
  echo "Testing: $cmd_name"

  # Validate structure
  if ./validate-command.sh "$cmd_file"; then
    echo "  ✓ Structure valid"
  else
    echo "  ✗ Structure invalid"
    ((FAILED_TESTS++))
  fi

  # Validate frontmatter
  if ./validate-frontmatter.sh "$cmd_file"; then
    echo "  ✓ Frontmatter valid"
  else
    echo "  ✗ Frontmatter invalid"
    ((FAILED_TESTS++))
  fi

  echo
done

echo "=================="
echo "Tests complete"
echo "Failed: $FAILED_TESTS"

exit $FAILED_TESTS
```
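
The `*.md` glob covers only the top level of the directory. If you keep commands in subdirectories, a recursive listing closes that gap. This sketch also reports repeated file names, on the assumption that two commands with the same name may confuse users; both helper names are hypothetical.

```bash
# list_commands DIR (hypothetical helper): every .md file, at any depth
list_commands() {
  find "$1" -type f -name '*.md' | sort
}

# duplicate_names DIR (hypothetical helper): base names used by more than one file
# Assumption: repeated names are worth a review even if they are permitted.
duplicate_names() {
  find "$1" -type f -name '*.md' -exec basename {} .md \; | sort | uniq -d
}

# Usage:
# while IFS= read -r cmd_file; do ...; done < <(list_commands .claude/commands)
```

Feeding the loop through process substitution rather than a pipe keeps updates to `FAILED_TESTS` in the main shell.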

### Pre-Commit Hook

Validate commands before committing:

```bash
#!/bin/bash
# .git/hooks/pre-commit

echo "Validating commands..."

COMMANDS_CHANGED=$(git diff --cached --name-only | grep "\.claude/commands/.*\.md")

if [ -z "$COMMANDS_CHANGED" ]; then
  echo "No commands changed"
  exit 0
fi

for cmd in $COMMANDS_CHANGED; do
  echo "Checking: $cmd"

  if ! ./scripts/validate-command.sh "$cmd"; then
    echo "ERROR: Command validation failed: $cmd"
    exit 1
  fi
done

echo "✓ All commands valid"
```
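
Git does not version `.git/hooks`, and it skips hooks that are not executable. A minimal installer sketch, assuming the hook is kept in the repository (the path `scripts/pre-commit` and the name `install_hook` are hypothetical) and that `.git` is a regular directory:

```bash
# install_hook SOURCE REPO_ROOT (hypothetical helper)
# Assumption: REPO_ROOT/.git is a directory (not a worktree or submodule pointer file).
install_hook() {
  local dest="$2/.git/hooks/pre-commit"

  if [ ! -d "$2/.git" ]; then
    echo "ERROR: $2 has no .git directory" >&2
    return 1
  fi
  # Refuse to overwrite a hook someone already installed
  if [ -e "$dest" ]; then
    echo "ERROR: $dest already exists" >&2
    return 1
  fi
  mkdir -p "$2/.git/hooks" && cp "$1" "$dest" && chmod +x "$dest"
}

# Usage: install_hook scripts/pre-commit .
```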

### Continuous Testing

Test commands in CI/CD:

```yaml
# .github/workflows/test-commands.yml
name: Test Commands

on: [push, pull_request]

jobs:
  test:
    runs-on: ubuntu-latest
    steps:
      - uses: actions/checkout@v2

      - name: Validate command structure
        run: |
          for cmd in .claude/commands/*.md; do
            echo "Testing: $cmd"
            ./scripts/validate-command.sh "$cmd"
          done

      - name: Validate frontmatter
        run: |
          for cmd in .claude/commands/*.md; do
            ./scripts/validate-frontmatter.sh "$cmd"
          done

      - name: Check for TODOs
        run: |
          if grep -r "TODO" .claude/commands/; then
            echo "ERROR: TODOs found in commands"
            exit 1
          fi
```
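
GitHub Actions runs these steps with `bash -e` by default, so each loop stops at the first invalid file. To report every failure in one run, a sketch like this collects them and emits `::error` annotations. It assumes the validator prints its error message last; `annotate_failures` is a hypothetical name.

```bash
# annotate_failures VALIDATOR FILE... (hypothetical helper)
# Assumption: the validator's last output line describes the failure.
annotate_failures() {
  local validator="$1" failed=0 f msg
  shift
  for f in "$@"; do
    if ! msg=$("$validator" "$f" 2>&1); then
      # GitHub Actions workflow command: attaches the message to the file
      printf '::error file=%s::%s\n' "$f" "$(printf '%s\n' "$msg" | tail -n 1)"
      failed=1
    fi
  done
  return "$failed"
}

# Usage: annotate_failures ./scripts/validate-command.sh .claude/commands/*.md
```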

## Edge Case Testing

### Test Edge Cases

**Empty arguments:**
```bash
> /cmd ""
> /cmd '' ''
```

**Special characters:**
```bash
> /cmd "arg with spaces"
> /cmd arg-with-dashes
> /cmd arg_with_underscores
> /cmd arg/with/slashes
> /cmd 'arg with "quotes"'
```

**Long arguments:**
```bash
> /cmd $(python -c "print('a' * 10000)")
```

**Unusual file paths:**
```bash
> /cmd ./file
> /cmd ../file
> /cmd ~/file
> /cmd "/path with spaces/file"
```

**Bash command edge cases:**
```markdown
# Commands that might fail
!`exit 1`
!`false`
!`command-that-does-not-exist`

# Commands with special output
!`echo ""`
!`cat /dev/null`
!`yes | head -n 1000000`
```
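
Knowing what each snippet does in a plain shell gives you a baseline to compare against Claude Code's behavior. A minimal sketch; `probe` is a hypothetical name.

```bash
# probe SNIPPET (hypothetical helper): report exit status and stdout size
probe() {
  local rc=0 tmp
  tmp=$(mktemp)
  # Write to a file because command substitution would strip trailing newlines
  bash -c "$1" > "$tmp" 2> /dev/null || rc=$?
  printf 'exit=%s bytes=%s\n' "$rc" "$(wc -c < "$tmp" | tr -d ' ')"
  rm -f "$tmp"
}

# Usage:
# probe 'false'                        # exit=1 bytes=0
# probe 'command-that-does-not-exist'  # exit=127 bytes=0
# probe 'echo ""'                      # exit=0 bytes=1
```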

## Performance Testing

### Response Time Testing

```bash
#!/bin/bash
# test-command-performance.sh

COMMAND="$1"

echo "Testing performance of /$COMMAND"
echo

for i in {1..5}; do
  echo "Run $i:"
  START=$(date +%s%N)

  # Invoke command (manual step - record time)
  echo "  Invoke: /$COMMAND"
  echo "  Start time: $START"
  echo "  (Record end time manually)"
  echo
done

echo "Analyze results:"
echo "  - Average response time"
echo "  - Variance"
echo "  - Acceptable threshold: < 3 seconds for fast commands"
```
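
The analysis step can be scripted once the elapsed times are recorded. This sketch assumes one timing in seconds per line, uses the sample variance (dividing by n - 1), and compares the mean against the 3-second threshold; `timing_stats` is a hypothetical name.

```bash
# timing_stats [LIMIT_SECONDS] < timings (hypothetical helper)
# Assumption: input has one elapsed time in seconds per line.
timing_stats() {
  LC_ALL=C awk -v limit="${1:-3}" '
    NF { x[++n] = $1; sum += $1 }   # ignore blank lines
    END {
      if (n < 2) { print "need at least two timings"; exit 1 }
      mean = sum / n
      for (i = 1; i <= n; i++) { d = x[i] - mean; ss += d * d }
      verdict = (mean < limit + 0) ? "OK" : "SLOW"
      printf "n=%d mean=%.2fs variance=%.2f %s\n", n, mean, ss / (n - 1), verdict
    }'
}

# Usage with made-up timings:
# printf '%s\n' 2 2 3 2 1 | timing_stats   # n=5 mean=2.00s variance=0.50 OK
```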

### Resource Usage Testing

```bash
# Monitor Claude Code during command execution
# In terminal 1:
claude --debug

# In terminal 2:
watch -n 1 'ps aux | grep claude'

# Execute command and observe:
# - Memory usage
# - CPU usage
# - Process count
```
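
`watch` shows only the current moment. To get a single number you can compare between runs, a sketch like this samples resident memory once per second and keeps the peak. It assumes you already know the process ID and that `ps` reports RSS in kilobytes; both helper names are hypothetical.

```bash
# sample_rss PID COUNT (hypothetical helper): print RSS once per second
# Assumption: ps reports RSS in kilobytes. Stops early if the process exits.
sample_rss() {
  local n="$2"
  while [ "$n" -gt 0 ] && ps -o rss= -p "$1"; do
    sleep 1
    n=$((n - 1))
  done
}

# peak (hypothetical helper): largest number on stdin, or 0 for empty input
peak() {
  awk '$1 + 0 > max { max = $1 + 0 } END { print max + 0 }'
}

# Usage: sample_rss "$CLAUDE_PID" 30 | peak
```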

## User Experience Testing

### Usability Checklist

- [ ] Command name is intuitive
- [ ] Description is clear in `/help`
- [ ] Arguments are well-documented
- [ ] Error messages are helpful
- [ ] Output is formatted readably
- [ ] Long-running commands show progress
- [ ] Results are actionable
- [ ] Edge cases have good UX

### User Acceptance Testing

Recruit testers and give them a guide like this one:

```markdown
# Testing Guide for Beta Testers

## Command: /my-new-command

### Test Scenarios

1. **Basic usage:**
   - Run: `/my-new-command`
   - Expected: [describe]
   - Rate clarity: 1-5

2. **With arguments:**
   - Run: `/my-new-command arg1 arg2`
   - Expected: [describe]
   - Rate usefulness: 1-5

3. **Error case:**
   - Run: `/my-new-command invalid-input`
   - Expected: Helpful error message
   - Rate error message: 1-5

### Feedback Questions

1. Was the command easy to understand?
2. Did the output meet your expectations?
3. What would you change?
4. Would you use this command regularly?
```

## Testing Checklist

Before releasing a command:

### Structure
- [ ] File in correct location
- [ ] Correct .md extension
- [ ] Valid YAML frontmatter (if present)
- [ ] Markdown syntax correct

### Functionality
- [ ] Command appears in `/help`
- [ ] Description is clear
- [ ] Command executes without errors
- [ ] Arguments work as expected
- [ ] File references work
- [ ] Bash execution works (if used)

### Edge Cases
- [ ] Missing arguments handled
- [ ] Invalid arguments detected
- [ ] Non-existent files handled
- [ ] Special characters work
- [ ] Long inputs handled

### Integration
- [ ] Works with other commands
- [ ] Works with hooks (if applicable)
- [ ] Works with MCP (if applicable)
- [ ] State management works

### Quality
- [ ] Performance acceptable
- [ ] No security issues
- [ ] Error messages helpful
- [ ] Output formatted well
- [ ] Documentation complete

### Distribution
- [ ] Tested by others
- [ ] Feedback incorporated
- [ ] README updated
- [ ] Examples provided

## Debugging Failed Tests

### Common Issues and Solutions

**Issue: Command not appearing in /help**

```bash
# Check file location
ls -la .claude/commands/my-command.md

# Make the file readable
chmod 644 .claude/commands/my-command.md

# Check syntax
head -n 20 .claude/commands/my-command.md

# Restart Claude Code
claude --debug
```

**Issue: Arguments not substituting**

```bash
# Verify syntax
grep '\$1' .claude/commands/my-command.md
grep '\$ARGUMENTS' .claude/commands/my-command.md

# Test with simple command first
echo "Test: \$1 and \$2" > .claude/commands/test-args.md
```

**Issue: Bash commands not executing**

```bash
# Check allowed-tools
grep "allowed-tools" .claude/commands/my-command.md

# Verify command syntax
grep '!\`' .claude/commands/my-command.md

# Test command manually
date
echo "test"
```

**Issue: File references not working**

```bash
# Check @ syntax
grep '@' .claude/commands/my-command.md

# Verify file exists
ls -la /path/to/referenced/file

# Make the file readable
chmod 644 /path/to/referenced/file
```
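
The file-level checks from these four issues can be rolled into one first-pass report. A minimal sketch, assuming a single-line `allowed-tools` field and that inline commands need a `Bash` entry there; `diagnose_command` is a hypothetical name.

```bash
# diagnose_command FILE (hypothetical helper): quick first-pass report
diagnose_command() {
  local f="$1" inline='!`'

  [ -f "$f" ] || { echo "missing: $f"; return 1; }
  [ -r "$f" ] || { echo "unreadable: $f"; return 1; }

  # grep -c counts matching lines, not individual matches
  echo "argument lines: $(grep -cE '\$([1-9]|ARGUMENTS)' "$f")"
  echo "inline bash lines: $(grep -cF "$inline" "$f")"
  echo "file reference lines: $(grep -cE '(^|[[:space:]])@' "$f")"

  # Assumption: inline commands need a Bash entry on the allowed-tools line
  if grep -qF "$inline" "$f" && ! grep -q '^allowed-tools:.*Bash' "$f"; then
    echo "hint: inline bash used without Bash in allowed-tools"
  fi
}

# Usage: diagnose_command .claude/commands/my-command.md
```

A count of zero where you expected a match usually points to a typo in the placeholder syntax.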

## Best Practices

1. **Test early, test often**: Validate as you develop
2. **Automate validation**: Use scripts for repeatable checks
3. **Test edge cases**: Don't just test the happy path
4. **Get feedback**: Have others test before wide release
5. **Document tests**: Keep test scenarios for regression testing
6. **Monitor in production**: Watch for issues after release
7. **Iterate**: Improve based on real usage data
