---
name: hook-development
description: This skill should be used when the user asks to "create a hook", "add a PreToolUse/PostToolUse/Stop hook", "validate tool use", "implement prompt-based hooks", "use ${CLAUDE_PLUGIN_ROOT}", "set up event-driven automation", "block dangerous commands", or mentions hook events (PreToolUse, PostToolUse, Stop, SubagentStop, SessionStart, SessionEnd, UserPromptSubmit, PreCompact, Notification). Provides comprehensive guidance for creating and implementing Claude Code plugin hooks with focus on advanced prompt-based hooks API.
version: 0.1.0
---

# Hook Development for Claude Code Plugins

## Overview

Hooks are event-driven automation scripts that execute in response to Claude Code events. Use hooks to validate operations, enforce policies, add context, and integrate external tools into workflows.

**Key capabilities:**
- Validate tool calls before execution (PreToolUse)
- React to tool results (PostToolUse)
- Enforce completion standards (Stop, SubagentStop)
- Load project context (SessionStart)
- Automate workflows across the development lifecycle

## Hook Types

### Prompt-Based Hooks (Recommended)

Use LLM-driven decision making for context-aware validation:

```json
{
  "type": "prompt",
  "prompt": "Evaluate if this tool use is appropriate: $TOOL_INPUT",
  "timeout": 30
}
```

**Supported events:** Stop, SubagentStop, UserPromptSubmit, PreToolUse

**Benefits:**
- Context-aware decisions based on natural language reasoning
- Flexible evaluation logic without bash scripting
- Better edge case handling
- Easier to maintain and extend

### Command Hooks

Execute bash commands for deterministic checks:

```json
{
  "type": "command",
  "command": "bash ${CLAUDE_PLUGIN_ROOT}/scripts/validate.sh",
  "timeout": 60
}
```

**Use for:**
- Fast deterministic validations
- File system operations
- External tool integrations
- Performance-critical checks

## Hook Configuration Formats

### Plugin hooks.json Format

**For plugin hooks** in `hooks/hooks.json`, use the wrapper format:

```json
{
  "description": "Brief explanation of hooks (optional)",
  "hooks": {
    "PreToolUse": [...],
    "Stop": [...],
    "SessionStart": [...]
  }
}
```

**Key points:**
- The `description` field is optional
- The `hooks` field is a required wrapper that contains the hook events
- This is the **plugin-specific format**

**Example:**
```json
{
  "description": "Validation hooks for code quality",
  "hooks": {
    "PreToolUse": [
      {
        "matcher": "Write",
        "hooks": [
          {
            "type": "command",
            "command": "${CLAUDE_PLUGIN_ROOT}/hooks/validate.sh"
          }
        ]
      }
    ]
  }
}
```

### Settings Format (Direct)

**For user settings** in `.claude/settings.json`, use direct format:

```json
{
  "PreToolUse": [...],
  "Stop": [...],
  "SessionStart": [...]
}
```

**Key points:**
- No wrapper - events directly at top level
- No description field
- This is the **settings format**

**Important:** The examples below show the hook event structure that goes inside either format. For plugin hooks.json, wrap these in `{"hooks": {...}}`.
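
Wrapping a bare event map for a plugin `hooks.json` can be scripted. This is a minimal sketch, assuming `jq` is installed; `wrap_hooks` is a hypothetical helper name.

```bash
#!/bin/bash
set -euo pipefail

# Hypothetical helper: read a bare event map on stdin and print it nested
# under "hooks", using the first argument as the description.
wrap_hooks() {
  jq --arg desc "$1" '{description: $desc, hooks: .}'
}

echo '{"Stop": [{"matcher": "*", "hooks": [{"type": "prompt", "prompt": "Verify task completion"}]}]}' | \
  wrap_hooks "Completion checks"
```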

## Hook Events

### PreToolUse

Executes before a matching tool runs. Use to approve, deny, or modify tool calls.

**Example (prompt-based):**
```json
{
  "PreToolUse": [
    {
      "matcher": "Write|Edit",
      "hooks": [
        {
          "type": "prompt",
          "prompt": "Validate file write safety. Check: system paths, credentials, path traversal, sensitive content. Return 'approve' or 'deny'."
        }
      ]
    }
  ]
}
```

**Output for PreToolUse:**
```json
{
  "hookSpecificOutput": {
    "hookEventName": "PreToolUse",
    "permissionDecision": "allow|deny|ask",
    "updatedInput": {"field": "modified_value"}
  },
  "systemMessage": "Explanation for Claude"
}
```
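
A command hook can produce this output too. The sketch below assumes `jq` is installed; `decide_write` and the path rules are hypothetical, and `hookEventName` is included because the official hooks reference lists it inside `hookSpecificOutput`.

```bash
#!/bin/bash
set -euo pipefail

# Hypothetical helper: read hook input on stdin, print a permission decision.
decide_write() {
  local file_path decision
  file_path=$(jq -r '.tool_input.file_path // empty')

  # Illustrative policy (assumption): deny system paths, ask for lock files
  case "$file_path" in
    /etc/*|/usr/*) decision="deny" ;;
    *.lock)        decision="ask" ;;
    *)             return 0 ;;  # No opinion: print nothing
  esac

  jq -n --arg d "$decision" --arg p "$file_path" '{
    hookSpecificOutput: {hookEventName: "PreToolUse", permissionDecision: $d},
    systemMessage: ("Decision for " + $p + ": " + $d)
  }'
}

# Demo input; in a real hook script the last line is just: decide_write
echo '{"tool_name": "Write", "tool_input": {"file_path": "/etc/hosts"}}' | decide_write
```

Printing nothing for unmatched paths avoids granting `allow` to writes the hook never inspected.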

### PostToolUse

Executes after a tool completes. Use to react to results, provide feedback, or log activity.

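**Example (prompt-based; PostToolUse is not in the supported events list above, so confirm support in your version):**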
```json
{
  "PostToolUse": [
    {
      "matcher": "Edit",
      "hooks": [
        {
          "type": "prompt",
          "prompt": "Analyze edit result for potential issues: syntax errors, security vulnerabilities, breaking changes. Provide feedback."
        }
      ]
    }
  ]
}
```

**Output behavior:**
- Exit 0: stdout shown in transcript
- Exit 2: stderr fed back to Claude
- systemMessage included in context
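
The exit 2 path can be used to report a broken edit back to Claude. A minimal sketch, assuming `jq` is installed and only shell scripts need checking; `check_shell_edit` is a hypothetical name.

```bash
#!/bin/bash
set -euo pipefail

# Hypothetical helper: syntax-check an edited shell script.
check_shell_edit() {
  local file_path errors
  file_path=$(jq -r '.tool_input.file_path // empty')

  # Ignore anything that is not an existing .sh file
  if [[ "$file_path" != *.sh || ! -f "$file_path" ]]; then
    return 0
  fi

  # bash -n parses the file without executing it
  if ! errors=$(bash -n "$file_path" 2>&1); then
    echo "Edit introduced a syntax error: $errors" >&2
    return 2
  fi
}

# Demo input; in a real hook script the last line is just: check_shell_edit
echo '{"tool_name": "Edit", "tool_input": {"file_path": "README.md"}}' | check_shell_edit
```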

### Stop

Executes when the main agent is about to stop. Use to verify that the task is complete.

**Example:**
```json
{
  "Stop": [
    {
      "matcher": "*",
      "hooks": [
        {
          "type": "prompt",
          "prompt": "Verify task completion: tests run, build succeeded, questions answered. Return 'approve' to stop or 'block' with reason to continue."
        }
      ]
    }
  ]
}
```

**Decision output:**
```json
{
  "decision": "approve|block",
  "reason": "Explanation",
  "systemMessage": "Additional context"
}
```
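
A deterministic version of this check might look like the following sketch. The `.tests-passed` marker file and `require_tests` are hypothetical, and `stop_hook_active` is the input field described in the official hooks guide.

```bash
#!/bin/bash
set -euo pipefail

# Hypothetical helper: block stopping until a marker file exists.
require_tests() {
  local marker="${CLAUDE_PROJECT_DIR:-.}/.tests-passed"  # Hypothetical marker
  local already_blocked
  # true when Claude is already continuing due to a Stop hook
  already_blocked=$(jq -r '.stop_hook_active // false')

  if [[ "$already_blocked" == "true" || -f "$marker" ]]; then
    return 0  # Let the agent stop
  fi

  jq -n '{decision: "block", reason: "Run the test suite before stopping."}'
}

# Demo input; in a real hook script the last line is just: require_tests
echo '{"hook_event_name": "Stop"}' | require_tests
```

Without a guard of this kind, a condition the agent cannot satisfy would keep blocking stop attempts until Claude Code overrides the hook, which it does after the hook blocks eight times in a row with no tool call from Claude in between.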

### SubagentStop

Executes when a subagent is about to stop. Use to ensure the subagent completed its task.

Works like the Stop hook, but applies to subagents.
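
A minimal configuration sketch that mirrors the Stop example; the prompt wording is illustrative.

```json
{
  "SubagentStop": [
    {
      "matcher": "*",
      "hooks": [
        {
          "type": "prompt",
          "prompt": "Verify the subagent finished its assigned task. Return 'approve' to stop or 'block' with reason to continue."
        }
      ]
    }
  ]
}
```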

### UserPromptSubmit

Executes when the user submits a prompt. Use to add context, validate, or block prompts.

**Example:**
```json
{
  "UserPromptSubmit": [
    {
      "matcher": "*",
      "hooks": [
        {
          "type": "prompt",
          "prompt": "Check if prompt requires security guidance. If discussing auth, permissions, or API security, return relevant warnings."
        }
      ]
    }
  ]
}
```
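
When a keyword match is enough, a command hook can approximate the same check. In this sketch `security_hint`, the keyword list, and the reminder text are hypothetical; it reads the `user_prompt` field from the hook input.

```bash
#!/bin/bash
set -euo pipefail

# Hypothetical helper: print a reminder when the prompt mentions security topics.
security_hint() {
  local prompt
  # The prompt text arrives as user_prompt
  prompt=$(jq -r '.user_prompt // empty')

  # -w matches whole words only, so "author" does not trigger "auth"
  if grep -Eiqw 'auth|authentication|permissions?|api key' <<< "$prompt"; then
    echo "Reminder: never hardcode credentials; validate permissions server-side."
  fi
}

# Demo input; in a real hook script the last line is just: security_hint
echo '{"user_prompt": "Add auth to the API"}' | security_hint
```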

### SessionStart

Executes when a Claude Code session begins. Use to load context and set environment variables.

**Example:**
```json
{
  "SessionStart": [
    {
      "matcher": "*",
      "hooks": [
        {
          "type": "command",
          "command": "bash ${CLAUDE_PLUGIN_ROOT}/scripts/load-context.sh"
        }
      ]
    }
  ]
}
```

**Special capability:** Persist environment variables using `$CLAUDE_ENV_FILE`:
```bash
echo "export PROJECT_TYPE=nodejs" >> "$CLAUDE_ENV_FILE"
```
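
Instead of hardcoding the value, a hook can derive it from the project. A small sketch; `detect_project_type` and the marker-file mapping are assumptions.

```bash
#!/bin/bash
set -euo pipefail

# Hypothetical helper: guess the project type from marker files (assumed mapping).
detect_project_type() {
  local dir="$1"
  if [ -f "$dir/package.json" ]; then echo "nodejs"
  elif [ -f "$dir/Cargo.toml" ]; then echo "rust"
  elif [ -f "$dir/go.mod" ]; then echo "go"
  elif [ -f "$dir/pyproject.toml" ]; then echo "python"
  else echo "unknown"
  fi
}

project_type=$(detect_project_type "${CLAUDE_PROJECT_DIR:-$PWD}")

# Only persist when the env file is provided (SessionStart)
if [ -n "${CLAUDE_ENV_FILE:-}" ]; then
  echo "export PROJECT_TYPE=$project_type" >> "$CLAUDE_ENV_FILE"
fi
```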

See `examples/load-context.sh` for a complete example.

### SessionEnd

Executes when the session ends. Use for cleanup, logging, and state preservation.
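
One possible cleanup hook, assuming the plugin keeps per-session scratch data in a hypothetical `my-plugin-<session_id>` temp directory; `end_session` is also a hypothetical name.

```bash
#!/bin/bash
set -euo pipefail

# Hypothetical helper: delete this session's scratch directory.
end_session() {
  local session_id
  session_id=$(jq -r '.session_id // empty')

  # Refuse empty or unusual IDs before building a path for rm -rf
  if [[ ! "$session_id" =~ ^[A-Za-z0-9_-]+$ ]]; then
    return 0
  fi

  rm -rf "${TMPDIR:-/tmp}/my-plugin-$session_id"  # Hypothetical location
}

# Demo input; in a real hook script the last line is just: end_session
echo '{"session_id": "abc123"}' | end_session
```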

### PreCompact

Executes before context compaction. Use to record critical information that should survive compaction.
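
A simple way to preserve detail is to copy the transcript first. This sketch uses the common `transcript_path` input field; `backup_transcript` and the backup directory are hypothetical.

```bash
#!/bin/bash
set -euo pipefail

# Hypothetical helper: copy the transcript to a timestamped backup.
backup_transcript() {
  local transcript dest
  transcript=$(jq -r '.transcript_path // empty')

  if [ ! -f "$transcript" ]; then
    return 0  # Nothing to back up
  fi

  dest="${CLAUDE_PROJECT_DIR:-.}/.claude/transcript-backups"  # Hypothetical location
  mkdir -p "$dest"
  cp "$transcript" "$dest/$(date +%Y%m%d-%H%M%S)-$(basename "$transcript")"
}

# Demo input; in a real hook script the last line is just: backup_transcript
echo '{"transcript_path": "/path/to/transcript.txt"}' | backup_transcript
```

Transcripts may contain sensitive data, so keep the backup directory out of version control.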

### Notification

Executes when Claude Code sends a notification to the user. Use to log notifications or trigger a reaction.
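
A logging sketch, assuming the notification text arrives in a `message` field; `log_notification` is a hypothetical name.

```bash
#!/bin/bash
set -euo pipefail

# Hypothetical helper: append a timestamped notification to the file in $1.
log_notification() {
  local message
  message=$(jq -r '.message // "(no message)"')  # Assumed field name
  printf '%s %s\n' "$(date -u +%Y-%m-%dT%H:%M:%SZ)" "$message" >> "$1"
}

# Demo with a throwaway log file and sample input
log_file=$(mktemp)
echo '{"message": "Waiting for input"}' | log_notification "$log_file"
cat "$log_file"
```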

## Hook Output Format

### Standard Output (All Hooks)

```json
{
  "continue": true,
  "suppressOutput": false,
  "systemMessage": "Message for Claude"
}
```

- `continue`: If false, halt processing (default true)
- `suppressOutput`: Hide output from transcript (default false)
- `systemMessage`: Message shown to Claude
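
Building this object by string concatenation breaks as soon as the message contains quotes. One option, sketched here with the hypothetical helper `emit_message`, is to let `jq` do the escaping.

```bash
#!/bin/bash
set -euo pipefail

# Hypothetical helper: print standard hook output with a safely escaped message.
emit_message() {
  jq -nc --arg msg "$1" '{continue: true, suppressOutput: false, systemMessage: $msg}'
}

emit_message 'Path "a b" rejected'
# {"continue":true,"suppressOutput":false,"systemMessage":"Path \"a b\" rejected"}
```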

### Exit Codes

- `0` - Success (stdout shown in transcript)
- `2` - Blocking error (stderr fed back to Claude)
- Other - Non-blocking error
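
The three outcomes can be sketched in one function. `check_command` and its `rm -rf` rule are hypothetical and far from a complete safety check.

```bash
#!/bin/bash
set -euo pipefail

# Hypothetical helper: map a command string to a hook exit code.
check_command() {
  local cmd="${1:-}"

  if [ -z "$cmd" ]; then
    echo "No command to check" >&2
    return 1  # Non-blocking error
  fi

  if [[ "$cmd" == *"rm -rf"* ]]; then
    echo "Refusing recursive delete" >&2
    return 2  # Blocking error
  fi

  echo "Command accepted"  # Success
}

check_command "ls -la"
```

Only `2` blocks, so a validator that crashes with another nonzero code does not stop the operation.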

## Hook Input Format

All hooks receive JSON via stdin with common fields:

```json
{
  "session_id": "abc123",
  "transcript_path": "/path/to/transcript.txt",
  "cwd": "/current/working/dir",
  "permission_mode": "ask|allow",
  "hook_event_name": "PreToolUse"
}
```

**Event-specific fields:**

- **PreToolUse/PostToolUse:** `tool_name`, `tool_input`, `tool_result`
- **UserPromptSubmit:** `user_prompt`
- **Stop/SubagentStop:** `reason`

Access fields in prompts using `$TOOL_INPUT`, `$TOOL_RESULT`, `$USER_PROMPT`, etc.
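
Command hooks read the same fields from stdin, which can be consumed only once. The sketch below captures it in a variable and branches on the event; `describe_event` is a hypothetical name.

```bash
#!/bin/bash
set -euo pipefail

# Hypothetical helper: print a one-line summary of the incoming event.
describe_event() {
  local input event
  input=$(cat)  # Capture stdin once, then query it as often as needed
  event=$(jq -r '.hook_event_name // "unknown"' <<< "$input")

  case "$event" in
    PreToolUse|PostToolUse)
      echo "$event: $(jq -r '.tool_name // "?"' <<< "$input")" ;;
    *)
      echo "$event" ;;
  esac
}

echo '{"hook_event_name": "PreToolUse", "tool_name": "Write"}' | describe_event
# PreToolUse: Write
```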

## Environment Variables

Available in all command hooks:

- `$CLAUDE_PROJECT_DIR` - Project root path
- `$CLAUDE_PLUGIN_ROOT` - Plugin directory (use for portable paths)
- `$CLAUDE_ENV_FILE` - SessionStart only: persist env vars here
- `$CLAUDE_CODE_REMOTE` - Set if running in remote context

**Always use `${CLAUDE_PLUGIN_ROOT}` in hook commands for portability:**

```json
{
  "type": "command",
  "command": "bash ${CLAUDE_PLUGIN_ROOT}/scripts/validate.sh"
}
```
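
Inside a script, a fallback keeps the same paths working when it is run by hand. A sketch assuming the script lives one level below the plugin root (for example in `scripts/`); `resolve_plugin_root` is hypothetical.

```bash
#!/bin/bash
set -euo pipefail

# Hypothetical helper: prefer CLAUDE_PLUGIN_ROOT, else the script's parent directory.
resolve_plugin_root() {
  if [ -n "${CLAUDE_PLUGIN_ROOT:-}" ]; then
    echo "$CLAUDE_PLUGIN_ROOT"
  else
    # Assumption: $1 is <plugin root>/scripts/<name>.sh
    (cd "$(dirname "$1")/.." && pwd)
  fi
}

plugin_root=$(resolve_plugin_root "$0")
echo "$plugin_root"
```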

## Plugin Hook Configuration

In plugins, define hooks in `hooks/hooks.json`, inside the required `hooks` wrapper:

```json
{
  "hooks": {
    "PreToolUse": [
      {
        "matcher": "Write|Edit",
        "hooks": [
          {
            "type": "prompt",
            "prompt": "Validate file write safety"
          }
        ]
      }
    ],
    "Stop": [
      {
        "matcher": "*",
        "hooks": [
          {
            "type": "prompt",
            "prompt": "Verify task completion"
          }
        ]
      }
    ],
    "SessionStart": [
      {
        "matcher": "*",
        "hooks": [
          {
            "type": "command",
            "command": "bash ${CLAUDE_PLUGIN_ROOT}/scripts/load-context.sh",
            "timeout": 10
          }
        ]
      }
    ]
  }
}
```

Plugin hooks merge with the user's hooks and run in parallel.

## Matchers

### Tool Name Matching

**Exact match:**
```json
"matcher": "Write"
```

**Multiple tools:**
```json
"matcher": "Read|Write|Edit"
```

**Wildcard (all tools):**
```json
"matcher": "*"
```

**Regex patterns (here, all MCP delete tools):**
```json
"matcher": "mcp__.*__delete.*"
```

**Note:** Matchers are case-sensitive.

### Common Patterns

```jsonc
// All MCP tools
"matcher": "mcp__.*"

// Specific plugin's MCP tools
"matcher": "mcp__plugin_asana_.*"

// All file operations
"matcher": "Read|Write|Edit"

// Bash commands only
"matcher": "Bash"
```

## Security Best Practices

### Input Validation

Always validate inputs in command hooks:

```bash
#!/bin/bash
set -euo pipefail

input=$(cat)
tool_name=$(echo "$input" | jq -r '.tool_name')

# Validate tool name format
if [[ ! "$tool_name" =~ ^[a-zA-Z0-9_]+$ ]]; then
  echo '{"decision": "deny", "reason": "Invalid tool name"}' >&2
  exit 2
fi
```

### Path Safety

Check for path traversal and sensitive files:

```bash
file_path=$(echo "$input" | jq -r '.tool_input.file_path')

# Deny path traversal
if [[ "$file_path" == *".."* ]]; then
  echo '{"decision": "deny", "reason": "Path traversal detected"}' >&2
  exit 2
fi

# Deny sensitive files
if [[ "$file_path" == *".env"* ]]; then
  echo '{"decision": "deny", "reason": "Sensitive file"}' >&2
  exit 2
fi
```
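
Substring checks also reject harmless names such as `a..b.txt` or `app.environment.ts`. A narrower sketch compares whole path components instead; `is_unsafe_path` is hypothetical and does not resolve symlinks.

```bash
#!/bin/bash
set -euo pipefail

# Hypothetical helper: succeed when the path looks unsafe.
is_unsafe_path() {
  local path="$1"

  # Surrounding slashes let one pattern catch ".." in any position
  case "/$path/" in
    */../*) return 0 ;;
  esac

  # Compare only the final component against .env-style names
  case "${path##*/}" in
    .env|.env.*) return 0 ;;
  esac

  return 1
}

if is_unsafe_path "config/.env.local"; then
  echo "unsafe"
fi
```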

See `examples/validate-write.sh` and `examples/validate-bash.sh` for complete examples.

### Quote All Variables

```bash
# GOOD: Quoted
echo "$file_path"
cd "$CLAUDE_PROJECT_DIR"

# BAD: Unquoted (injection risk)
echo $file_path
cd $CLAUDE_PROJECT_DIR
```
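
The difference shows up as soon as a value contains a space. A short demonstration with a hypothetical `count_args` helper:

```bash
#!/bin/bash
# Hypothetical helper: print how many arguments were received.
count_args() {
  echo "$#"
}

file_path="my notes.txt"
count_args "$file_path"  # 1
count_args $file_path    # 2: split into "my" and "notes.txt"
```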

### Set Appropriate Timeouts

```json
{
  "type": "command",
  "command": "bash script.sh",
  "timeout": 10
}
```

`timeout` is in seconds. **Defaults:** command hooks 60s, prompt hooks 30s.
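
A script can also bound its own slow steps so it reports a clear message before the hook limit is reached. A sketch assuming GNU coreutils `timeout` is available (macOS does not ship it by default); `run_bounded` is hypothetical.

```bash
#!/bin/bash
set -euo pipefail

# Hypothetical helper: run a command with a limit of $1 seconds.
run_bounded() {
  local limit="$1" rc=0
  shift
  timeout "$limit" "$@" || rc=$?

  if [ "$rc" -eq 124 ]; then  # GNU timeout's status for an expired limit
    echo "Check timed out after ${limit}s" >&2
    return 1  # Non-blocking error
  fi
  return "$rc"  # Otherwise pass the command's status through
}

run_bounded 5 echo "finished in time"
```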

## Performance Considerations

### Parallel Execution

All matching hooks run **in parallel**:

```json
{
  "PreToolUse": [
    {
      "matcher": "Write",
      "hooks": [
        {"type": "command", "command": "check1.sh"},  // Parallel
        {"type": "command", "command": "check2.sh"},  // Parallel
        {"type": "prompt", "prompt": "Validate..."}   // Parallel
      ]
    }
  ]
}
```

**Design implications:**
- Hooks don't see each other's output
- Non-deterministic ordering
- Design for independence
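
If parallel hooks must record state, one approach is a separate file per hook, written atomically so readers never see a partial result. `save_result` and the state directory are hypothetical.

```bash
#!/bin/bash
set -euo pipefail

# Hypothetical helper: write value $3 to file $2 in directory $1.
save_result() {
  local dir="$1" name="$2" value="$3" tmp
  mkdir -p "$dir"
  tmp=$(mktemp "$dir/.tmp.XXXXXX")
  printf '%s\n' "$value" > "$tmp"
  mv "$tmp" "$dir/$name"  # Rename within one directory is atomic
}

# Simulate two hooks running at the same time
state_dir=$(mktemp -d)
save_result "$state_dir" check1 pass &
save_result "$state_dir" check2 fail &
wait
```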

### Optimization

1. Use command hooks for quick deterministic checks
2. Use prompt hooks for complex reasoning
3. Cache validation results in temp files
4. Minimize I/O in hot paths
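
Caching can be sketched by keying a stamp file on the checked file's content. `cached_check` and the cache directory are hypothetical, and `bash -n` stands in for an expensive validation.

```bash
#!/bin/bash
set -euo pipefail

CACHE_DIR="${TMPDIR:-/tmp}/my-plugin-cache"  # Hypothetical location

# Hypothetical helper: skip validation when identical content already passed.
cached_check() {
  local file="$1" key
  key=$(cksum < "$file" | awk '{print $1 "-" $2}')  # CRC and byte count

  if [ -f "$CACHE_DIR/$key" ]; then
    echo "cached"
    return 0
  fi

  bash -n "$file" || return 2  # Stand-in validation; failures are not cached
  mkdir -p "$CACHE_DIR"
  touch "$CACHE_DIR/$key"
  echo "checked"
}

sample=$(mktemp)
echo 'echo hello' > "$sample"
cached_check "$sample"
```

`cksum` is not collision-resistant and temp directories may be shared, so this suits speed optimizations rather than security decisions.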

## Temporarily Active Hooks

Create hooks that activate conditionally by checking for a flag file or configuration:

**Pattern: Flag file activation**
```bash
#!/bin/bash
# Only active when flag file exists
FLAG_FILE="$CLAUDE_PROJECT_DIR/.enable-strict-validation"

if [ ! -f "$FLAG_FILE" ]; then
  # Flag not present, skip validation
  exit 0
fi

# Flag present, run validation
input=$(cat)
# ... validation logic ...
```

**Pattern: Configuration-based activation**
```bash
#!/bin/bash
# Check configuration for activation
CONFIG_FILE="$CLAUDE_PROJECT_DIR/.claude/plugin-config.json"

if [ -f "$CONFIG_FILE" ]; then
  enabled=$(jq -r '.strictMode // false' "$CONFIG_FILE")
  if [ "$enabled" != "true" ]; then
    exit 0  # Not enabled, skip
  fi
fi

# Enabled, run hook logic
input=$(cat)
# ... hook logic ...
```

**Use cases:**
- Enable strict validation only when needed
- Temporary debugging hooks
- Project-specific hook behavior
- Feature flags for hooks

**Best practice:** Document the activation mechanism in the plugin README so users know how to enable and disable temporary hooks.

## Hook Lifecycle and Limitations

### Hooks Load at Session Start

**Important:** Hooks are loaded when a Claude Code session starts. Changes to hook configuration require restarting Claude Code.

**Cannot hot-swap hooks:**
- Edits to `hooks/hooks.json` don't affect the current session
- Newly added hook scripts aren't recognized
- Changed hook commands or prompts don't take effect
- To apply changes, exit and run `claude` again

**To test hook changes:**
1. Edit hook configuration or scripts
2. Exit Claude Code session
3. Restart: `claude` or `cc`
4. New hook configuration loads
5. Test hooks with `claude --debug`

### Hook Validation at Startup

Hooks are validated when Claude Code starts:
- Invalid JSON in hooks.json causes loading failure
- Missing scripts cause warnings
- Syntax errors reported in debug mode

Use the `/hooks` command to review the hooks loaded in the current session.
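
Because each fix costs a restart, a quick check beforehand can catch invalid JSON or a missing wrapper. A minimal sketch with a hypothetical `preflight` helper, not a replacement for `scripts/validate-hook-schema.sh`:

```bash
#!/bin/bash
set -euo pipefail

# Hypothetical helper: succeed when $1 parses and has a "hooks" object.
preflight() {
  jq -e '.hooks | type == "object"' "$1" > /dev/null 2>&1
}

if preflight hooks/hooks.json; then
  echo "hooks.json looks loadable"
else
  echo "hooks.json is missing, invalid, or lacks the hooks wrapper"
fi
```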

## Debugging Hooks

### Enable Debug Mode

```bash
claude --debug
```

Look for hook registration, execution logs, input/output JSON, and timing information.

### Test Hook Scripts

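Test command hooks directly. Claude Code does not set `CLAUDE_PLUGIN_ROOT` in your shell, so export it first:

```bash
export CLAUDE_PLUGIN_ROOT="$PWD"  # Run from the plugin root

echo '{"tool_name": "Write", "tool_input": {"file_path": "/test"}}' | \
  bash "${CLAUDE_PLUGIN_ROOT}/scripts/validate.sh"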

echo "Exit code: $?"
```
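
For several cases, the same idea can be wrapped in a tiny harness. In this sketch `expect_exit` is hypothetical and an inline `bash -c` command stands in for a real hook script.

```bash
#!/bin/bash
set -euo pipefail

# Hypothetical helper: feed payload $2 to a command and compare its status with $1.
expect_exit() {
  local want="$1" payload="$2" got=0
  shift 2
  "$@" <<< "$payload" > /dev/null 2>&1 || got=$?
  if [ "$got" -eq "$want" ]; then
    echo "PASS"
  else
    echo "FAIL: expected $want, got $got"
  fi
}

# Stand-in hook: exit 2 when the input mentions .env
hook='grep -q "\.env" && exit 2; exit 0'
expect_exit 2 '{"tool_input": {"file_path": ".env"}}' bash -c "$hook"   # PASS
expect_exit 0 '{"tool_input": {"file_path": "/test"}}' bash -c "$hook"  # PASS
```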

### Validate JSON Output

Ensure hooks output valid JSON:

```bash
output=$(./your-hook.sh < test-input.json)
echo "$output" | jq .
```

## Quick Reference

### Hook Events Summary

| Event | When | Use For |
|-------|------|---------|
| PreToolUse | Before tool | Validation, modification |
| PostToolUse | After tool | Feedback, logging |
| UserPromptSubmit | User input | Context, validation |
| Stop | Agent stopping | Completeness check |
| SubagentStop | Subagent done | Task validation |
| SessionStart | Session begins | Context loading |
| SessionEnd | Session ends | Cleanup, logging |
| PreCompact | Before compact | Preserve context |
| Notification | User notified | Logging, reactions |

### Best Practices

**DO:**
- ✅ Use prompt-based hooks for complex logic
- ✅ Use `${CLAUDE_PLUGIN_ROOT}` for portability
- ✅ Validate all inputs in command hooks
- ✅ Quote all bash variables
- ✅ Set appropriate timeouts
- ✅ Return structured JSON output
- ✅ Test hooks thoroughly

**DON'T:**
- ❌ Use hardcoded paths
- ❌ Trust user input without validation
- ❌ Create long-running hooks
- ❌ Rely on hook execution order
- ❌ Modify global state unpredictably
- ❌ Log sensitive information

## Additional Resources

### Reference Files

For detailed patterns and advanced techniques, consult:

- **`references/patterns.md`** - Common hook patterns (8+ proven patterns)
- **`references/migration.md`** - Migrating from basic to advanced hooks
- **`references/advanced.md`** - Advanced use cases and techniques

### Example Hook Scripts

Working examples in `examples/`:

- **`validate-write.sh`** - File write validation example
- **`validate-bash.sh`** - Bash command validation example
- **`load-context.sh`** - SessionStart context loading example

### Utility Scripts

Development tools in `scripts/`:

- **`validate-hook-schema.sh`** - Validate hooks.json structure and syntax
- **`test-hook.sh`** - Test hooks with sample input before deployment
- **`hook-linter.sh`** - Check hook scripts for common issues and best practices

### External Resources

- **Official Docs**: https://docs.claude.com/en/docs/claude-code/hooks
- **Examples**: See security-guidance plugin in marketplace
- **Testing**: Use `claude --debug` for detailed logs
- **Validation**: Use `jq` to validate hook JSON output

## Implementation Workflow

To implement hooks in a plugin:

1. Identify events to hook into (PreToolUse, Stop, SessionStart, etc.)
2. Decide between prompt-based (flexible) or command (deterministic) hooks
3. Write hook configuration in `hooks/hooks.json`
4. For command hooks, create hook scripts
5. Use `${CLAUDE_PLUGIN_ROOT}` for all file references
6. Validate configuration with `scripts/validate-hook-schema.sh hooks/hooks.json`
7. Test hooks with `scripts/test-hook.sh` before deployment
8. Test in Claude Code with `claude --debug`
9. Document hooks in plugin README

Focus on prompt-based hooks for most use cases. Reserve command hooks for performance-critical or deterministic checks.
