# Advanced Hook Use Cases

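This reference covers hook patterns that go beyond a single validation script: layered validation, shared state, per-project configuration, caching, external integrations, security checks, and testing.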

## Multi-Stage Validation

Combine command and prompt hooks for layered validation:

```json
{
  "PreToolUse": [
    {
      "matcher": "Bash",
      "hooks": [
        {
          "type": "command",
          "command": "bash ${CLAUDE_PLUGIN_ROOT}/scripts/quick-check.sh",
          "timeout": 5
        },
        {
          "type": "prompt",
          "prompt": "Deep analysis of bash command: $TOOL_INPUT",
          "timeout": 15
        }
      ]
    }
  ]
}
```

**Use case:** Fast deterministic checks followed by intelligent analysis

**Example quick-check.sh:**
```bash
#!/bin/bash
input=$(cat)
command=$(echo "$input" | jq -r '.tool_input.command')

# Immediate approval for safe commands
if [[ "$command" =~ ^(ls|pwd|echo|date|whoami)$ ]]; then
  exit 0
fi

# Let prompt hook handle complex cases
exit 0
```

The command hook quickly approves obviously safe commands, while the prompt hook analyzes everything else.

## Conditional Hook Execution

Execute hooks based on environment or context:

```bash
#!/bin/bash
# Only run in CI environment
if [ -z "$CI" ]; then
  echo '{"continue": true}' # Skip in non-CI
  exit 0
fi

# Run validation logic in CI
input=$(cat)
# ... validation code ...
```

**Use cases:**
- Different behavior in CI vs local development
- Project-specific validation
- User-specific rules

**Example: Skip certain checks for trusted users:**
```bash
#!/bin/bash
# Skip detailed checks for admin users
if [ "$USER" = "admin" ]; then
  exit 0
fi

# Full validation for other users
input=$(cat)
# ... validation code ...
```
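
When a hook depends on several conditions, it can help to resolve them in one place so their precedence is explicit. This is a minimal sketch; the function name `validation_level`, the three level names, and the rule that CI outranks the trusted user are assumptions made for illustration.

```bash
#!/bin/bash
# Hypothetical helper: prints the validation level for the current context
validation_level() {
  if [ -n "${CI:-}" ]; then
    echo "full"      # Assumption: CI gets full validation, even for admin
  elif [ "${USER:-}" = "admin" ]; then
    echo "skip"      # Trusted local user
  else
    echo "standard"  # Everyone else
  fi
}

echo "validation level: $(validation_level)"
```

`$USER` is an ordinary environment variable that anyone can override, so treat this kind of check as a convenience rather than an access control.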

## Hook Chaining via State

Share state between hooks using temporary files:

```bash
# Hook 1: Analyze and save state
#!/bin/bash
input=$(cat)
command=$(echo "$input" | jq -r '.tool_input.command')

# Analyze command
risk_level=$(calculate_risk "$command")
echo "$risk_level" > /tmp/hook-state-$$

exit 0
```

```bash
# Hook 2: Use saved state
#!/bin/bash
risk_level=$(cat /tmp/hook-state-$$ 2>/dev/null || echo "unknown")

if [ "$risk_level" = "high" ]; then
  echo "High risk operation detected" >&2
  exit 2
fi
```

**Important:** This only works for sequential hook events (e.g., PreToolUse then PostToolUse), not parallel hooks.
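
If several hooks share state, small helpers keep the file naming consistent. The sketch below assumes each hook passes in a session identifier; the names `STATE_DIR`, `state_path`, `save_state`, and `load_state` are hypothetical.

```bash
#!/bin/bash
# Hypothetical directory shared by all hooks in the plugin
STATE_DIR="${TMPDIR:-/tmp}/hook-state"

# state_path SESSION KEY: strips unsafe characters so the ID cannot escape STATE_DIR
state_path() {
  local safe_id
  safe_id=$(printf '%s' "$1" | tr -cd 'A-Za-z0-9_-')
  printf '%s/%s.%s\n' "$STATE_DIR" "$safe_id" "$2"
}

# save_state SESSION KEY VALUE: writes a temp file, then renames it into place
save_state() {
  local target
  mkdir -p "$STATE_DIR"
  target=$(state_path "$1" "$2")
  printf '%s\n' "$3" > "$target.tmp.$$" && mv "$target.tmp.$$" "$target"
}

# load_state SESSION KEY DEFAULT: prints DEFAULT when nothing was saved
load_state() {
  cat "$(state_path "$1" "$2")" 2>/dev/null || printf '%s\n' "$3"
}

save_state "demo-session" risk high
load_state "demo-session" risk unknown    # prints: high
load_state "other-session" risk unknown   # prints: unknown
```

Renaming within one directory is atomic, so a reader sees either the old value or the new one, never a half-written file.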

## Dynamic Hook Configuration

Modify hook behavior based on project configuration:

```bash
#!/bin/bash
cd "$CLAUDE_PROJECT_DIR" || exit 1

# Read project-specific config
if [ -f ".claude-hooks-config.json" ]; then
  strict_mode=$(jq -r '.strict_mode' .claude-hooks-config.json)

  if [ "$strict_mode" = "true" ]; then
    # Apply strict validation
    : # ... (":" is a no-op; bash rejects a branch that contains only comments)
  else
    # Apply lenient validation
    : # ...
  fi
fi
```

**Example .claude-hooks-config.json:**
```json
{
  "strict_mode": true,
  "allowed_commands": ["ls", "pwd", "grep"],
  "forbidden_paths": ["/etc", "/sys"]
}
```
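
One way to enforce `forbidden_paths` is a prefix match on whole path components. This is a sketch under the assumption that entries are absolute paths without trailing slashes; the function name `is_forbidden` is hypothetical.

```bash
#!/bin/bash
# Hypothetical helper: is_forbidden TARGET PREFIX...
# Succeeds when TARGET equals a prefix or lies beneath it
is_forbidden() {
  local target="$1" prefix
  shift
  for prefix in "$@"; do
    case "$target" in
      "$prefix" | "$prefix"/*) return 0 ;;
    esac
  done
  return 1
}

for p in /etc/passwd /etcetera/notes; do
  if is_forbidden "$p" /etc /sys; then echo "deny $p"; else echo "allow $p"; fi
done
# prints: deny /etc/passwd
#         allow /etcetera/notes
```

In a hook, the prefixes could come from `jq -r '.forbidden_paths[]' .claude-hooks-config.json`. The match is purely textual, so resolve symlinks and `..` segments first if the check must be strict.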

## Context-Aware Prompt Hooks

Use transcript and session context for intelligent decisions:

```json
{
  "Stop": [
    {
      "matcher": "*",
      "hooks": [
        {
          "type": "prompt",
          "prompt": "Review the full transcript at $TRANSCRIPT_PATH. Check: 1) Were tests run after code changes? 2) Did the build succeed? 3) Were all user questions answered? 4) Is there any unfinished work? Return 'approve' only if everything is complete."
        }
      ]
    }
  ]
}
```

The prompt points the LLM at the transcript file so that its decision reflects the whole session, not just the last message.
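
The first check in that prompt (were tests run after code changes?) can also be approximated deterministically in a command hook. This rough sketch reads the transcript as one JSON record per line, where tool calls appear in `message.content` as `tool_use` blocks with `"name":"Write"` or `"name":"Edit"`; the function names and the list of test commands are hypothetical.

```bash
#!/bin/bash
# last_match PATTERN FILE: prints the number of the last matching line, if any
last_match() {
  grep -nE "$1" "$2" | tail -1 | cut -d: -f1
}

# Hypothetical check: succeeds if there were no edits, or a test command
# appears after the last edit (one record per line, in order)
tests_ran_after_edits() {
  local last_edit last_test
  last_edit=$(last_match '"name": ?"(Write|Edit)"' "$1")
  last_test=$(last_match '(npm test|pytest|cargo test)' "$1")
  [ -z "$last_edit" ] || [ "${last_test:-0}" -gt "$last_edit" ]
}

transcript=$(mktemp)
printf '%s\n' '{"message":{"role":"assistant","content":[{"type":"tool_use","name":"Bash","input":{"command":"npm test"}}]}}' '{"message":{"role":"assistant","content":[{"type":"tool_use","name":"Edit","input":{}}]}}' > "$transcript"
if tests_ran_after_edits "$transcript"; then echo "ok"; else echo "stale tests"; fi
# prints: stale tests
rm -f "$transcript"
```

A text match cannot tell whether the tests passed or were merely mentioned, which is where the prompt hook adds value.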

## Performance Optimization

### Caching Validation Results

```bash
#!/bin/bash
input=$(cat)
file_path=$(echo "$input" | jq -r '.tool_input.file_path')
cache_key=$(echo -n "$file_path" | md5sum | cut -d' ' -f1)
cache_file="/tmp/hook-cache-$cache_key"

# Check cache
if [ -f "$cache_file" ]; then
  cache_age=$(($(date +%s) - $(stat -f%m "$cache_file" 2>/dev/null || stat -c%Y "$cache_file")))
  if [ "$cache_age" -lt 300 ]; then  # 5 minute cache
    cat "$cache_file"
    exit 0
  fi
fi

# Perform validation
result='{"decision": "approve"}'

# Cache result
echo "$result" > "$cache_file"
echo "$result"
```

### Parallel Execution Optimization

Since hooks run in parallel, design them to be independent:

```json
{
  "PreToolUse": [
    {
      "matcher": "Write",
      "hooks": [
        {
          "type": "command",
          "command": "bash check-size.sh",
          "timeout": 2
        },
        {
          "type": "command",
          "command": "bash check-path.sh",
          "timeout": 2
        },
        {
          "type": "prompt",
          "prompt": "Check content safety",
          "timeout": 10
        }
      ]
    }
  ]
}
```

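All three hooks run simultaneously and share no state, so total latency is set by the slowest hook (at most 10 seconds here) rather than the sum of all three (up to 14 seconds).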
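
Independence means each check reads only its own input and writes nothing another check needs. The following sketch shows what the core of `check-size.sh` and `check-path.sh` might look like; the function names, the `MAX_BYTES` limit, and the `..` rule are assumptions, not the contents of those scripts.

```bash
#!/bin/bash
MAX_BYTES=100000  # Hypothetical size limit

# Hypothetical core of check-size.sh: depends only on the content
check_size() {
  local bytes
  bytes=$(printf '%s' "$1" | wc -c | tr -d ' ')
  if [ "$bytes" -gt "$MAX_BYTES" ]; then
    echo "Content too large: $bytes bytes" >&2
    return 2
  fi
}

# Hypothetical core of check-path.sh: depends only on the path
check_path() {
  case "/$1/" in
    */../*) echo "Path traversal in: $1" >&2; return 2 ;;
  esac
}

check_size "hello" && check_path "src/app.js" && echo "both checks passed"
# prints: both checks passed
```

Each script would extract its argument from the hook input with `jq` and exit with the function's return code.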

## Cross-Event Workflows

Coordinate hooks across different events:

**SessionStart - Set up tracking:**
```bash
#!/bin/bash
# Initialize session tracking
echo "0" > /tmp/test-count-$$
echo "0" > /tmp/build-count-$$
```

**PostToolUse - Track events:**
```bash
#!/bin/bash
input=$(cat)
tool_name=$(echo "$input" | jq -r '.tool_name')

if [ "$tool_name" = "Bash" ]; then
  command=$(echo "$input" | jq -r '.tool_result')
  if [[ "$command" == *"test"* ]]; then
    count=$(cat /tmp/test-count-$$ 2>/dev/null || echo "0")
    echo $((count + 1)) > /tmp/test-count-$$
  fi
fi
```

**Stop - Verify based on tracking:**
```bash
#!/bin/bash
test_count=$(cat /tmp/test-count-$$ 2>/dev/null || echo "0")

if [ "$test_count" -eq 0 ]; then
  echo '{"decision": "block", "reason": "No tests were run"}' >&2
  exit 2
fi
```
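
A Stop hook that blocks whenever the count is zero can block repeatedly if the project has no tests to run. A minimal guard, assuming the Stop input carries a boolean `stop_hook_active` that is true when the session is already continuing because of a Stop hook (check the hooks reference for your version); the function name `stop_decision` is hypothetical.

```bash
#!/bin/bash
# Hypothetical helper: stop_decision TEST_COUNT STOP_HOOK_ACTIVE
stop_decision() {
  local test_count="$1" stop_hook_active="$2"
  if [ "$stop_hook_active" = "true" ]; then
    echo "allow"   # Assumption: already blocked once, so avoid a loop
  elif [ "$test_count" -eq 0 ]; then
    echo "block"   # First stop attempt with no tests recorded
  else
    echo "allow"
  fi
}

stop_decision 0 false   # prints: block
stop_decision 0 true    # prints: allow
```

The second argument could be read with `jq -r '.stop_hook_active'`, and the hook would exit with code 2 only on `block`.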

## Integration with External Systems

### Slack Notifications

```bash
#!/bin/bash
input=$(cat)
tool_name=$(echo "$input" | jq -r '.tool_name')
decision="blocked"

# Send notification to Slack
curl -X POST "$SLACK_WEBHOOK" \
  -H 'Content-Type: application/json' \
  -d "{\"text\": \"Hook ${decision} ${tool_name} operation\"}" \
  2>/dev/null

echo '{"decision": "deny"}' >&2
exit 2
```

### Database Logging

```bash
#!/bin/bash
input=$(cat)

# Log to database
psql "$DATABASE_URL" -c "INSERT INTO hook_logs (event, data) VALUES ('PreToolUse', '$input')" \
  2>/dev/null

exit 0
```

### Metrics Collection

```bash
#!/bin/bash
input=$(cat)
tool_name=$(echo "$input" | jq -r '.tool_name')

# Send metrics to monitoring system
echo "hook.pretooluse.${tool_name}:1|c" | nc -u -w1 statsd.local 8125

exit 0
```

## Security Patterns

### Rate Limiting

```bash
#!/bin/bash
input=$(cat)
command=$(echo "$input" | jq -r '.tool_input.command')

# Track command frequency
rate_file="/tmp/hook-rate-$$"
current_minute=$(date +%Y%m%d%H%M)

if [ -f "$rate_file" ]; then
  last_minute=$(head -1 "$rate_file")
  count=$(tail -1 "$rate_file")

  if [ "$current_minute" = "$last_minute" ]; then
    if [ "$count" -gt 10 ]; then
      echo '{"decision": "deny", "reason": "Rate limit exceeded"}' >&2
      exit 2
    fi
    count=$((count + 1))
  else
    count=1
  fi
else
  count=1
fi

echo "$current_minute" > "$rate_file"
echo "$count" >> "$rate_file"

exit 0
```
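
Reading and then rewriting a counter file is not atomic, so two overlapping hook invocations could lose an update. One portable mitigation is a `mkdir` lock, since `mkdir` fails if the directory already exists. This is a sketch; the name `increment_counter` and the retry limit are assumptions.

```bash
#!/bin/bash
# Hypothetical helper: adds 1 to the number in FILE while holding a mkdir lock
increment_counter() {
  local file="$1" lock="$1.lock" tries=0 count
  until mkdir "$lock" 2>/dev/null; do
    tries=$((tries + 1))
    if [ "$tries" -ge 500 ]; then return 1; fi  # Assumed limit: give up after about 5 seconds
    sleep 0.01
  done
  count=$(cat "$file" 2>/dev/null || echo 0)
  echo $((count + 1)) > "$file"
  rmdir "$lock"
}

dir=$(mktemp -d)
for i in 1 2 3 4 5 6 7 8 9 10; do
  increment_counter "$dir/count" &
done
wait
cat "$dir/count"   # prints: 10
rm -rf "$dir"
```

A hook killed while holding the lock leaves the directory behind, so production code would also need to clear stale locks.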

### Audit Logging

```bash
#!/bin/bash
input=$(cat)
tool_name=$(echo "$input" | jq -r '.tool_name')
timestamp=$(date -Iseconds)

# Append to audit log
echo "$timestamp | $USER | $tool_name | $input" >> ~/.claude/audit.log

exit 0
```

### Secret Detection

```bash
#!/bin/bash
input=$(cat)
content=$(echo "$input" | jq -r '.tool_input.content')

# Check for common secret patterns
if echo "$content" | grep -qE "(api[_-]?key|password|secret|token).{0,20}['\"]?[A-Za-z0-9]{20,}"; then
  echo '{"decision": "deny", "reason": "Potential secret detected in content"}' >&2
  exit 2
fi

exit 0
```
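
The pattern is a heuristic: a keyword followed closely by 20 or more alphanumeric characters. This sketch runs it case-insensitively against made-up strings to show where it works and where it does not; the `scan` helper and all sample values are hypothetical.

```bash
#!/bin/bash
SECRET_PATTERN="(api[_-]?key|password|secret|token).{0,20}['\"]?[A-Za-z0-9]{20,}"

# Hypothetical helper: prints "flagged" or "clean" for one string
scan() {
  if printf '%s\n' "$1" | grep -qiE "$SECRET_PATTERN"; then
    echo "flagged"
  else
    echo "clean"
  fi
}

scan 'API_KEY="abcdefghij0123456789"'              # flagged (intended hit)
scan 'password = short'                            # clean   (value too short)
scan 'token: see getAuthenticationTokenFromStore'  # flagged (false positive)
scan 'secret=abc-def-ghi-jkl-mno-pqr-stu'          # clean   (miss: dashes break the run)
```

Keeping a list of samples like this next to the hook makes it easier to tune the pattern without regressions.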

## Testing Advanced Hooks

### Unit Testing Hook Scripts

```bash
#!/bin/bash
# test-hook.sh

# Test 1: Approve safe command
result=$(echo '{"tool_input": {"command": "ls"}}' | bash validate-bash.sh)
if [ $? -eq 0 ]; then
  echo "✓ Test 1 passed"
else
  echo "✗ Test 1 failed"
fi

# Test 2: Block dangerous command
result=$(echo '{"tool_input": {"command": "rm -rf /"}}' | bash validate-bash.sh)
if [ $? -eq 2 ]; then
  echo "✓ Test 2 passed"
else
  echo "✗ Test 2 failed"
fi
```
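
As the number of cases grows, a helper removes the repetition and lets the script report failure through its own exit status, which CI needs. This is a minimal sketch; `assert_exit` is hypothetical, and `stub_hook` is a stand-in for `bash validate-bash.sh` so the example runs on its own.

```bash
#!/bin/bash
failures=0

# Hypothetical helper: assert_exit NAME EXPECTED_CODE PAYLOAD COMMAND...
assert_exit() {
  local name="$1" expected="$2" payload="$3" actual=0
  shift 3
  printf '%s' "$payload" | "$@" >/dev/null 2>&1 || actual=$?
  if [ "$actual" -eq "$expected" ]; then
    echo "✓ $name"
  else
    echo "✗ $name (expected $expected, got $actual)"
    failures=$((failures + 1))
  fi
}

# Stand-in hook: returns 2 when stdin contains "rm -rf"
stub_hook() {
  if grep -q 'rm -rf'; then return 2; fi
}

assert_exit "approve safe command" 0 '{"tool_input": {"command": "ls"}}' stub_hook
assert_exit "block dangerous command" 2 '{"tool_input": {"command": "rm -rf /"}}' stub_hook

# Non-zero status when any case failed
[ "$failures" -eq 0 ]
```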

### Integration Testing

Create test scenarios that exercise the full hook workflow:

```bash
#!/bin/bash
# integration-test.sh

# Set up test environment
export CLAUDE_PROJECT_DIR="/tmp/test-project"
export CLAUDE_PLUGIN_ROOT="$(pwd)"
mkdir -p "$CLAUDE_PROJECT_DIR"

# Test SessionStart hook (remove any stale marker so a previous run cannot pass the test)
rm -f /tmp/session-initialized
echo '{}' | bash hooks/session-start.sh
if [ -f "/tmp/session-initialized" ]; then
  echo "✓ SessionStart hook works"
else
  echo "✗ SessionStart hook failed"
fi

# Clean up
rm -rf "$CLAUDE_PROJECT_DIR"
```

## Best Practices for Advanced Hooks

1. **Keep hooks independent**: Don't rely on execution order
2. **Use timeouts**: Set appropriate limits for each hook type
3. **Handle errors gracefully**: Provide clear error messages
4. **Document complexity**: Explain advanced patterns in README
5. **Test thoroughly**: Cover edge cases and failure modes
6. **Monitor performance**: Track hook execution time
7. **Version configuration**: Use version control for hook configs
8. **Provide escape hatches**: Allow users to bypass hooks when needed
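
An escape hatch can be as small as an environment variable checked at the top of each script. In this sketch the variable `HOOKS_SKIP`, the `all` keyword, and the function name are assumptions, not built-in settings, and the variable must be visible in the hook's environment.

```bash
#!/bin/bash
# Hypothetical convention: HOOKS_SKIP is a comma-separated list of hook names, or "all"
hook_bypassed() {
  case ",${HOOKS_SKIP:-}," in
    *,all,* | *,"$1",*) return 0 ;;
    *) return 1 ;;
  esac
}

HOOKS_SKIP="lint,size"
for name in lint secrets; do
  if hook_bypassed "$name"; then echo "$name: skipped"; else echo "$name: active"; fi
done
# prints: lint: skipped
#         secrets: active
```

A hook would run `exit 0` when `hook_bypassed` succeeds. Security-critical hooks may be better off ignoring the bypass, or at least logging each use.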

## Common Pitfalls

### ❌ Assuming Hook Order

```bash
# BAD: Assumes hooks run in specific order
# Hook 1 saves state, Hook 2 reads it
# This can fail because hooks run in parallel!
```

### ❌ Long-Running Hooks

```bash
# BAD: Hook takes 2 minutes to run
sleep 120
# This will timeout and block the workflow
```
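
If the slow work does not affect the hook's decision, one option is to detach it and return immediately. A hook can leave a background process running while the session continues; redirect that process's stdout and stderr. The name `run_detached` is hypothetical.

```bash
#!/bin/bash
# Hypothetical helper: run_detached LOG_FILE COMMAND...
# Redirects all three streams so the job does not hold the hook's pipes open
run_detached() {
  local log="$1"
  shift
  nohup "$@" > "$log" 2>&1 < /dev/null &
}

log_file="/tmp/hook-background-job.log"
run_detached "$log_file" sh -c 'sleep 1; echo finished'
echo "hook returned"   # prints before the background job completes
```

A later hook event can read the log file to pick up the result.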

### ❌ Unhandled Errors

```bash
# BAD: Script crashes on unexpected input
file_path=$(echo "$input" | jq -r '.tool_input.file_path')
cat "$file_path"  # Fails if file doesn't exist
```

### ✅ Proper Error Handling

```bash
# GOOD: Handles errors gracefully
file_path=$(echo "$input" | jq -r '.tool_input.file_path')
if [ ! -f "$file_path" ]; then
  echo '{"continue": true, "systemMessage": "File not found, skipping check"}' >&2
  exit 0
fi
```

## Conclusion

Advanced hook patterns enable sophisticated automation while maintaining reliability and performance. Use these techniques when basic hooks are insufficient, but always prioritize simplicity and maintainability.
