# Migrating from Basic to Advanced Hooks

This guide shows how to migrate from basic command hooks to advanced prompt-based hooks for better maintainability and flexibility.

## Why Migrate?

Prompt-based hooks offer several advantages:

- **Natural language reasoning**: The LLM evaluates context and intent, not just literal strings
- **Better edge case handling**: Criteria can apply to inputs you did not list explicitly
- **No bash scripting required**: The criteria live in the prompt, so there is no script to maintain
- **More flexible validation**: Multi-part rules can be expressed without writing code

## Migration Example: Bash Command Validation

### Before (Basic Command Hook)

**Configuration:**
```json
{
  "PreToolUse": [
    {
      "matcher": "Bash",
      "hooks": [
        {
          "type": "command",
          "command": "bash validate-bash.sh"
        }
      ]
    }
  ]
}
```

**Script (validate-bash.sh):**
```bash
#!/bin/bash
input=$(cat)
command=$(echo "$input" | jq -r '.tool_input.command')

# Hard-coded validation logic
if [[ "$command" == *"rm -rf"* ]]; then
  echo "Dangerous command detected" >&2
  exit 2
fi
```

**Problems:**
- Only matches the literal substring `rm -rf`
- Doesn't catch variations like `rm -fr` or `rm -r -f`
- Misses other dangerous commands (`dd`, `mkfs`, etc.)
- No context awareness
- Requires bash scripting knowledge
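
A minimal sketch that makes these gaps visible: `old_check` is a hypothetical helper wrapping the same substring test as `validate-bash.sh`, and the sample commands are illustrative strings that are never executed.

```bash
#!/bin/bash
# Hypothetical helper: same substring test as validate-bash.sh
old_check() {
  if [[ "$1" == *"rm -rf"* ]]; then
    echo "blocked"
  else
    echo "allowed"
  fi
}

# Illustrative samples, compared as strings only (never executed)
for cmd in "rm -rf build" "rm -fr build" "rm -r -f build" "mkfs /dev/sdb1" "echo 'never run rm -rf'"; do
  printf '%s: %s\n' "$(old_check "$cmd")" "$cmd"
done
```

The reordered flags and `mkfs` are allowed, while the harmless `echo` is blocked, so the check produces both false negatives and false positives.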

### After (Advanced Prompt Hook)

**Configuration:**
```json
{
  "PreToolUse": [
    {
      "matcher": "Bash",
      "hooks": [
        {
          "type": "prompt",
          "prompt": "Command: $TOOL_INPUT.command. Analyze for: 1) Destructive operations (rm -rf, dd, mkfs, etc) 2) Privilege escalation (sudo) 3) Network operations without user consent. Return 'approve' or 'deny' with explanation.",
          "timeout": 15
        }
      ]
    }
  ]
}
```

**Benefits:**
- Can catch variations such as `rm -fr` without listing each one
- Evaluates intent, not just literal strings
- No script file needed
- Easy to extend with new criteria
- Context-aware decisions
- Denials include a natural language explanation

## Migration Example: File Write Validation

### Before (Basic Command Hook)

**Configuration:**
```json
{
  "PreToolUse": [
    {
      "matcher": "Write",
      "hooks": [
        {
          "type": "command",
          "command": "bash validate-write.sh"
        }
      ]
    }
  ]
}
```

**Script (validate-write.sh):**
```bash
#!/bin/bash
input=$(cat)
file_path=$(echo "$input" | jq -r '.tool_input.file_path')

# Check for path traversal
if [[ "$file_path" == *".."* ]]; then
  echo '{"decision": "deny", "reason": "Path traversal detected"}' >&2
  exit 2
fi

# Check for system paths
if [[ "$file_path" == "/etc/"* ]] || [[ "$file_path" == "/sys/"* ]]; then
  echo '{"decision": "deny", "reason": "System file"}' >&2
  exit 2
fi
```

**Problems:**
- Hard-coded path patterns
- Doesn't resolve symlinks
- Misses edge cases (e.g., `/etc` vs `/etc/`)
- No consideration of file content
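
A short sketch of how these patterns behave on edge cases. `old_path_check` is a hypothetical helper that combines the tests from `validate-write.sh`; the sample paths are illustrative, and `config` is assumed to be a symlink to `/etc`.

```bash
#!/bin/bash
# Hypothetical helper: same string tests as validate-write.sh
old_path_check() {
  if [[ "$1" == *".."* || "$1" == "/etc/"* || "$1" == "/sys/"* ]]; then
    echo "blocked"
  else
    echo "allowed"
  fi
}

# Assumption: ./config is a symlink to /etc (the string test cannot tell)
for path in "/etc/hosts" "/etc" "//etc/hosts" "./config/hosts" "notes..txt"; do
  printf '%s: %s\n' "$(old_path_check "$path")" "$path"
done
```

Only `/etc/hosts` and the harmless `notes..txt` are blocked; the other three paths lead to `/etc` but pass.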

### After (Advanced Prompt Hook)

**Configuration:**
```json
{
  "PreToolUse": [
    {
      "matcher": "Write|Edit",
      "hooks": [
        {
          "type": "prompt",
          "prompt": "File path: $TOOL_INPUT.file_path. Content preview: $TOOL_INPUT.content (first 200 chars). Verify: 1) Not system directories (/etc, /sys, /usr) 2) Not credentials (.env, tokens, secrets) 3) No path traversal 4) Content doesn't expose secrets. Return 'approve' or 'deny'."
        }
      ]
    }
  ]
}
```

**Benefits:**
- Context-aware (considers content too)
- Handles symlinks and edge cases
- Natural understanding of "system directories"
- Can detect secrets in content
- Easy to extend criteria
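
Where a link's real target matters, a small command hook can resolve it on disk. This is a sketch, assuming `readlink -f` is available; `check_write_path` is a hypothetical name, and the `/private/etc` entry is added because `/etc` resolves there on macOS.

```bash
#!/bin/bash
# Hypothetical helper: returns 2 (block) if the path resolves into a system directory
check_write_path() {
  local p="$1" resolved

  # Reject ".." only when it is a whole path component
  case "/$p/" in
    */../*) echo "Path traversal detected" >&2; return 2 ;;
  esac

  # The target may not exist yet: walk up to the nearest existing entry or symlink
  while [ ! -e "$p" ] && [ ! -L "$p" ]; do
    p=$(dirname -- "$p")
  done

  # Assumption: readlink -f is available; block if resolution fails
  if ! resolved=$(readlink -f -- "$p"); then
    echo "Cannot resolve path: $1" >&2
    return 2
  fi

  # The trailing slash lets /etc itself match /etc/*
  case "$resolved/" in
    /etc/*|/sys/*|/usr/*|/private/etc/*)
      echo "System path: $resolved" >&2
      return 2 ;;
  esac
  return 0
}

# As the last line of a hook script, its return code becomes the exit code:
# check_write_path "$(jq -r '.tool_input.file_path')"
```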

## When to Keep Command Hooks

Command hooks still have their place:

### 1. Deterministic Checks

```bash
#!/bin/bash
# Check file size quickly
file_path=$(echo "$input" | jq -r '.tool_input.file_path')
size=$(stat -f%z "$file_path" 2>/dev/null || stat -c%s "$file_path" 2>/dev/null)

if [ "$size" -gt 10000000 ]; then
  echo '{"decision": "deny", "reason": "File too large"}' >&2
  exit 2
fi
```

**Use command hooks when:** Validation is purely mathematical or deterministic.
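
A `PreToolUse` hook runs before the write happens, so the size on disk is the old size. One way to limit the incoming content instead, as a sketch: `check_content_size` is a hypothetical helper, and the example assumes the payload exposes the new text as `.tool_input.content`.

```bash
#!/bin/bash
# Hypothetical helper: counts bytes on stdin, returns 2 (block) above the limit
check_content_size() {
  local limit="${1:-10000000}" bytes
  # Arithmetic expansion strips the padding some wc versions print
  bytes=$(( $(wc -c) ))
  if [ "$bytes" -gt "$limit" ]; then
    echo "Content too large: $bytes bytes" >&2
    return 2
  fi
  return 0
}

# Assumption: the payload has .tool_input.content. As the last line of a hook
# script, the pipeline's exit status is the helper's return code:
# jq -j '.tool_input.content // ""' | check_content_size
```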

### 2. External Tool Integration

```bash
#!/bin/bash
# Run security scanner
file_path=$(echo "$input" | jq -r '.tool_input.file_path')
scan_result=$(security-scanner "$file_path")

if [ "$?" -ne 0 ]; then
  echo "Security scan failed: $scan_result" >&2
  exit 2
fi
```

**Use command hooks when:** Integrating with external tools that provide yes/no answers.
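
It can help to report a missing tool separately from a failed scan, so the denial message says which one happened. A minimal sketch, assuming the scanner takes a file path and exits non-zero on findings; `run_scanner` is a hypothetical helper.

```bash
#!/bin/bash
# Hypothetical helper: returns 2 (block) if the scanner is missing or reports a failure
run_scanner() {
  local scanner="$1" file_path="$2" output

  if ! command -v "$scanner" >/dev/null 2>&1; then
    echo "Scanner not found: $scanner" >&2
    return 2
  fi

  # Assumption: non-zero exit status means the scan failed
  if ! output=$("$scanner" "$file_path" 2>&1); then
    echo "Security scan failed: $output" >&2
    return 2
  fi
  return 0
}

# As the last line of a hook script:
# run_scanner security-scanner "$(jq -r '.tool_input.file_path')"
```

This version blocks when the scanner is missing; return 0 from that branch if the scan is optional for your plugin.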

### 3. Very Fast Checks (< 50ms)

```bash
#!/bin/bash
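# Quick regex check
input=$(cat)
command=$(echo "$input" | jq -r '.tool_input.command')

# Matches only the bare commands (no arguments, pipes, or chaining)
if [[ "$command" =~ ^(ls|pwd|echo)$ ]]; then
  exit 0  # Safe commands: skip any remaining checks
fi

# Slower checks for all other commands go here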
```

**Use command hooks when:** Performance is critical and logic is simple.
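
The regex above accepts only bare commands, so `ls -la` does not match. A sketch that also accepts simple arguments while rejecting chaining, redirection, and substitution; `is_fast_safe` and the allowed character set are assumptions to adjust for your plugin.

```bash
#!/bin/bash
# Hypothetical helper: succeeds for ls/pwd/echo followed by plain arguments only
is_fast_safe() {
  # Assumption: arguments use only letters, digits, and _ . / -
  # so characters such as ; | & > $ and backticks never match
  local pattern='^(ls|pwd|echo)([[:blank:]]+[[:alnum:]_./-]+)*$'
  [[ "$1" =~ $pattern ]]
}

# Illustrative samples, compared as strings only (never executed)
for cmd in "ls -la src" "echo hi > out.txt" "ls; rm -r build" "lsblk"; do
  if is_fast_safe "$cmd"; then
    echo "fast path: $cmd"
  else
    echo "needs review: $cmd"
  fi
done
```

Allowlisting argument characters is easier to reason about than trying to list every shell metacharacter.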

## Hybrid Approach

Combine both hook types under the same matcher:

```json
{
  "PreToolUse": [
    {
      "matcher": "Bash",
      "hooks": [
        {
          "type": "command",
          "command": "bash ${CLAUDE_PLUGIN_ROOT}/scripts/quick-check.sh",
          "timeout": 5
        },
        {
          "type": "prompt",
          "prompt": "Deep analysis of bash command: $TOOL_INPUT",
          "timeout": 15
        }
      ]
    }
  ]
}
```

The command hook does fast deterministic checks, while the prompt hook handles reasoning about intent. Matching hooks run in parallel, so each one must work without seeing the other's result.
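
The configuration references `quick-check.sh` without showing it. One possible sketch: the `quick_check` name and the patterns are assumptions, chosen to block only clear-cut cases and leave ambiguous commands to the prompt hook.

```bash
#!/bin/bash
# Hypothetical quick-check.sh: returns 2 (block) only for clear-cut cases
quick_check() {
  # Assumption: illustrative patterns, not a complete list
  case "$1" in
    "rm -rf /"|"rm -fr /"|mkfs*|*" of=/dev/sd"*)
      echo "Destructive command blocked: $1" >&2
      return 2 ;;
  esac
  return 0  # No objection from this hook
}

# As the last line of the script, its return code becomes the exit code:
# quick_check "$(jq -r '.tool_input.command')"
```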

## Migration Checklist

When migrating hooks:

- [ ] Identify the validation logic in the command hook
- [ ] Convert hard-coded patterns to natural language criteria
- [ ] Test with edge cases the old hook missed
- [ ] Verify that the LLM's decisions match the intended criteria
- [ ] Set an appropriate timeout (usually 15-30s for prompt hooks)
- [ ] Document the new hook in the README
- [ ] Remove or archive old script files
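
Before removing the old script, it can help to record its decisions so you can compare them with the prompt hook's. A minimal sketch: `record_baseline` is a hypothetical helper, and the payload is assumed to need only the `tool_input.command` field that the scripts in this guide read.

```bash
#!/bin/bash
# Hypothetical helper: prints "<exit code><TAB><command>" for each sample
record_baseline() {
  local hook="$1" cmd rc
  shift
  for cmd in "$@"; do
    rc=0
    # Assumption: samples contain no double quotes or backslashes (no JSON escaping here)
    printf '{"tool_input": {"command": "%s"}}' "$cmd" \
      | bash "$hook" >/dev/null 2>&1 || rc=$?
    printf '%s\t%s\n' "$rc" "$cmd"
  done
}

# Example:
# record_baseline scripts/validate-bash.sh "rm -rf build" "rm -fr build" "ls"
```

Rows with exit code 2 are cases the prompt hook should still deny; dangerous commands with exit code 0 are the edge cases it should now catch.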

## Migration Tips

1. **Start with one hook**: Don't migrate everything at once
2. **Test thoroughly**: Verify that the prompt hook catches everything the command hook caught
3. **Look for improvements**: Use the migration as an opportunity to cover cases the old hook missed
4. **Keep scripts for reference**: Archive old scripts in case you need their logic later
5. **Document reasoning**: Explain in the README why the prompt hook is a better fit

## Complete Migration Example

### Original Plugin Structure

```
my-plugin/
├── .claude-plugin/plugin.json
├── hooks/hooks.json
└── scripts/
    ├── validate-bash.sh
    ├── validate-write.sh
    └── check-tests.sh
```

### After Migration

```
my-plugin/
├── .claude-plugin/plugin.json
├── hooks/hooks.json      # Now uses prompt hooks
└── scripts/              # Archive or delete
    └── archive/
        ├── validate-bash.sh
        ├── validate-write.sh
        └── check-tests.sh
```
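
The archive step can be scripted so that files still used by a hook stay in place. This is a sketch, assuming the layout above and that `hooks/hooks.json` is the only file that references the scripts; `archive_unused_scripts` is a hypothetical name.

```bash
#!/bin/bash
# Hypothetical helper: moves scripts not mentioned in hooks.json to scripts/archive/
archive_unused_scripts() {
  local root="$1" script
  local config="$root/hooks/hooks.json"

  # Without the config, every script would look unused
  [ -f "$config" ] || { echo "Missing $config" >&2; return 1; }

  mkdir -p "$root/scripts/archive"
  for script in "$root"/scripts/*.sh; do
    [ -e "$script" ] || continue  # No matching scripts
    # Assumption: hooks.json is the only place scripts are referenced
    if grep -qF -- "$(basename "$script")" "$config"; then
      echo "Still referenced: $script"
    else
      mv "$script" "$root/scripts/archive/"
    fi
  done
}

# Example:
# archive_unused_scripts my-plugin
```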

### Updated hooks.json

```json
{
  "PreToolUse": [
    {
      "matcher": "Bash",
      "hooks": [
        {
          "type": "prompt",
          "prompt": "Validate bash command safety: destructive ops, privilege escalation, network access"
        }
      ]
    },
    {
      "matcher": "Write|Edit",
      "hooks": [
        {
          "type": "prompt",
          "prompt": "Validate file write safety: system paths, credentials, path traversal, content secrets"
        }
      ]
    }
  ],
  "Stop": [
    {
      "matcher": "*",
      "hooks": [
        {
          "type": "prompt",
          "prompt": "Verify tests were run if code was modified"
        }
      ]
    }
  ]
}
```

**Result:** Three scripts are replaced by three prompts in a single file, and new criteria only require editing the prompt text.

## Common Migration Patterns

### Pattern: String Contains → Natural Language

**Before:**
```bash
if [[ "$command" == *"sudo"* ]]; then
  echo "Privilege escalation" >&2
  exit 2
fi
```

**After:**
```
"Check for privilege escalation (sudo, su, etc)"
```
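
A quick sketch of why the substring version falls short; `contains_sudo` is a hypothetical wrapper around the same test, and the samples are illustrative strings.

```bash
#!/bin/bash
# Hypothetical helper: same substring test as the "Before" snippet
contains_sudo() {
  [[ "$1" == *"sudo"* ]]
}

# Illustrative samples, compared as strings only (never executed)
for cmd in "sudo ls" "su -" "doas ls" "cat sudoku.txt"; do
  if contains_sudo "$cmd"; then
    echo "blocked: $cmd"
  else
    echo "allowed: $cmd"
  fi
done
```

`su -` and `doas ls` escalate privileges but pass, while `cat sudoku.txt` is blocked.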

### Pattern: Regex → Intent

**Before:**
```bash
if [[ "$file" =~ \.(env|secret|key|token)$ ]]; then
  echo "Credential file" >&2
  exit 2
fi
```

**After:**
```
"Verify not writing to credential files (.env, secrets, keys, tokens)"
```
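
The regex only looks at the final extension. A small sketch using the same pattern, where `looks_like_credential` is a hypothetical helper and the file names are illustrative:

```bash
#!/bin/bash
# Hypothetical helper: same extension regex as the "Before" snippet
looks_like_credential() {
  [[ "$1" =~ \.(env|secret|key|token)$ ]]
}

# Illustrative file names
for name in ".env" "api.key" ".env.local" "id_rsa" "server.pem"; do
  if looks_like_credential "$name"; then
    echo "blocked: $name"
  else
    echo "allowed: $name"
  fi
done
```

`.env.local`, `id_rsa`, and `server.pem` commonly hold secrets but pass the regex, which makes them useful test cases for the prompt version.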

### Pattern: Multiple Conditions → Criteria List

**Before:**
```bash
if [ condition1 ] || [ condition2 ] || [ condition3 ]; then
  echo "Invalid" >&2
  exit 2
fi
```

**After:**
```
"Check: 1) condition1 2) condition2 3) condition3. Deny if any fail."
```

## Conclusion

Prompt-based hooks replace hard-coded patterns with criteria that are easier to read and extend. Reserve command hooks for deterministic checks, external tool integration, and very fast checks.
