# Common Hook Patterns

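This reference collects proven patterns for implementing Claude Code hooks. Use them as starting points for typical use cases. The hook configuration snippets show only the event map; in a plugin's `hooks/hooks.json`, nest that map under a top-level `hooks` key.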

## Pattern 1: Security Validation

Block dangerous file writes using prompt-based hooks:

```json
{
  "PreToolUse": [
    {
      "matcher": "Write|Edit",
      "hooks": [
        {
          "type": "prompt",
          "prompt": "File path: $TOOL_INPUT.file_path. Verify: 1) Not in /etc or system directories 2) Not .env or credentials 3) Path doesn't contain '..' traversal. Return 'approve' or 'deny'."
        }
      ]
    }
  ]
}
```
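
When the rules are fixed, a command hook can apply the same three checks deterministically. The script below is a minimal sketch: the file name, the helper names, and the lists of system directories and credential file names are illustrative assumptions to adapt to your project.

**Example script (validate-write.sh):**
```bash
#!/bin/bash
# validate-write.sh (hypothetical name): command-hook version of the three checks

# Print a reason and return 0 if the path should be blocked; return 1 otherwise
block_reason() {
  local path="$1"

  # Wrapping in slashes matches '..' only as a whole path segment
  case "/$path/" in
    */../*) echo "path contains '..' traversal"; return 0 ;;
  esac

  # Assumption: illustrative list of system directories, not a complete one
  case "$path" in
    /etc/*|/usr/*|/bin/*|/sbin/*) echo "path is in a system directory"; return 0 ;;
  esac

  # Assumption: illustrative credential names, matched against the base name
  case "${path##*/}" in
    .env|.env.*|*credentials*) echo "file may contain credentials"; return 0 ;;
  esac

  return 1
}

main() {
  local path reason
  path=$(jq -r '.tool_input.file_path // empty')
  if reason=$(block_reason "$path"); then
    echo "Write blocked: $reason ($path)" >&2
    return 2  # exit status 2 blocks the tool call
  fi
}

# Run only when CLAUDE_PROJECT_DIR is set, so the file can be sourced for testing
if [ -n "${CLAUDE_PROJECT_DIR:-}" ]; then
  main
fi
```

The checks operate on the path string alone, so a symlink that points into a protected directory would pass.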

**Use for:** Preventing writes to sensitive files or system directories.

## Pattern 2: Test Enforcement

Ensure tests have run before Claude stops:

```json
{
  "Stop": [
    {
      "matcher": "*",
      "hooks": [
        {
          "type": "prompt",
          "prompt": "Review transcript. If code was modified (Write/Edit tools used), verify tests were executed. If no tests were run, block with reason 'Tests must be run after code changes'."
        }
      ]
    }
  ]
}
```
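
A command hook can approximate this check by comparing where the last edit and the last test command appear in the transcript. This is a rough sketch that assumes the hook input carries `transcript_path` and `stop_hook_active`, that the transcript holds one JSON record per line with `name` and `command` fields, and that the listed test commands fit your project. The script and helper names are hypothetical.

**Example script (require-tests.sh):**
```bash
#!/bin/bash
# require-tests.sh (hypothetical name): block Stop if no test followed the last edit

# Print the line number of the last match of regex $1 in file $2 (empty if none)
last_match() {
  grep -nE "$1" "$2" | tail -n 1 | cut -d: -f1
}

# Return 0 if the transcript has an edit with no test command after it
tests_missing() {
  local edit test_run
  # Assumption: transcript field names and the test command list are illustrative
  edit=$(last_match '"name": ?"(Write|Edit)"' "$1")
  test_run=$(last_match '"command": ?"[^"]*(npm test|pytest|cargo test)' "$1")
  [ -n "$edit" ] && [ "${test_run:-0}" -lt "$edit" ]
}

main() {
  local input transcript
  input=$(cat)
  # Assumption: stop_hook_active is true after a previous block; skip to avoid a loop
  [ "$(echo "$input" | jq -r '.stop_hook_active // false')" = "true" ] && return 0
  transcript=$(echo "$input" | jq -r '.transcript_path')
  if tests_missing "$transcript"; then
    echo "Tests must be run after code changes" >&2
    return 2
  fi
}

# Run only when CLAUDE_PROJECT_DIR is set, so the file can be sourced for testing
if [ -n "${CLAUDE_PROJECT_DIR:-}" ]; then
  main
fi
```

The script detects that a test command was issued, not that it passed.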

**Use for:** Enforcing quality standards and preventing incomplete work.

## Pattern 3: Context Loading

Load project-specific context at session start:

```json
{
  "SessionStart": [
    {
      "matcher": "*",
      "hooks": [
        {
          "type": "command",
          "command": "bash ${CLAUDE_PLUGIN_ROOT}/scripts/load-context.sh"
        }
      ]
    }
  ]
}
```

**Example script (load-context.sh):**
```bash
#!/bin/bash
cd "$CLAUDE_PROJECT_DIR" || exit 1

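# Detect the project type from its manifest file, report it on stdout,
# and persist it for the session by appending an export to CLAUDE_ENV_FILE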
if [ -f "package.json" ]; then
  echo "📦 Node.js project detected"
  echo "export PROJECT_TYPE=nodejs" >> "$CLAUDE_ENV_FILE"
elif [ -f "Cargo.toml" ]; then
  echo "🦀 Rust project detected"
  echo "export PROJECT_TYPE=rust" >> "$CLAUDE_ENV_FILE"
fi
```
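
To try a script like this without starting a session, supply the two environment variables yourself and inspect what it writes. This small harness is a sketch with hypothetical names; it only imitates the variables and does not reproduce how Claude Code launches hooks.

```bash
#!/bin/bash
# try-session-start.sh (hypothetical name): run a SessionStart script locally

# Run script $1 against project directory $2 and print the resulting env file
simulate_session_start() {
  local script="$1" project_dir="$2" env_file
  env_file=$(mktemp)  # assumption: a temp file stands in for the real CLAUDE_ENV_FILE
  CLAUDE_PROJECT_DIR="$project_dir" CLAUDE_ENV_FILE="$env_file" \
    bash "$script" < /dev/null > /dev/null
  cat "$env_file"
  rm -f "$env_file"
}

# Usage: bash try-session-start.sh <script> <project-dir>
if [ "$#" -eq 2 ]; then
  simulate_session_start "$1" "$2"
fi
```

Running it with `load-context.sh` and a directory that contains `package.json` prints `export PROJECT_TYPE=nodejs`.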

**Use for:** Automatically detecting and configuring project-specific settings.

## Pattern 4: Notification Logging

Log all notifications for audit or analysis:

```json
{
  "Notification": [
    {
      "matcher": "*",
      "hooks": [
        {
          "type": "command",
          "command": "bash ${CLAUDE_PLUGIN_ROOT}/scripts/log-notification.sh"
        }
      ]
    }
  ]
}
```
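
One possible shape for the referenced script appends each payload to a log as a single timestamped JSON line. This is a minimal sketch; the log location, the `loggedAt` and `event` keys, and the helper name are assumptions.

**Example script (log-notification.sh):**
```bash
#!/bin/bash

# Read a JSON payload from stdin and append it to log file $1 as one line
log_notification() {
  local log_file="$1" payload
  # Raw newlines in valid JSON are only whitespace, so removing them is safe
  payload=$(tr -d '\n')
  [ -n "$payload" ] || return 0

  mkdir -p "$(dirname "$log_file")"
  # Assumption: "loggedAt" and "event" are illustrative key names
  printf '{"loggedAt":"%s","event":%s}\n' \
    "$(date -u +%Y-%m-%dT%H:%M:%SZ)" "$payload" >> "$log_file"
}

# Run only when CLAUDE_PROJECT_DIR is set; the log path is a hypothetical choice
if [ -n "${CLAUDE_PROJECT_DIR:-}" ]; then
  log_notification "$CLAUDE_PROJECT_DIR/.claude/notifications.jsonl"
fi
```

Storing the payload unmodified keeps the script independent of the notification's field names, and the log can be queried later with `jq`.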

**Use for:** Tracking user notifications or integrating with external logging systems.

## Pattern 5: MCP Tool Monitoring

Validate MCP tool calls before they run. This matcher targets MCP tools whose name starts with `delete` after the server prefix:

```json
{
  "PreToolUse": [
    {
      "matcher": "mcp__.*__delete.*",
      "hooks": [
        {
          "type": "prompt",
          "prompt": "Deletion operation detected. Verify: Is this deletion intentional? Can it be undone? Are there backups? Return 'approve' only if safe."
        }
      ]
    }
  ]
}
```
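
It helps to check which tool names the matcher covers before relying on it. This sketch tests the pattern with `grep -E`; the tool names are hypothetical.

```bash
#!/bin/bash
matcher='mcp__.*__delete.*'

matches() {
  printf '%s\n' "$1" | grep -Eq "$matcher"
}

# Hypothetical tool names in the mcp__<server>__<tool> form
for tool in mcp__notes__delete_page mcp__notes__read_page \
            mcp__db__bulk_delete mcp__files__remove_file; do
  if matches "$tool"; then
    echo "match: $tool"
  else
    echo "skip:  $tool"
  fi
done
```

Only `mcp__notes__delete_page` matches, because the pattern requires two underscores directly before `delete`. A broader pattern such as `mcp__.*__.*(delete|remove).*` also covers the last two names.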

**Use for:** Protecting against destructive MCP operations.

## Pattern 6: Build Verification

Ensure the project has been built after code changes:

```json
{
  "Stop": [
    {
      "matcher": "*",
      "hooks": [
        {
          "type": "prompt",
          "prompt": "Check if code was modified. If Write/Edit tools were used, verify the project was built (npm run build, cargo build, etc). If not built, block and request build."
        }
      ]
    }
  ]
}
```
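
A command hook can swap in a different technique: compare file modification times instead of reading the conversation. The sketch below assumes sources live in `src/`, a successful build rewrites `dist/index.js`, and the hook input carries `stop_hook_active`. The script and helper names are hypothetical.

**Example script (check-build.sh):**
```bash
#!/bin/bash
# check-build.sh (hypothetical name): block Stop when the build output is stale

# Return 0 if artifact $2 is missing or older than any file under directory $1
build_stale() {
  local src="$1" artifact="$2"
  [ -e "$artifact" ] || return 0
  [ -n "$(find "$src" -type f -newer "$artifact" | head -n 1)" ]
}

main() {
  # Assumption: stop_hook_active is true after a previous block; skip to avoid a loop
  [ "$(jq -r '.stop_hook_active // false')" = "true" ] && return 0

  # Assumption: src/ and dist/index.js are illustrative project paths
  local src="$CLAUDE_PROJECT_DIR/src" artifact="$CLAUDE_PROJECT_DIR/dist/index.js"
  [ -d "$src" ] || return 0

  if build_stale "$src" "$artifact"; then
    echo "Build output is missing or older than the sources. Run the build." >&2
    return 2
  fi
}

# Run only when CLAUDE_PROJECT_DIR is set, so the file can be sourced for testing
if [ -n "${CLAUDE_PROJECT_DIR:-}" ]; then
  main
fi
```

If a failed build leaves the artifact untouched, this check also catches builds that ran but did not succeed.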

**Use for:** Catching build errors before Claude stops or the changes are committed.

## Pattern 7: Permission Confirmation

Ask the user before running dangerous operations:

```json
{
  "PreToolUse": [
    {
      "matcher": "Bash",
      "hooks": [
        {
          "type": "prompt",
          "prompt": "Command: $TOOL_INPUT.command. If command contains 'rm', 'delete', 'drop', or other destructive operations, return 'ask' to confirm with user. Otherwise 'approve'."
        }
      ]
    }
  ]
}
```
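
The keyword check can also be written as a command hook, where whole-word matching keeps `rm` from firing on words such as `format`. This sketch assumes PreToolUse accepts a `hookSpecificOutput` object with `permissionDecision` set to `ask` on stdout; confirm the field names against the hooks reference for your version. The script name, helper names, and keyword list are illustrative.

**Example script (confirm-destructive.sh):**
```bash
#!/bin/bash
# confirm-destructive.sh (hypothetical name): request confirmation for risky commands

# Return 0 if the command contains a destructive keyword as a whole word
is_destructive() {
  # Assumption: illustrative keyword list, matched case-insensitively
  printf '%s\n' "$1" | grep -Eiqw 'rm|rmdir|delete|drop'
}

main() {
  local command_text
  command_text=$(jq -r '.tool_input.command // empty')
  if is_destructive "$command_text"; then
    # Assumption: output schema for a PreToolUse "ask" decision
    printf '%s\n' '{"hookSpecificOutput":{"hookEventName":"PreToolUse","permissionDecision":"ask","permissionDecisionReason":"Command looks destructive"}}'
  fi
}

# Run only when CLAUDE_PROJECT_DIR is set, so the file can be sourced for testing
if [ -n "${CLAUDE_PROJECT_DIR:-}" ]; then
  main
fi
```

Keyword matching is a heuristic: it prompts on harmless flags such as `--rm` and misses destructive commands that use other words.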

**Use for:** Requiring user confirmation for potentially destructive commands.

## Pattern 8: Code Quality Checks

Run linters or formatters on file edits:

```json
{
  "PostToolUse": [
    {
      "matcher": "Write|Edit",
      "hooks": [
        {
          "type": "command",
          "command": "bash ${CLAUDE_PLUGIN_ROOT}/scripts/check-quality.sh"
        }
      ]
    }
  ]
}
```

**Example script (check-quality.sh):**
```bash
#!/bin/bash
input=$(cat)
file_path=$(echo "$input" | jq -r '.tool_input.file_path')

# Run linter if applicable
if [[ "$file_path" == *.js ]] || [[ "$file_path" == *.ts ]]; then
  npx eslint "$file_path" 2>&1 || true
fi
```
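
Because the script reads its input from stdin, you can exercise it locally with a hand-built payload and see which exit status it returns. This harness is a sketch with hypothetical names; the payload is a reduced imitation of the real hook input and assumes the path needs no JSON escaping.

```bash
#!/bin/bash
# try-post-tool-hook.sh (hypothetical name): feed a sample payload to a hook script

# Run script $1 with a payload for file $2, then report its exit status
run_post_tool_hook() {
  local script="$1" file_path="$2" payload rc=0
  # Assumption: reduced payload; file_path has no quotes or backslashes to escape
  payload=$(printf '{"tool_name":"Write","tool_input":{"file_path":"%s"}}' "$file_path")
  bash "$script" <<< "$payload" || rc=$?
  echo "exit status: $rc"
}

# Usage: bash try-post-tool-hook.sh <script> <file>
if [ "$#" -eq 2 ]; then
  run_post_tool_hook "$1" "$2"
fi
```

Try it with one clean file, one file with lint errors, and one file type the script should ignore.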

**Use for:** Checking code quality automatically after each file edit.

## Pattern Combinations

Combine multiple patterns for comprehensive protection:

```json
{
  "PreToolUse": [
    {
      "matcher": "Write|Edit",
      "hooks": [
        {
          "type": "prompt",
          "prompt": "Validate file write safety"
        }
      ]
    },
    {
      "matcher": "Bash",
      "hooks": [
        {
          "type": "prompt",
          "prompt": "Validate bash command safety"
        }
      ]
    }
  ],
  "Stop": [
    {
      "matcher": "*",
      "hooks": [
        {
          "type": "prompt",
          "prompt": "Verify tests run and build succeeded"
        }
      ]
    }
  ],
  "SessionStart": [
    {
      "matcher": "*",
      "hooks": [
        {
          "type": "command",
          "command": "bash ${CLAUDE_PLUGIN_ROOT}/scripts/load-context.sh"
        }
      ]
    }
  ]
}
```
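
As a combined configuration grows, it is easy to reference a script that was never added. This sketch lists the missing ones. It assumes the configuration is stored at `hooks/hooks.json` under the plugin root and that script paths contain no spaces; the script and helper names are hypothetical.

```bash
#!/bin/bash
# check-hook-scripts.sh (hypothetical name): report referenced scripts that do not exist

# Print one line per ${CLAUDE_PLUGIN_ROOT}/... path missing under plugin root $1
missing_scripts() {
  local root="$1"
  # Assumption: config lives at hooks/hooks.json and paths contain no spaces
  grep -o 'CLAUDE_PLUGIN_ROOT}/[^" \\]*' "$root/hooks/hooks.json" |
    cut -d/ -f2- |
    sort -u |
    while read -r rel; do
      [ -f "$root/$rel" ] || echo "missing: $rel"
    done
}

# Usage: bash check-hook-scripts.sh <plugin-root>
if [ "$#" -eq 1 ]; then
  missing_scripts "$1"
fi
```

Empty output means every referenced script was found.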

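The combined configuration covers three stages of a session: SessionStart loads project context, PreToolUse screens file writes and shell commands, and Stop verifies tests and the build.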

## Pattern 9: Temporarily Active Hooks

Create hooks that do their work only when explicitly enabled by a flag file:

```bash
#!/bin/bash
# Hook only active when flag file exists
FLAG_FILE="$CLAUDE_PROJECT_DIR/.enable-security-scan"

if [ ! -f "$FLAG_FILE" ]; then
  # Quick exit when disabled
  exit 0
fi

# Flag present, run validation
input=$(cat)
file_path=$(echo "$input" | jq -r '.tool_input.file_path')

# Run security scan
security-scanner "$file_path"
```

**Activation:**
```bash
# Enable the hook
touch .enable-security-scan

# Disable the hook
rm .enable-security-scan
```
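
A flag file that nobody removes keeps the hook enabled indefinitely. One way to keep it temporary is to treat the flag as expired once its modification time passes a limit. This is a sketch; the helper name and the 60-minute limit are assumptions, and it relies on `find -mmin` (available in GNU and BSD `find`).

```bash
#!/bin/bash

# Return 0 if flag file $1 exists and was modified less than $2 minutes ago
flag_active() {
  local flag="$1" ttl_minutes="$2"
  [ -f "$flag" ] && [ -n "$(find "$flag" -mmin "-$ttl_minutes")" ]
}

# Run only when CLAUDE_PROJECT_DIR is set, so the file can be sourced for testing
if [ -n "${CLAUDE_PROJECT_DIR:-}" ]; then
  # Assumption: 60 minutes is an illustrative lifetime
  flag_active "$CLAUDE_PROJECT_DIR/.enable-security-scan" 60 || exit 0
  # Flag is present and fresh: run the validation here
fi
```

Running `touch .enable-security-scan` again resets the modification time and renews the window.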

**Use for:**
- Temporary debugging hooks
- Feature flags for development
- Opt-in, project-specific validation
- Performance-intensive checks that should run only when needed

**Note:** Must restart Claude Code after creating/removing flag files for hooks to recognize changes.

## Pattern 10: Configuration-Driven Hooks

Use JSON configuration to control hook behavior:

```bash
#!/bin/bash
CONFIG_FILE="$CLAUDE_PROJECT_DIR/.claude/my-plugin.local.json"

# Read configuration
if [ -f "$CONFIG_FILE" ]; then
  strict_mode=$(jq -r '.strictMode // false' "$CONFIG_FILE")
  max_file_size=$(jq -r '.maxFileSize // 1000000' "$CONFIG_FILE")
else
  # Defaults
  strict_mode=false
  max_file_size=1000000
fi

# Skip if not in strict mode
if [ "$strict_mode" != "true" ]; then
  exit 0
fi

# Apply configured limits
input=$(cat)
file_size=$(echo "$input" | jq -r '.tool_input.content | length')

if [ "$file_size" -gt "$max_file_size" ]; then
  echo '{"decision": "deny", "reason": "File exceeds configured size limit"}' >&2
  exit 2
fi
```

**Configuration file (.claude/my-plugin.local.json):**
```json
{
  "strictMode": true,
  "maxFileSize": 500000,
  "allowedPaths": ["/tmp", "/home/user/projects"]
}
```
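
The script above does not read `allowedPaths`. A minimal sketch of enforcing it follows, assuming each entry is a directory prefix and that a missing or empty list means no restriction. The helper names are hypothetical.

```bash
#!/bin/bash

# Return 0 if path $1 is inside one of the directories given as remaining arguments
path_allowed() {
  local path="$1" prefix
  shift
  # Reject traversal, which could otherwise escape an allowed prefix
  case "/$path/" in
    */../*) return 1 ;;
  esac
  for prefix in "$@"; do
    # The trailing slash stops /tmp from matching /tmpfiles
    case "$path" in
      "${prefix%/}"/*) return 0 ;;
    esac
  done
  return 1
}

main() {
  local config="$CLAUDE_PROJECT_DIR/.claude/my-plugin.local.json" path line
  local -a allowed=()
  [ -f "$config" ] || return 0

  while IFS= read -r line; do
    allowed+=("$line")
  done < <(jq -r '.allowedPaths[]?' "$config")
  # Assumption: an empty list means no restriction
  [ "${#allowed[@]}" -gt 0 ] || return 0

  path=$(jq -r '.tool_input.file_path // empty')
  [ -n "$path" ] || return 0
  if ! path_allowed "$path" "${allowed[@]}"; then
    echo "Path is outside allowedPaths: $path" >&2
    return 2
  fi
}

# Run only when CLAUDE_PROJECT_DIR is set, so the file can be sourced for testing
if [ -n "${CLAUDE_PROJECT_DIR:-}" ]; then
  main
fi
```

With the configuration above, `/tmp/out.txt` is allowed while `/tmpfiles/out.txt` and `/tmp/../etc/hosts` are blocked.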

**Use for:**
- User-configurable hook behavior
- Per-project settings
- Team-specific rules
- Dynamic validation criteria
