# Hook Development Utility Scripts

These scripts validate, test, and lint hook implementations before deployment.

## validate-hook-schema.sh

Validates `hooks.json` configuration files for correct structure and common issues.

**Usage:**
```bash
./validate-hook-schema.sh path/to/hooks.json
```

**Checks:**
- Valid JSON syntax
- Required fields present
- Valid hook event names
- Supported hook types (`command` or `prompt`)
- Timeout values in valid ranges
- Hardcoded paths
- Prompt hooks attached only to events that support them

**Example:**
```bash
cd my-plugin
./validate-hook-schema.sh hooks/hooks.json
```
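
To see what the checks look for, here is a minimal sketch of a config file with one `command` hook. The `matcher` value, the 30-second timeout, and the `my-hook.sh` name are illustrative values; confirm the layout against the Claude Code hooks documentation and the validator's output.

```bash
#!/bin/bash
# Use a scratch directory so no existing hooks.json is overwritten
plugin_dir=$(mktemp -d)
mkdir -p "$plugin_dir/hooks"

# my-hook.sh, the matcher, and the timeout are hypothetical values.
# Quoting 'EOF' keeps ${CLAUDE_PLUGIN_ROOT} literal in the file.
cat > "$plugin_dir/hooks/hooks.json" <<'EOF'
{
  "PreToolUse": [
    {
      "matcher": "Write|Edit",
      "hooks": [
        {
          "type": "command",
          "command": "${CLAUDE_PLUGIN_ROOT}/scripts/my-hook.sh",
          "timeout": 30
        }
      ]
    }
  ]
}
EOF

echo "Wrote $plugin_dir/hooks/hooks.json"
```

Using `${CLAUDE_PLUGIN_ROOT}` instead of an absolute path keeps the config portable and should avoid the hardcoded path check.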

## test-hook.sh

Runs an individual hook script against sample input before you deploy it to Claude Code.

**Usage:**
```bash
./test-hook.sh [options] <hook-script> <test-input.json>
./test-hook.sh --create-sample <event-type>
```

**Options:**
- `-v, --verbose` - Show detailed execution information
- `-t, --timeout N` - Set timeout in seconds (default: 60)
- `--create-sample <event-type>` - Generate sample test input

**Example:**
```bash
# Create sample test input
./test-hook.sh --create-sample PreToolUse > test-input.json

# Test a hook script
./test-hook.sh my-hook.sh test-input.json

# Test with verbose output and custom timeout
./test-hook.sh -v -t 30 my-hook.sh test-input.json
```

**Features:**
- Sets the environment variables hooks rely on (`CLAUDE_PROJECT_DIR`, `CLAUDE_PLUGIN_ROOT`)
- Measures execution time
- Validates output JSON
- Shows exit codes and their meanings
- Captures environment file output
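
The core of such a test run can be approximated by hand. This is a simplified sketch, not the source of `test-hook.sh`: it assumes the hook reads its payload from stdin, and the stub hook and its `projectDir` output field are hypothetical.

```bash
#!/bin/bash
work=$(mktemp -d)

# Hypothetical hook: discards stdin, then prints the project directory as JSON
cat > "$work/my-hook.sh" <<'EOF'
#!/bin/bash
set -euo pipefail
cat > /dev/null
printf '{"projectDir": "%s"}\n' "$CLAUDE_PROJECT_DIR"
EOF
echo '{}' > "$work/test-input.json"

# Set the variables for this command only, feed stdin, and record the exit code
start=$SECONDS
status=0
output=$(CLAUDE_PROJECT_DIR="$work" CLAUDE_PLUGIN_ROOT="$work" \
  bash "$work/my-hook.sh" < "$work/test-input.json") || status=$?

# SECONDS has whole-second resolution
echo "exit=$status elapsed=$((SECONDS - start))s"
echo "$output"
```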

## hook-linter.sh

Checks hook scripts for common issues and best-practice violations.

**Usage:**
```bash
./hook-linter.sh <hook-script.sh> [hook-script2.sh ...]
```

**Checks:**
- Shebang presence
- `set -euo pipefail` usage
- Stdin input reading
- Proper error handling
- Variable quoting (injection prevention)
- Exit code usage
- Hardcoded paths
- Long-running code
- Error output to stderr
- Input validation

**Example:**
```bash
# Lint single script
./hook-linter.sh ../examples/validate-write.sh

# Lint multiple scripts
./hook-linter.sh ../examples/*.sh
```
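
A minimal sketch of a hook written with these checks in mind: shebang, strict mode, stdin input, quoted variables, errors on stderr, and explicit exit codes. The `rm -rf` rule and the payload fields are hypothetical, exit code 2 is assumed to mean "block", and the plain text match stands in for real JSON parsing.

```bash
#!/bin/bash
work=$(mktemp -d)

cat > "$work/my-hook.sh" <<'EOF'
#!/bin/bash
set -euo pipefail

# Read the whole event payload from stdin
input=$(cat)

# Validate the input before acting on it
if [[ -z "$input" ]]; then
  echo "my-hook: empty input" >&2
  exit 2
fi

# Hypothetical rule: coarse text match on the raw payload
if [[ "$input" == *"rm -rf"* ]]; then
  echo "my-hook: refusing destructive command" >&2
  exit 2  # assumption: 2 blocks the operation
fi

exit 0
EOF
chmod +x "$work/my-hook.sh"

# Hypothetical payload that triggers the rule
status=0
bash "$work/my-hook.sh" <<< '{"tool_input": {"command": "rm -rf build"}}' || status=$?
echo "exit=$status"  # exit=2
```

A production hook would typically extract the specific field it cares about with a JSON parser such as `jq`, since a raw text match is easy to bypass.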

## Typical Workflow

1. **Write your hook script**
   ```bash
   vim my-plugin/scripts/my-hook.sh
   ```

2. **Lint the script**
   ```bash
   ./hook-linter.sh my-plugin/scripts/my-hook.sh
   ```

3. **Create test input**
   ```bash
   ./test-hook.sh --create-sample PreToolUse > test-input.json
   # Edit test-input.json as needed
   ```

4. **Test the hook**
   ```bash
   ./test-hook.sh -v my-plugin/scripts/my-hook.sh test-input.json
   ```

5. **Register the hook in `hooks.json`**
   ```bash
   vim my-plugin/hooks/hooks.json
   ```

6. **Validate configuration**
   ```bash
   ./validate-hook-schema.sh my-plugin/hooks/hooks.json
   ```

7. **Test in Claude Code**
   ```bash
   claude --debug
   ```
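
Steps 2, 3, 4, and 6 can be chained into one command. The `preflight` function and the `TOOLS_DIR` variable are hypothetical.

```bash
#!/bin/bash
# Hypothetical helper: lint, test, and validate, stopping at the first non-zero exit
preflight() {
  local hook="$1" config="$2" event="${3:-PreToolUse}"
  local tools="${TOOLS_DIR:-.}"  # hypothetical: directory holding the scripts
  local input status=0
  input=$(mktemp)

  "$tools/hook-linter.sh" "$hook" &&
    "$tools/test-hook.sh" --create-sample "$event" > "$input" &&
    "$tools/test-hook.sh" -v "$hook" "$input" &&
    "$tools/validate-hook-schema.sh" "$config" || status=$?

  rm -f "$input"
  return "$status"
}

# Usage:
# preflight my-plugin/scripts/my-hook.sh my-plugin/hooks/hooks.json
```

This runs the hook against the unedited sample input only, so it complements hand-written test inputs rather than replacing them.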

## Tips

- Always test hooks before deploying to avoid breaking user workflows
- Use verbose mode (`-v`) to debug hook behavior
- Check the linter output for security and best-practice issues
- Validate `hooks.json` after every change
- Create a separate test input for each scenario (safe operations, dangerous operations, edge cases)
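
One way to cover several scenarios is to pair each input with the exit code you expect. In this sketch, `expect_exit`, the stub hook, and its `.env` rule are hypothetical, and exit code 2 means "block".

```bash
#!/bin/bash
work=$(mktemp -d)

# Hypothetical hook: blocks empty input and anything that mentions .env
cat > "$work/my-hook.sh" <<'EOF'
#!/bin/bash
set -euo pipefail
input=$(cat)
if [[ -z "$input" || "$input" == *".env"* ]]; then
  echo "blocked" >&2
  exit 2
fi
EOF

# Hypothetical helper: compare the hook's exit code with the expected one
expect_exit() {
  local expected="$1" hook="$2" payload="$3" status=0
  bash "$hook" <<< "$payload" > /dev/null 2>&1 || status=$?
  if [[ "$status" -eq "$expected" ]]; then
    echo "PASS ($status): $payload"
  else
    echo "FAIL (got $status, want $expected): $payload" >&2
    return 1
  fi
}

expect_exit 0 "$work/my-hook.sh" '{"tool_input": {"file_path": "src/app.js"}}'  # safe
expect_exit 2 "$work/my-hook.sh" '{"tool_input": {"file_path": ".env"}}'        # dangerous
expect_exit 2 "$work/my-hook.sh" ''                                             # edge case
```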

## Common Issues

### Hook doesn't execute

Check:
- The script has a shebang (`#!/bin/bash`)
- The script is executable (`chmod +x`)
- The path in `hooks.json` is correct (use `${CLAUDE_PLUGIN_ROOT}`)
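
These checks can be sketched as a small function. `check_hook` is a hypothetical helper, and it assumes you pass the path with `${CLAUDE_PLUGIN_ROOT}` already resolved.

```bash
#!/bin/bash
# Hypothetical helper: report the first reason a hook script cannot run
check_hook() {
  local hook="$1"
  [[ -f "$hook" ]] || { echo "not found: $hook" >&2; return 1; }
  [[ "$(head -c 2 "$hook")" == "#!" ]] || { echo "no shebang: $hook" >&2; return 1; }
  [[ -x "$hook" ]] || { echo "not executable: $hook" >&2; return 1; }
  echo "ok: $hook"
}

# mktemp creates the file without execute permission
hook=$(mktemp)
printf '#!/bin/bash\nexit 0\n' > "$hook"

check_hook "$hook" || chmod +x "$hook"  # first call fails, so fix the mode
check_hook "$hook"
```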

### Hook times out

- Reduce timeout in hooks.json
- Optimize hook script performance
- Remove long-running operations
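
If a slow step cannot be removed, one option is to cap it below the hook's own timeout so the script decides what happens next. This sketch assumes GNU coreutils `timeout` is installed (it does not ship with macOS by default), and `sleep 5` is a hypothetical stand-in for the slow step.

```bash
#!/bin/bash
# Assumption: GNU coreutils timeout is available.
# sleep 5 is a hypothetical stand-in for a slow operation.
status=0
timeout 1 sleep 5 || status=$?

# timeout exits with 124 when the time limit is reached
if [[ "$status" -eq 124 ]]; then
  echo "slow check skipped after 1s" >&2
fi
```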

### Hook fails silently

- Check exit codes (0 for success, 2 for a blocking error)
- Ensure errors go to stderr (`>&2`)
- Validate the structure of the JSON output
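
One common cause is `set -e` ending the script on a quiet command such as `grep -q`, which exits 1 and prints nothing. A minimal sketch of an `ERR` trap that turns this into a visible error; the `tool_name` check is hypothetical, and treating every unexpected failure as exit code 2 is a policy assumption.

```bash
#!/bin/bash
work=$(mktemp -d)

cat > "$work/my-hook.sh" <<'EOF'
#!/bin/bash
set -euo pipefail

# Assumption: unexpected failures should be reported and exit with 2
trap 'echo "my-hook: command failed at line $LINENO" >&2; exit 2' ERR

input=$(cat)

# Hypothetical check: exits 1 with no output when the key is absent
grep -q '"tool_name"' <<< "$input"
EOF

status=0
bash "$work/my-hook.sh" <<< '{}' 2> "$work/stderr.log" || status=$?
echo "exit=$status"  # exit=2
cat "$work/stderr.log"
```

Shell functions do not inherit the `ERR` trap unless `set -E` is also enabled.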

### Injection vulnerabilities

- Always quote variables: `"$variable"`
- Use `set -euo pipefail` so the script stops on failed commands and unset variables
- Validate every input field before using it in a command
- Run the linter to catch issues
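
A short sketch of why quoting matters and what validation might look like. `count_args` and `is_safe_path` are hypothetical helpers, and the allowed-path policy (relative paths, no `..`, a small character set) is an assumption to adapt to your hook.

```bash
#!/bin/bash
# Hypothetical helper: print how many arguments were received
count_args() { echo "$#"; }

file_path='report.txt --force'
count_args $file_path    # 2: unquoted, the value smuggles in an option
count_args "$file_path"  # 1: quoted, the value stays a single argument

# Hypothetical policy: relative path, no "..", no leading "-", safe characters only
is_safe_path() {
  local path="$1" allowed='^[A-Za-z0-9._/-]+$'
  [[ "$path" =~ $allowed && "$path" != /* && "$path" != -* && "$path" != *..* ]]
}

is_safe_path "src/app.js" && echo "accepted"
is_safe_path "../etc/passwd" || echo "rejected"
```

An allowlist of characters tends to be safer than a list of forbidden ones, because anything unanticipated is rejected by default.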
