---
name: mcp-integration
description: This skill should be used when the user asks to "add MCP server", "integrate MCP", "configure MCP in plugin", "use .mcp.json", "set up Model Context Protocol", "connect external service", mentions "${CLAUDE_PLUGIN_ROOT} with MCP", or discusses MCP server types (SSE, stdio, HTTP, WebSocket). Provides comprehensive guidance for integrating Model Context Protocol servers into Claude Code plugins for external tool and service integration.
version: 0.1.0
---

# MCP Integration for Claude Code Plugins

## Overview

Model Context Protocol (MCP) lets Claude Code plugins integrate with external services and APIs. An MCP server exposes a service's capabilities as structured tools that Claude Code can call.

**Key capabilities:**
- Connect to external services (databases, APIs, file systems)
- Provide 10+ related tools from a single service
- Handle OAuth and complex authentication flows
- Bundle MCP servers with plugins for automatic setup

## MCP Server Configuration Methods

Plugins can bundle MCP servers in two ways:

### Method 1: Dedicated .mcp.json (Recommended)

Create `.mcp.json` at plugin root:

```json
{
  "database-tools": {
    "command": "${CLAUDE_PLUGIN_ROOT}/servers/db-server",
    "args": ["--config", "${CLAUDE_PLUGIN_ROOT}/config.json"],
    "env": {
      "DB_URL": "${DB_URL}"
    }
  }
}
```

**Benefits:**
- Clear separation of concerns
- Easier to maintain
- Better for multiple servers

### Method 2: Inline in plugin.json

Add an `mcpServers` field to `plugin.json`:

```json
{
  "name": "my-plugin",
  "version": "1.0.0",
  "mcpServers": {
    "plugin-api": {
      "command": "${CLAUDE_PLUGIN_ROOT}/servers/api-server",
      "args": ["--port", "8080"]
    }
  }
}
```

**Benefits:**
- Single configuration file
- Good for simple single-server plugins
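
The two methods differ only in where the server definitions sit. A minimal sketch of a pre-publish helper that reads both shapes, assuming the layouts shown in this section; `collect_servers` is a hypothetical name, and rejecting duplicate names is a choice made for this sketch rather than documented Claude Code behavior:

```python
import json


def collect_servers(mcp_json=None, plugin_json=None):
    """Hypothetical helper: merge server definitions from both methods."""
    # Method 1: server names are the top-level keys of .mcp.json
    dedicated = json.loads(mcp_json) if mcp_json else {}
    # Method 2: servers are nested under the "mcpServers" field of plugin.json
    inline = json.loads(plugin_json).get("mcpServers", {}) if plugin_json else {}

    # Assumption: a name defined in both files is treated as a mistake
    duplicates = sorted(dedicated.keys() & inline.keys())
    if duplicates:
        raise ValueError(f"Defined in both files: {', '.join(duplicates)}")
    return {**dedicated, **inline}


mcp_text = '{"database-tools": {"command": "db-server"}}'
plugin_text = '{"name": "my-plugin", "mcpServers": {"plugin-api": {"command": "api-server"}}}'
print(sorted(collect_servers(mcp_text, plugin_text)))  # ['database-tools', 'plugin-api']
```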

## MCP Server Types

### stdio (Local Process)

Execute local MCP servers as child processes. Best for local tools and custom servers.

**Configuration:**
```json
{
  "filesystem": {
    "command": "npx",
    "args": ["-y", "@modelcontextprotocol/server-filesystem", "/allowed/path"],
    "env": {
      "LOG_LEVEL": "debug"
    }
  }
}
```

**Use cases:**
- File system access
- Local database connections
- Custom MCP servers
- npm-packaged MCP servers

**Process management:**
- Claude Code spawns and manages the process
- The process communicates via stdin/stdout
- The process terminates when Claude Code exits
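
Because stdout carries protocol messages, a stdio server must not write its logs there; it may send them to stderr. A minimal sketch of the read/reply loop, using newline-delimited JSON-RPC messages; `serve` is a hypothetical name, and only `ping` is handled, so this illustrates the transport rather than a complete MCP server:

```python
import io
import json
import sys


def serve(stdin, stdout):
    """Hypothetical loop: read one JSON-RPC message per line and reply."""
    for line in stdin:
        if not line.strip():
            continue
        message = json.loads(line)
        # Logs go to stderr so they never corrupt the protocol stream
        print(f"received {message.get('method')}", file=sys.stderr)
        if "id" not in message:
            continue  # Notifications have no id and get no reply
        reply = {"jsonrpc": "2.0", "id": message["id"]}
        if message.get("method") == "ping":
            reply["result"] = {}
        else:
            # -32601 is the JSON-RPC code for an unknown method
            reply["error"] = {"code": -32601, "message": "Method not found"}
        stdout.write(json.dumps(reply) + "\n")
        stdout.flush()  # Flush so the parent process sees the reply immediately


# In-memory streams stand in for sys.stdin and sys.stdout
out = io.StringIO()
serve(io.StringIO('{"jsonrpc": "2.0", "id": 1, "method": "ping"}\n'), out)
print(out.getvalue(), end="")  # {"jsonrpc": "2.0", "id": 1, "result": {}}
```

For a real server, use an MCP SDK, which also handles initialization and tool discovery.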

### SSE (Server-Sent Events)

Connect to hosted MCP servers with OAuth support. Best for cloud services.

**Configuration:**
```json
{
  "hosted-service": {
    "type": "sse",
    "url": "https://mcp.example.com/sse"
  }
}
```

**Use cases:**
- Official hosted MCP servers (Asana, GitHub, etc.)
- Cloud services with MCP endpoints
- OAuth-based authentication
- Integrations that should not require local installation

**Authentication:**
- OAuth flows handled automatically
- User prompted on first use
- Tokens managed by Claude Code

### HTTP (REST API)

Connect to RESTful MCP servers with token authentication.

**Configuration:**
```json
{
  "api-service": {
    "type": "http",
    "url": "https://api.example.com/mcp",
    "headers": {
      "Authorization": "Bearer ${API_TOKEN}",
      "X-Custom-Header": "value"
    }
  }
}
```

**Use cases:**
- REST API-based MCP servers
- Token-based authentication
- Custom API backends
- Stateless interactions

### WebSocket (Real-time)

Connect to WebSocket MCP servers for real-time bidirectional communication.

**Configuration:**
```json
{
  "realtime-service": {
    "type": "ws",
    "url": "wss://mcp.example.com/ws",
    "headers": {
      "Authorization": "Bearer ${TOKEN}"
    }
  }
}
```

**Use cases:**
- Real-time data streaming
- Persistent connections
- Push notifications from server
- Low-latency requirements

## Environment Variable Expansion

All MCP configurations support environment variable substitution:

**`${CLAUDE_PLUGIN_ROOT}`** - Plugin directory (always use for portability):
```json
{
  "command": "${CLAUDE_PLUGIN_ROOT}/servers/my-server"
}
```

**User environment variables** - From user's shell:
```json
{
  "env": {
    "API_KEY": "${MY_API_KEY}",
    "DATABASE_URL": "${DB_URL}"
  }
}
```

**Best practice:** Document all required environment variables in plugin README.
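
To preview substitution and build the README's variable list, a minimal sketch that handles only the plain `${NAME}` form; `expand` and `required_vars` are hypothetical helpers that approximate, and do not reproduce, Claude Code's own expansion:

```python
import json
import re

# Matches plain ${NAME} references only
VAR = re.compile(r"\$\{([A-Za-z_][A-Za-z0-9_]*)\}")


def expand(value, env):
    """Hypothetical helper: substitute variables in strings, lists, and dicts."""
    if isinstance(value, str):
        # Assumption: unset variables are left as-is so they stand out
        return VAR.sub(lambda m: env.get(m.group(1), m.group(0)), value)
    if isinstance(value, list):
        return [expand(item, env) for item in value]
    if isinstance(value, dict):
        return {key: expand(item, env) for key, item in value.items()}
    return value


def required_vars(config):
    """Hypothetical helper: list the variables the user must set."""
    names = set(VAR.findall(json.dumps(config)))
    names.discard("CLAUDE_PLUGIN_ROOT")  # Plugin directory, not set by the user
    return sorted(names)


config = {
    "command": "${CLAUDE_PLUGIN_ROOT}/servers/my-server",
    "env": {"API_KEY": "${MY_API_KEY}", "DATABASE_URL": "${DB_URL}"},
}
print(required_vars(config))  # ['DB_URL', 'MY_API_KEY']
# "/tmp/plugin" is a placeholder plugin directory
print(expand(config, {"CLAUDE_PLUGIN_ROOT": "/tmp/plugin"})["command"])  # /tmp/plugin/servers/my-server
```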

## MCP Tool Naming

Tools provided by a plugin's MCP servers are automatically prefixed with the plugin and server names:

**Format:** `mcp__plugin_<plugin-name>_<server-name>__<tool-name>`

**Example:**
- Plugin: `asana`
- Server: `asana`
- Tool: `create_task`
- **Full name:** `mcp__plugin_asana_asana__asana_create_task`
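
The format uses a single underscore between plugin and server but a double underscore before the tool name, which is easy to mistype. A minimal sketch that builds the full name; `full_tool_name` and the `list_items` tool are hypothetical:

```python
def full_tool_name(plugin, server, tool):
    """Hypothetical helper: apply the mcp__plugin_<plugin>_<server>__<tool> format."""
    return f"mcp__plugin_{plugin}_{server}__{tool}"


print(full_tool_name("asana", "asana", "asana_search_tasks"))
# mcp__plugin_asana_asana__asana_search_tasks

# "list_items" is a hypothetical tool name
print(full_tool_name("my-plugin", "plugin-api", "list_items"))
# mcp__plugin_my-plugin_plugin-api__list_items
```

Confirm generated names against `/mcp` output before adding them to a command.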

### Using MCP Tools in Commands

Pre-allow specific MCP tools in command frontmatter:

```markdown
---
allowed-tools: [
  "mcp__plugin_asana_asana__asana_create_task",
  "mcp__plugin_asana_asana__asana_search_tasks"
]
---
```

**Wildcard (use sparingly):**
```markdown
---
allowed-tools: ["mcp__plugin_asana_asana__*"]
---
```

**Best practice:** Pre-allow specific tools, not wildcards, for security.

## Lifecycle Management

**Automatic startup:**
- MCP servers start when the plugin is enabled
- The connection is established before the first tool use
- Configuration changes require restarting Claude Code

**Lifecycle:**
1. Plugin loads
2. MCP configuration parsed
3. Server process started (stdio) or connection established (SSE/HTTP/WS)
4. Tools discovered and registered
5. Tools available as `mcp__plugin_...__...`

**Viewing servers:**
Use the `/mcp` command to see all servers, including plugin-provided ones.

## Authentication Patterns

### OAuth (SSE/HTTP)

Claude Code handles OAuth automatically:

```json
{
  "type": "sse",
  "url": "https://mcp.example.com/sse"
}
```

The user authenticates in the browser on first use. No additional configuration is needed.

### Token-Based (Headers)

Send a token in a request header, preferably read from an environment variable:

```json
{
  "type": "http",
  "url": "https://api.example.com",
  "headers": {
    "Authorization": "Bearer ${API_TOKEN}"
  }
}
```

Document required environment variables in README.

### Environment Variables (stdio)

Pass configuration to MCP server:

```json
{
  "command": "python",
  "args": ["-m", "my_mcp_server"],
  "env": {
    "DATABASE_URL": "${DB_URL}",
    "API_KEY": "${API_KEY}",
    "LOG_LEVEL": "info"
  }
}
```
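
The server reads the keys of `env` (`DATABASE_URL`), not the user's shell names (`DB_URL`). A minimal sketch of the server side, assuming `DATABASE_URL` and `API_KEY` are required and `LOG_LEVEL` is optional; `load_settings` and the sample values are hypothetical:

```python
import os


def load_settings(env=None):
    """Hypothetical startup helper: read settings and fail fast if any are missing."""
    env = os.environ if env is None else env
    # Assumption: these two variables are required for the server to work
    missing = [name for name in ("DATABASE_URL", "API_KEY") if not env.get(name)]
    if missing:
        # SystemExit with a string prints to stderr, keeping stdout clean
        raise SystemExit(f"Missing environment variables: {', '.join(missing)}")
    return {
        "database_url": env["DATABASE_URL"],
        "api_key": env["API_KEY"],
        "log_level": env.get("LOG_LEVEL", "info"),  # Assumed default
    }


# Placeholder values for illustration only
settings = load_settings({"DATABASE_URL": "sqlite:///demo.db", "API_KEY": "placeholder"})
print(settings["log_level"])  # info
```

Failing at startup names the missing variable directly instead of surfacing later as a tool call error.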

## Integration Patterns

### Pattern 1: Simple Tool Wrapper

Commands use MCP tools with user interaction. In `create-item.md`, the frontmatter must be the first thing in the file:

```markdown
---
allowed-tools: ["mcp__plugin_name_server__create_item"]
---

Steps:
1. Gather item details from user
2. Use mcp__plugin_name_server__create_item
3. Confirm creation
```

**Use for:** Adding validation or preprocessing before MCP calls.

### Pattern 2: Autonomous Agent

Agents use MCP tools autonomously:

```markdown
# Agent: data-analyzer.md

Analysis Process:
1. Query data via mcp__plugin_db_server__query
2. Process and analyze results
3. Generate insights report
```

**Use for:** Multi-step MCP workflows without user interaction.

### Pattern 3: Multi-Server Plugin

Integrate multiple MCP servers (confirm each endpoint URL in the provider's documentation):

```json
{
  "github": {
    "type": "sse",
    "url": "https://mcp.github.com/sse"
  },
  "jira": {
    "type": "sse",
    "url": "https://mcp.jira.com/sse"
  }
}
```

**Use for:** Workflows spanning multiple services.

## Security Best Practices

### Use HTTPS/WSS

Always use secure connections:

```json
✅ "url": "https://mcp.example.com/sse"
❌ "url": "http://mcp.example.com/sse"
```
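
This rule can be checked automatically. A minimal sketch, assuming a parsed `.mcp.json` keyed by server name; `insecure_servers` and the sample server names are hypothetical:

```python
from urllib.parse import urlsplit

SECURE_SCHEMES = {"https", "wss"}


def insecure_servers(servers):
    """Hypothetical check: return names of servers whose URL is not HTTPS or WSS."""
    return [
        name
        for name, server in servers.items()
        # stdio servers have no URL, so they are skipped
        if "url" in server and urlsplit(server["url"]).scheme not in SECURE_SCHEMES
    ]


# Hypothetical server names
servers = {
    "secure": {"type": "sse", "url": "https://mcp.example.com/sse"},
    "plaintext": {"type": "sse", "url": "http://mcp.example.com/sse"},
    "local": {"command": "python"},
}
print(insecure_servers(servers))  # ['plaintext']
```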

### Token Management

**DO:**
- ✅ Use environment variables for tokens
- ✅ Document required env vars in README
- ✅ Let OAuth flow handle authentication

**DON'T:**
- ❌ Hardcode tokens in configuration
- ❌ Commit tokens to git
- ❌ Share tokens in documentation
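
A quick lint can catch hardcoded tokens before they are committed. A minimal sketch using a keyword heuristic; `hardcoded_secrets`, the keyword list, and the sample values are assumptions, and the check is no substitute for a dedicated secret scanner:

```python
# Assumption: keys containing these words hold credentials
SENSITIVE_WORDS = ("authorization", "token", "key", "secret", "password")


def hardcoded_secrets(servers):
    """Hypothetical lint: flag sensitive values that lack a ${VAR} reference."""
    findings = []
    for name, server in servers.items():
        for section in ("headers", "env"):
            for key, value in server.get(section, {}).items():
                sensitive = any(word in key.lower() for word in SENSITIVE_WORDS)
                if sensitive and "${" not in value:
                    findings.append(f"{name}.{section}.{key}")
    return findings


# Placeholder values, not real credentials
servers = {
    "good": {"headers": {"Authorization": "Bearer ${API_TOKEN}"}},
    "bad": {"env": {"API_KEY": "abc123", "LOG_LEVEL": "info"}},
}
print(hardcoded_secrets(servers))  # ['bad.env.API_KEY']
```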

### Permission Scoping

Pre-allow only necessary MCP tools:

```markdown
✅ allowed-tools: [
  "mcp__plugin_api_server__read_data",
  "mcp__plugin_api_server__create_item"
]

❌ allowed-tools: ["mcp__plugin_api_server__*"]
```
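
A wildcard also pre-allows tools the command never needs, including any the server adds later. A minimal sketch of the difference; `pre_allowed` and the `delete_item` tool are hypothetical:

```python
from fnmatch import fnmatchcase


def pre_allowed(patterns, tools):
    """Hypothetical helper: list the tools matched by any allowed-tools entry."""
    # A server wildcard such as "mcp__plugin_api_server__*" covers all tools from that server
    return [tool for tool in tools if any(fnmatchcase(tool, p) for p in patterns)]


PREFIX = "mcp__plugin_api_server__"
# "delete_item" is a hypothetical destructive tool on the same server
tools = [PREFIX + name for name in ("read_data", "create_item", "delete_item")]

explicit = pre_allowed([PREFIX + "read_data", PREFIX + "create_item"], tools)
wildcard = pre_allowed([PREFIX + "*"], tools)

# Tools that only the wildcard would pre-allow
print(sorted(set(wildcard) - set(explicit)))  # ['mcp__plugin_api_server__delete_item']
```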

## Error Handling

### Connection Failures

Handle MCP server unavailability:
- Provide fallback behavior in commands
- Inform user of connection issues
- Check server URL and configuration

### Tool Call Errors

Handle failed MCP operations:
- Validate inputs before calling MCP tools
- Provide clear error messages
- Check rate limiting and quotas
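
MCP tools describe their arguments with a JSON Schema, which can drive input validation and clear error messages. A minimal sketch that checks only required fields and a few basic types; `validate_arguments` and the sample schema are hypothetical, and a full JSON Schema validator covers far more:

```python
# Subset of JSON Schema types; other types are not checked here
JSON_TYPES = {"string": str, "boolean": bool, "array": list, "object": dict}


def validate_arguments(schema, arguments):
    """Hypothetical check: return readable errors, or an empty list if none."""
    errors = [
        f"missing required argument: {name}"
        for name in schema.get("required", [])
        if name not in arguments
    ]
    for name, value in arguments.items():
        type_name = schema.get("properties", {}).get(name, {}).get("type")
        expected = JSON_TYPES.get(type_name)
        if expected is not None and not isinstance(value, expected):
            errors.append(f"{name} must be of type {type_name}")
    return errors


# Hypothetical input schema for a create_item tool
schema = {
    "type": "object",
    "properties": {"title": {"type": "string"}, "tags": {"type": "array"}},
    "required": ["title"],
}
print(validate_arguments(schema, {"tags": "urgent"}))
# ['missing required argument: title', 'tags must be of type array']
```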

### Configuration Errors

Validate MCP configuration:
- Test server connectivity during development
- Validate JSON syntax
- Check required environment variables
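
The JSON syntax and environment variable checks can run before launching Claude Code. A minimal sketch, assuming plain `${NAME}` references; `check_config` is a hypothetical helper and does not test connectivity:

```python
import json
import os
import re


def check_config(text, env=None):
    """Hypothetical preflight: report JSON errors and unset variables."""
    env = os.environ if env is None else env
    try:
        json.loads(text)
    except json.JSONDecodeError as exc:
        # Stop here: fix the syntax before checking anything else
        return [f"invalid JSON at line {exc.lineno}, column {exc.colno}: {exc.msg}"]
    names = set(re.findall(r"\$\{([A-Za-z_][A-Za-z0-9_]*)\}", text))
    names.discard("CLAUDE_PLUGIN_ROOT")  # Plugin directory, not set by the user
    return [f"unset variable: {name}" for name in sorted(names) if name not in env]


text = '{"api-service": {"headers": {"Authorization": "Bearer ${API_TOKEN}"}}}'
print(check_config(text, env={}))  # ['unset variable: API_TOKEN']
```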

## Performance Considerations

### Lazy Loading

MCP servers connect on-demand:
- Not all servers connect at startup
- First tool use triggers connection
- Connection pooling managed automatically

### Batching

Batch similar requests when possible:

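```python
# search_tasks and get_task are hypothetical callables standing in for MCP tools

# Good: Single query with filters
def fetch_batched(search_tasks):
    return search_tasks(project="X", assignee="me", limit=50)

# Avoid: Many individual queries (one round trip per task)
def fetch_one_by_one(get_task, task_ids):
    return [get_task(task_id) for task_id in task_ids]
```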

## Testing MCP Integration

### Local Testing

1. Configure MCP server in `.mcp.json`
2. Install plugin locally (`.claude-plugin/`)
3. Run `/mcp` to verify server appears
4. Test tool calls in commands
5. Check `claude --debug` logs for connection issues

### Validation Checklist

- [ ] MCP configuration is valid JSON
- [ ] Server URL is correct and accessible
- [ ] Required environment variables documented
- [ ] Tools appear in `/mcp` output
- [ ] Authentication works (OAuth or tokens)
- [ ] Tool calls succeed from commands
- [ ] Error cases handled gracefully

## Debugging

### Enable Debug Logging

```bash
claude --debug
```

Look for:
- MCP server connection attempts
- Tool discovery logs
- Authentication flows
- Tool call errors

### Common Issues

**Server not connecting:**
- Check that the URL is correct (SSE/HTTP/WS)
- Verify that the server command starts without errors (stdio)
- Check network connectivity
- Review authentication configuration

**Tools not available:**
- Verify server connected successfully
- Check tool names match exactly
- Run `/mcp` to see available tools
- Restart Claude Code after config changes
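
A name mismatch can be as small as a single missing prefix. A minimal sketch that compares `allowed-tools` entries with names copied from `/mcp` and suggests the closest match; `find_mismatches` is a hypothetical helper that assumes exact names (no wildcards):

```python
from difflib import get_close_matches


def find_mismatches(allowed, available):
    """Hypothetical helper: map each unknown tool name to its closest match."""
    mismatches = {}
    for name in allowed:
        if name not in available:
            # Keep the best candidate, or None if nothing is similar enough
            matches = get_close_matches(name, available, n=1)
            mismatches[name] = matches[0] if matches else None
    return mismatches


available = [
    "mcp__plugin_asana_asana__asana_create_task",
    "mcp__plugin_asana_asana__asana_search_tasks",
]
# This entry omits the "asana_" prefix from the tool name
allowed = ["mcp__plugin_asana_asana__create_task"]
print(find_mismatches(allowed, available))
```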

**Authentication failing:**
- Clear cached auth tokens
- Re-authenticate
- Check token scopes and permissions
- Verify that environment variables are set

## Quick Reference

### MCP Server Types

| Type | Transport | Best For | Auth |
|------|-----------|----------|------|
| stdio | Child process (stdin/stdout) | Local tools, custom servers | Env vars |
| SSE | HTTP event stream | Hosted services, cloud APIs | OAuth |
| HTTP | HTTP requests | API backends, token auth | Tokens or OAuth |
| ws | WebSocket | Real-time, streaming | Tokens |

### Configuration Checklist

- [ ] Server type specified (stdio/SSE/HTTP/ws)
- [ ] Type-specific fields complete (command or url)
- [ ] Authentication configured
- [ ] Environment variables documented
- [ ] HTTPS/WSS used (not HTTP/WS)
- [ ] `${CLAUDE_PLUGIN_ROOT}` used for paths
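
The type, field, and path items in this checklist can be sketched as a small validator. It assumes a missing `type` means stdio and checks only `command` for POSIX absolute paths; `checklist_errors` and the sample entries are hypothetical:

```python
# Field each server type needs
REQUIRED_FIELD = {"stdio": "command", "sse": "url", "http": "url", "ws": "url"}


def checklist_errors(servers):
    """Hypothetical check: report type, required-field, and path problems."""
    errors = []
    for name, server in servers.items():
        kind = server.get("type", "stdio")  # Assumption: no type means stdio
        if kind not in REQUIRED_FIELD:
            errors.append(f"{name}: unknown type {kind}")
            continue
        if REQUIRED_FIELD[kind] not in server:
            errors.append(f"{name}: missing {REQUIRED_FIELD[kind]}")
        # An absolute command path will not exist on other machines
        if server.get("command", "").startswith("/"):
            errors.append(f"{name}: use ${{CLAUDE_PLUGIN_ROOT}} in command")
    return errors


# Hypothetical entries
servers = {
    "ok": {"command": "${CLAUDE_PLUGIN_ROOT}/servers/db-server"},
    "no-url": {"type": "http"},
    "absolute": {"command": "/opt/db-server"},
}
print(checklist_errors(servers))
# ['no-url: missing url', 'absolute: use ${CLAUDE_PLUGIN_ROOT} in command']
```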

### Best Practices

**DO:**
- ✅ Use `${CLAUDE_PLUGIN_ROOT}` for portable paths
- ✅ Document required environment variables
- ✅ Use secure connections (HTTPS/WSS)
- ✅ Pre-allow specific MCP tools in commands
- ✅ Test MCP integration before publishing
- ✅ Handle connection and tool errors gracefully

**DON'T:**
- ❌ Hardcode absolute paths
- ❌ Commit credentials to git
- ❌ Use HTTP instead of HTTPS
- ❌ Pre-allow all tools with wildcards
- ❌ Skip error handling
- ❌ Forget to document setup

## Additional Resources

### Reference Files

For detailed information, consult:

- **`references/server-types.md`** - Deep dive on each server type
- **`references/authentication.md`** - Authentication patterns and OAuth
- **`references/tool-usage.md`** - Using MCP tools in commands and agents

### Example Configurations

Working examples in `examples/`:

- **`stdio-server.json`** - Local stdio MCP server
- **`sse-server.json`** - Hosted SSE server with OAuth
- **`http-server.json`** - REST API with token auth

### External Resources

- **Official MCP Docs**: https://modelcontextprotocol.io/
- **Claude Code MCP Docs**: https://docs.claude.com/en/docs/claude-code/mcp
- **MCP SDK**: `@modelcontextprotocol/sdk`
- **Testing**: Use `claude --debug` and `/mcp` command

## Implementation Workflow

To add MCP integration to a plugin:

1. Choose MCP server type (stdio, SSE, HTTP, ws)
2. Create `.mcp.json` at plugin root with configuration
3. Use `${CLAUDE_PLUGIN_ROOT}` for all file references
4. Document required environment variables in README
5. Test locally with `/mcp` command
6. Pre-allow MCP tools in relevant commands
7. Handle authentication (OAuth or tokens)
8. Test error cases (connection failures, auth errors)
9. Document MCP integration in plugin README

Prefer stdio for custom or local servers and SSE for hosted services with OAuth.
