# MCP Authentication Patterns

Complete guide to authentication methods for MCP servers in Claude Code plugins.

## Overview

The authentication methods available to an MCP server depend on its transport type and on the service behind it. Choose the method that best matches your use case and security requirements.

## OAuth (Automatic)

### How It Works

Claude Code automatically handles the complete OAuth 2.0 flow for SSE and HTTP servers that support it:

1. The user attempts to use an MCP tool
2. Claude Code detects that authentication is needed
3. Claude Code opens a browser for OAuth consent
4. The user authorizes access in the browser
5. Claude Code stores the tokens securely
6. Claude Code refreshes the tokens automatically

### Configuration

```json
{
  "service": {
    "type": "sse",
    "url": "https://mcp.example.com/sse"
  }
}
```

When the server supports OAuth, no additional auth configuration is needed: Claude Code handles the flow.
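
To see whether a server asks for authentication at all, you can probe it without credentials. This is a minimal sketch, assuming the server answers an unauthenticated request with a `WWW-Authenticate` header; `auth_challenge` is a hypothetical helper name, not part of Claude Code.

```bash
#!/bin/bash
# Hypothetical helper: print the WWW-Authenticate header returned for an
# unauthenticated request. Assumption: the server sends this header when
# credentials are missing.
auth_challenge() {
  # -D - writes response headers to stdout; --max-time keeps an open SSE
  # stream from hanging the probe.
  curl -s -o /dev/null -D - --max-time 5 "$1" | tr -d '\r' | grep -i '^www-authenticate:'
}
```

Run it as `auth_challenge https://mcp.example.com/sse`. No output means the header was absent or the server was unreachable.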

### Supported Services

**Known OAuth-enabled MCP servers:**
- GitHub (when available)
- Google services (when available)
- Custom OAuth servers

### OAuth Scopes

OAuth scopes are determined by the MCP server. Users see required scopes during the consent flow.

**Document required scopes in your README:**
```markdown
## Authentication

This plugin requires the following Asana permissions:
- Read tasks and projects
- Create and update tasks
- Access workspace data
```

### Token Storage

Tokens are stored securely by Claude Code:
- Not accessible to plugins
- Encrypted at rest
- Automatic refresh
- Cleared on sign-out

### Troubleshooting OAuth

**Authentication loop:**
- Clear cached tokens (sign out and sign in)
- Check OAuth redirect URLs
- Verify server OAuth configuration

**Scope issues:**
- User may need to re-authorize for new scopes
- Check server documentation for required scopes

**Token expiration:**
- Claude Code refreshes tokens automatically
- If a refresh fails, it prompts the user to re-authenticate

## Token-Based Authentication

### Bearer Tokens

Bearer tokens are the most common method for HTTP and WebSocket servers.

**Configuration:**
```json
{
  "api": {
    "type": "http",
    "url": "https://api.example.com/mcp",
    "headers": {
      "Authorization": "Bearer ${API_TOKEN}"
    }
  }
}
```

**Environment variable:**
```bash
export API_TOKEN="your-secret-token-here"
```

### API Keys

API keys are an alternative to Bearer tokens and are often sent in custom headers.

**Configuration:**
```json
{
  "api": {
    "type": "http",
    "url": "https://api.example.com/mcp",
    "headers": {
      "X-API-Key": "${API_KEY}",
      "X-API-Secret": "${API_SECRET}"
    }
  }
}
```

### Custom Headers

Services may use custom authentication headers.

**Configuration:**
```json
{
  "service": {
    "type": "sse",
    "url": "https://mcp.example.com/sse",
    "headers": {
      "X-Auth-Token": "${AUTH_TOKEN}",
      "X-User-ID": "${USER_ID}",
      "X-Tenant-ID": "${TENANT_ID}"
    }
  }
}
```

### Documenting Token Requirements

Always document required tokens in your README:

````markdown
## Setup

### Required Environment Variables

Set these environment variables before using the plugin:

```bash
export API_TOKEN="your-token-here"
export API_SECRET="your-secret-here"
```

### Obtaining Tokens

1. Visit https://api.example.com/tokens
2. Create a new API token
3. Copy the token and secret
4. Set environment variables as shown above

### Token Permissions

The API token needs the following permissions:
- Read access to resources
- Write access for creating items
- Delete access (optional, for cleanup operations)
````

## Environment Variable Authentication (stdio)

### Passing Credentials to Server

For stdio servers, pass credentials via environment variables:

```json
{
  "database": {
    "command": "python",
    "args": ["-m", "mcp_server_db"],
    "env": {
      "DATABASE_URL": "${DATABASE_URL}",
      "DB_USER": "${DB_USER}",
      "DB_PASSWORD": "${DB_PASSWORD}"
    }
  }
}
```

### User Environment Variables

```bash
# User sets these in their shell
export DATABASE_URL="postgresql://localhost/mydb"
export DB_USER="myuser"
export DB_PASSWORD="mypassword"
```
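
A missing variable is easier to diagnose before the server starts than after it fails. A minimal preflight sketch, assuming a hypothetical `require_env` helper that you ship with the plugin or paste into the README:

```bash
#!/bin/bash
# Hypothetical helper: report every named variable that is unset, empty,
# or not exported. Values are never printed.
require_env() {
  local name missing=0
  for name in "$@"; do
    # printenv only sees exported variables, the same view a child process gets.
    if [ -z "$(printenv "$name")" ]; then
      echo "missing: $name" >&2
      missing=1
    fi
  done
  return "$missing"
}
```

For the database example, call `require_env DATABASE_URL DB_USER DB_PASSWORD`; a non-zero exit status means at least one variable still needs an `export`.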

### Documentation Template

```markdown
## Database Configuration

Set these environment variables:

\`\`\`bash
export DATABASE_URL="postgresql://host:port/database"
export DB_USER="username"
export DB_PASSWORD="password"
\`\`\`

Or create a `.env` file (add to `.gitignore`):

\`\`\`
DATABASE_URL=postgresql://localhost:5432/mydb
DB_USER=myuser
DB_PASSWORD=mypassword
\`\`\`

Load with: \`source .env\` or \`export $(cat .env | xargs)\`
\`\`\`
```
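
A plain `source .env` defines shell variables but does not export them, so child processes never see them. This small sketch shows the difference, using a temporary file and a hypothetical variable `DEMO_DB_USER`:

```bash
#!/bin/bash
# Build a throwaway .env file (DEMO_DB_USER is a hypothetical name).
env_file=$(mktemp)
echo 'DEMO_DB_USER=myuser' > "$env_file"

# Plain source: printenv is a child process, so it does not see the variable.
plain=$(source "$env_file"; printenv DEMO_DB_USER || echo "not exported")

# set -a exports every variable assigned while it is active.
exported=$(set -a; source "$env_file"; set +a; printenv DEMO_DB_USER)

echo "plain source: $plain"      # plain source: not exported
echo "with set -a:  $exported"   # with set -a:  myuser
rm -f "$env_file"
```

Sourcing runs the file as shell code, so only load `.env` files you trust and quote values that contain spaces.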

## Dynamic Headers

### Headers Helper Script

For tokens that change or expire, use a helper script:

```json
{
  "api": {
    "type": "sse",
    "url": "https://api.example.com",
    "headersHelper": "${CLAUDE_PLUGIN_ROOT}/scripts/get-headers.sh"
  }
}
```

**Script (get-headers.sh):**
```bash
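#!/bin/bash
# Generate dynamic authentication headers
set -euo pipefail  # exit instead of emitting headers with an empty token

# Fetch a fresh token (placeholder: replace with your real token command)
TOKEN=$(get-fresh-token-from-somewhere)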

# Output JSON headers
cat <<EOF
{
  "Authorization": "Bearer $TOKEN",
  "X-Timestamp": "$(date -Iseconds)"
}
EOF
```
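
Stray log lines or an unescaped quote can turn the helper's output into invalid JSON. A minimal check, assuming `python3` is available and that the expected output is a flat JSON object of string values like the one `get-headers.sh` prints; `check_headers_helper` is a hypothetical name:

```bash
#!/bin/bash
# Hypothetical helper: run a headers script and validate its stdout.
# Assumption: valid output is a JSON object whose values are all strings.
# Only header names are printed, never the values.
check_headers_helper() {
  "$@" | python3 -c '
import json, sys
headers = json.load(sys.stdin)  # exits non-zero on invalid or empty JSON
if not isinstance(headers, dict) or not all(isinstance(v, str) for v in headers.values()):
    sys.exit("expected an object of string values")
print("\n".join(sorted(headers)))
'
}
```

Run it as `check_headers_helper ./scripts/get-headers.sh`. Sending diagnostics to stderr keeps the helper's stdout pure JSON.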

### Use Cases for Dynamic Headers

- Short-lived tokens that need refresh
- Tokens with HMAC signatures
- Time-based authentication
- Dynamic tenant/workspace selection
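
Dynamic workspace selection can be sketched as a helper that picks credentials from a single switch. `API_ENV`, the `DEV_*`/`PROD_*` variables, and `select_headers` are hypothetical names, and the sketch assumes the values contain no quotes or backslashes that would need JSON escaping.

```bash
#!/bin/bash
# Hypothetical helper: emit headers for the environment named in API_ENV.
# Assumption: token and workspace values are safe to embed in JSON as-is.
select_headers() {
  local token workspace
  case "${API_ENV:-dev}" in
    dev)  token="$DEV_API_TOKEN";  workspace="$DEV_WORKSPACE_ID" ;;
    prod) token="$PROD_API_TOKEN"; workspace="$PROD_WORKSPACE_ID" ;;
    *)    echo "unknown API_ENV: $API_ENV" >&2; return 1 ;;
  esac
  printf '{"Authorization": "Bearer %s", "X-Workspace-ID": "%s"}\n' "$token" "$workspace"
}
```

Call `select_headers` as the last line of the script referenced by `headersHelper`. Defaulting to `dev` means an unset switch never selects production credentials.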

## Security Best Practices

### DO

✅ **Use environment variables:**
```json
{
  "headers": {
    "Authorization": "Bearer ${API_TOKEN}"
  }
}
```

✅ **Document required variables in README**

✅ **Always use HTTPS/WSS**

✅ **Implement token rotation**

✅ **Store tokens securely (env vars, not files)**

✅ **Let OAuth handle authentication when available**

### DON'T

❌ **Hardcode tokens:**
```jsonc
{
  "headers": {
    "Authorization": "Bearer sk-abc123..."  // NEVER!
  }
}
```

❌ **Commit tokens to git**

❌ **Share tokens in documentation**

❌ **Use HTTP instead of HTTPS**

❌ **Store tokens in plugin files**

❌ **Log tokens or sensitive headers**
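
When you do need to log or share request traces, mask the secrets first. A minimal sketch covering only the credential headers used in this guide; `redact_headers` is a hypothetical name, and the header list is an assumption to extend for your service:

```bash
#!/bin/bash
# Hypothetical filter: replace everything after a known credential header name.
# Assumption: these four header names cover your secrets; add others as needed.
redact_headers() {
  awk '{
    # Match on a lowercased copy because HTTP/2 header names are lowercase.
    if (match(tolower($0), /(authorization|x-api-key|x-api-secret|x-auth-token):/)) {
      print substr($0, 1, RSTART + RLENGTH - 1) " [REDACTED]"
    } else {
      print
    }
  }'
}
```

For example, `curl -v "$URL" 2>&1 | redact_headers` masks those headers in a verbose trace. Secrets in URLs or response bodies are not covered.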

## Multi-Tenancy Patterns

### Workspace/Tenant Selection

**Via environment variable:**
```json
{
  "api": {
    "type": "http",
    "url": "https://api.example.com/mcp",
    "headers": {
      "Authorization": "Bearer ${API_TOKEN}",
      "X-Workspace-ID": "${WORKSPACE_ID}"
    }
  }
}
```

**Via URL:**
```json
{
  "api": {
    "type": "http",
    "url": "https://${TENANT_ID}.api.example.com/mcp"
  }
}
```

### Per-User Configuration

Users set their own workspace:

```bash
export WORKSPACE_ID="my-workspace-123"
export TENANT_ID="my-company"
```
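
Because `TENANT_ID` becomes part of the hostname, a value containing `/` would point requests at a different host. A minimal validation sketch, assuming tenant IDs are single lowercase DNS labels; `tenant_url` is a hypothetical helper for setup scripts:

```bash
#!/bin/bash
# Hypothetical helper: print the tenant URL only for a valid tenant ID.
# Assumption: IDs are 1-63 lowercase letters, digits, or inner hyphens.
tenant_url() {
  local label='^[a-z0-9]([a-z0-9-]{0,61}[a-z0-9])?$'
  if [[ $1 =~ $label ]]; then
    printf 'https://%s.api.example.com/mcp\n' "$1"
  else
    echo "invalid tenant ID" >&2
    return 1
  fi
}

tenant_url "my-company"   # https://my-company.api.example.com/mcp
```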

## Authentication Troubleshooting

### Common Issues

**401 Unauthorized:**
- Check that the token is set correctly
- Verify that the token hasn't expired
- Check that the token has the required permissions
- Ensure that the header format is correct

**403 Forbidden:**
- The token is valid but lacks permissions
- Check the token's scopes and permissions
- Verify the workspace/tenant ID
- Access may need admin approval

**Token not found:**
```bash
# Check environment variable is set
echo $API_TOKEN

# If empty, set it
export API_TOKEN="your-token"
```

**Token in wrong format:**
```jsonc
// Correct
"Authorization": "Bearer sk-abc123"

// Wrong (missing the "Bearer " prefix)
"Authorization": "sk-abc123"
```
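
The value itself can also produce a malformed header. Assuming the config already adds the prefix (`"Bearer ${API_TOKEN}"`), this sketch flags a few likely mistakes without printing the token; `check_token_format` is a hypothetical name:

```bash
#!/bin/bash
# Hypothetical helper: classify a raw token value without echoing it.
# Assumption: the config supplies the "Bearer " prefix, so the value must not.
check_token_format() {
  case "$1" in
    "")            echo "empty"; return 1 ;;
    [Bb]earer\ *)  echo "duplicate Bearer prefix"; return 1 ;;
    *[[:space:]]*) echo "contains whitespace"; return 1 ;;  # e.g. a pasted newline
    *)             echo "ok" ;;
  esac
}
```

Run it as `check_token_format "$API_TOKEN"`.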

### Debugging Authentication

**Enable debug mode:**
```bash
claude --debug
```

Look for:
- Authentication header values (sanitized)
- OAuth flow progress
- Token refresh attempts
- Authentication errors

**Test authentication separately:**
```bash
# Test HTTP endpoint
curl -H "Authorization: Bearer $API_TOKEN" \
     https://api.example.com/mcp/health

# Should return 200 OK
```
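
The status codes under Common Issues can be mapped to a first diagnosis. A minimal sketch, assuming Bearer authentication and a server that uses 401 and 403 in the conventional way; `diagnose_auth` is a hypothetical name:

```bash
#!/bin/bash
# Hypothetical helper: request a URL with the token and explain the status code.
# Assumption: the server uses 401 for bad credentials and 403 for missing permissions.
diagnose_auth() {
  local code
  # curl reports 000 when no HTTP response arrives (DNS, TLS, or timeout errors).
  code=$(curl -s -o /dev/null -w '%{http_code}' --max-time 10 \
    -H "Authorization: Bearer $API_TOKEN" "$1" || true)
  case "$code" in
    2??) echo "ok ($code)" ;;
    401) echo "401: check token value, expiry, and header format" ;;
    403) echo "403: check scopes and workspace/tenant ID" ;;
    000) echo "no HTTP response: check URL and network" ;;
    *)   echo "unexpected status $code" ;;
  esac
}
```

Run it as `diagnose_auth https://api.example.com/mcp/health`.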

## Migration Patterns

### From Hardcoded to Environment Variables

**Before:**
```json
{
  "headers": {
    "Authorization": "Bearer sk-hardcoded-token"
  }
}
```

**After:**
```json
{
  "headers": {
    "Authorization": "Bearer ${API_TOKEN}"
  }
}
```

**Migration steps:**
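1. Document the environment variable in the plugin README
2. Replace the hardcoded value in the configuration with `${VAR}`
3. Test with the variable set
4. Remove any remaining copies of the hardcoded value
5. Commit the changes, then revoke the old token if it was ever committed, since it remains in git history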
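
To look for leftover hardcoded values, a simple scan can help. This is a rough heuristic, not a secret scanner: it assumes configs are `*.json` files and only checks `Authorization` headers whose credential does not start with `$`. `find_hardcoded_auth` is a hypothetical name.

```bash
#!/bin/bash
# Hypothetical helper: list JSON files with a literal Authorization credential.
# Assumption: safe values look like "Bearer ${VAR}" or "Basic ${VAR}".
find_hardcoded_auth() {
  # -l prints file names only, so the tokens stay out of the terminal.
  grep -rlE --include='*.json' '"Authorization": *"(Bearer|Basic) [^$]' "$1"
}
```

Run it as `find_hardcoded_auth .` from the plugin root; no output means nothing matched in the working tree.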

### From Basic Auth to OAuth

**Before:**
```json
{
  "headers": {
    "Authorization": "Basic ${BASE64_CREDENTIALS}"
  }
}
```

**After:**
```json
{
  "type": "sse",
  "url": "https://mcp.example.com/sse"
}
```

**Benefits:**
- Better security
- No credential management
- Automatic token refresh
- Scoped permissions
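
The security gain is easier to see from how `BASE64_CREDENTIALS` is built: Basic auth only encodes `username:password`, so anyone holding the value can recover the password. A small sketch with a hypothetical `basic_credentials` helper and placeholder values:

```bash
#!/bin/bash
# Hypothetical helper: build the value for "Basic ${BASE64_CREDENTIALS}".
basic_credentials() {
  # printf avoids a trailing newline; tr removes line wrapping added by base64.
  printf '%s:%s' "$1" "$2" | base64 | tr -d '\n'
}

# Placeholder credentials; base64 is reversible encoding, not encryption.
basic_credentials "user" "pass"; echo   # dXNlcjpwYXNz
```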

## Advanced Authentication

### Mutual TLS (mTLS)

Some enterprise services require client certificates.

**mTLS is not directly supported in MCP configuration.**

**Workaround:** Wrap the service in a stdio server that handles mTLS:

```json
{
  "secure-api": {
    "command": "${CLAUDE_PLUGIN_ROOT}/servers/mtls-wrapper",
    "args": ["--cert", "${CLIENT_CERT}", "--key", "${CLIENT_KEY}"],
    "env": {
      "API_URL": "https://secure.example.com"
    }
  }
}
```
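
Before debugging the wrapper, it helps to confirm that the certificate pair works on its own. A minimal sketch, assuming `CLIENT_CERT` and `CLIENT_KEY` are paths to PEM files; `check_mtls` is a hypothetical name:

```bash
#!/bin/bash
# Hypothetical helper: attempt a client-certificate request to API_URL.
# Assumption: CLIENT_CERT and CLIENT_KEY hold PEM file paths, not key material.
check_mtls() {
  local file
  for file in "$CLIENT_CERT" "$CLIENT_KEY"; do
    [ -r "$file" ] || { echo "cannot read: $file" >&2; return 1; }
  done
  # Prints the HTTP status code; -S still shows TLS errors on stderr.
  curl -sS -o /dev/null -w '%{http_code}\n' \
    --cert "$CLIENT_CERT" --key "$CLIENT_KEY" "$API_URL"
}
```

Passing paths rather than key contents also keeps the private key out of the process's command line.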

### JWT Tokens

Generate JWTs dynamically with a headers helper:

```bash
#!/bin/bash
# generate-jwt.sh
set -euo pipefail  # exit instead of emitting an empty token

# Placeholder: replace with your JWT library or API call
JWT=$(generate-jwt-token)

echo "{\"Authorization\": \"Bearer $JWT\"}"
```

```json
{
  "headersHelper": "${CLAUDE_PLUGIN_ROOT}/scripts/generate-jwt.sh"
}
```
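
One way to fill in `generate-jwt-token` is to sign the token locally. This is a minimal sketch, assuming the service accepts HS256 with a shared secret and that `openssl` is installed; `JWT_SUBJECT`, `JWT_SECRET`, the function names, and the five-minute lifetime are assumptions.

```bash
#!/bin/bash
# Base64url without padding, as JWTs require.
b64url() { openssl base64 -A | tr '+/' '-_' | tr -d '=\n'; }

# Hypothetical helper: sign a JSON payload ($1) with a shared secret ($2) using HS256.
sign_jwt() {
  local header payload signature
  header=$(printf '%s' '{"alg":"HS256","typ":"JWT"}' | b64url)
  payload=$(printf '%s' "$1" | b64url)
  signature=$(printf '%s.%s' "$header" "$payload" \
    | openssl dgst -sha256 -hmac "$2" -binary | b64url)
  printf '%s.%s.%s\n' "$header" "$payload" "$signature"
}

# Hypothetical claims: JWT_SUBJECT as subject, valid for 300 seconds.
generate_jwt_token() {
  local now
  now=$(date +%s)
  sign_jwt "{\"sub\":\"$JWT_SUBJECT\",\"iat\":$now,\"exp\":$((now + 300))}" "$JWT_SECRET"
}
```

The secret is passed to `openssl` as a command-line argument, where other local users may see it in the process list, so a JWT library is the safer choice on shared machines.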

### HMAC Signatures

For APIs that require signed headers (this example signs only a timestamp, not the request body):

```bash
#!/bin/bash
# generate-hmac.sh

TIMESTAMP=$(date -Iseconds)
SIGNATURE=$(echo -n "$TIMESTAMP" | openssl dgst -sha256 -hmac "$SECRET_KEY" | cut -d' ' -f2)

cat <<EOF
{
  "X-Timestamp": "$TIMESTAMP",
  "X-Signature": "$SIGNATURE",
  "X-API-Key": "$API_KEY"
}
EOF
```
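
When the server rejects a signature, recomputing it locally shows whether the timestamp, key, or encoding is at fault. A debugging sketch, assuming the server expects a hex HMAC-SHA256 of the `X-Timestamp` value; the function names are hypothetical:

```bash
#!/bin/bash
# Hypothetical helper: hex HMAC-SHA256 of message $1 with key $2.
hmac_hex() {
  printf '%s' "$1" | openssl dgst -sha256 -hmac "$2" | awk '{print $NF}'
}

# Hypothetical helper: succeed if signature $2 matches timestamp $1 under key $3.
# Assumption: local debugging only; this comparison is not constant-time.
signature_matches() {
  [ "$(hmac_hex "$1" "$3")" = "$2" ]
}
```

Run it as `signature_matches "$TIMESTAMP" "$SIGNATURE" "$SECRET_KEY"`. A real server would typically also use a constant-time comparison and reject stale timestamps.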

## Best Practices Summary

### For Plugin Developers

1. **Prefer OAuth** when service supports it
2. **Use environment variables** for tokens
3. **Document all required variables** in README
4. **Provide setup instructions** with examples
5. **Never commit credentials**
6. **Use HTTPS/WSS only**
7. **Test authentication thoroughly**

### For Plugin Users

1. **Set environment variables** before using plugin
2. **Keep tokens secure** and private
3. **Rotate tokens regularly**
4. **Use different tokens** for dev/prod
5. **Don't commit .env files** to git
6. **Review OAuth scopes** before authorizing

## Conclusion

Choose the authentication method that matches your MCP server's requirements:
- **OAuth** for cloud services (easiest for users)
- **Bearer tokens** for API services
- **Environment variables** for stdio servers
- **Dynamic headers** for complex auth flows

Always prioritize security and provide clear setup documentation for users.
