# MCP Server Types: Deep Dive

Reference for the four MCP server types used in Claude Code plugins: stdio, SSE, HTTP, and WebSocket.

## stdio (Standard Input/Output)

### Overview

Run a local MCP server as a child process and communicate with it over stdin/stdout. Best for local tools, custom servers, and npm packages.

### Configuration

**Basic:**
```json
{
  "my-server": {
    "command": "node",
    "args": ["${CLAUDE_PLUGIN_ROOT}/servers/my-server.js"]
  }
}
```

**With environment:**
```json
{
  "my-server": {
    "command": "${CLAUDE_PLUGIN_ROOT}/servers/custom-server",
    "args": ["--config", "${CLAUDE_PLUGIN_ROOT}/config.json"],
    "env": {
      "API_KEY": "${MY_API_KEY}",
      "LOG_LEVEL": "debug",
      "DATABASE_URL": "${DB_URL}"
    }
  }
}
```

### Process Lifecycle

1. **Startup**: Claude Code spawns the process using `command` and `args`
2. **Communication**: Newline-delimited JSON-RPC messages travel over stdin/stdout
3. **Lifetime**: The process runs for the entire Claude Code session
4. **Shutdown**: The process is terminated when Claude Code exits
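
The lifecycle above can be sketched from the client's side. This is a minimal illustration, not Claude Code's implementation: `ping_once`, the inline `PING_SERVER`, and the 5-second shutdown grace period are assumptions, and a real session would also perform the MCP `initialize` handshake.

```python
import json
import subprocess
import sys

# Hypothetical stand-in server: answers every request line with an empty result.
PING_SERVER = """
import json, sys
for line in sys.stdin:
    request = json.loads(line)
    reply = {"jsonrpc": "2.0", "id": request["id"], "result": {}}
    print(json.dumps(reply), flush=True)
"""


def ping_once(command, args):
    """Hypothetical helper: spawn a server, send one ping, then shut it down."""
    # Startup: spawn the child from `command` and `args`.
    proc = subprocess.Popen(
        [command, *args], stdin=subprocess.PIPE, stdout=subprocess.PIPE, text=True
    )
    try:
        # Communication: one JSON-RPC message per line in each direction.
        request = {"jsonrpc": "2.0", "id": 1, "method": "ping"}
        proc.stdin.write(json.dumps(request) + "\n")
        proc.stdin.flush()
        return json.loads(proc.stdout.readline())
    finally:
        # Shutdown: close stdin so the child sees EOF; kill it if it lingers.
        proc.stdin.close()
        try:
            proc.wait(timeout=5)  # assumed grace period
        except subprocess.TimeoutExpired:
            proc.kill()
            proc.wait()
        proc.stdout.close()


response = ping_once(sys.executable, ["-c", PING_SERVER])
print(response)
```

A server that exits when stdin reaches EOF shuts down cleanly without needing to be killed.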

### Use Cases

**npm Packages:**
```json
{
  "filesystem": {
    "command": "npx",
    "args": ["-y", "@modelcontextprotocol/server-filesystem", "/path"]
  }
}
```

**Custom Scripts** (a script used directly as `command` needs a shebang line and execute permission):
```json
{
  "custom": {
    "command": "${CLAUDE_PLUGIN_ROOT}/servers/my-server.js",
    "args": ["--verbose"]
  }
}
```

**Python Servers:**
```json
{
  "python-server": {
    "command": "python",
    "args": ["-m", "my_mcp_server"],
    "env": {
      "PYTHONUNBUFFERED": "1"
    }
  }
}
```

### Best Practices

1. **Use absolute paths or ${CLAUDE_PLUGIN_ROOT}**
2. **Set PYTHONUNBUFFERED for Python servers**
3. **Pass configuration via args or env, not stdin**
4. **Handle server crashes gracefully**
5. **Log to stderr, not stdout (stdout is for MCP protocol)**
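
A minimal sketch of a server loop that keeps logs on stderr, flushes each reply, and survives malformed input. The `serve` and `error` functions and the logger name are hypothetical, and only `ping` is handled; a production server would normally use an MCP SDK instead.

```python
import io
import json
import logging
import sys

# Logs go to stderr so they never mix with protocol output.
logging.basicConfig(stream=sys.stderr, level=logging.INFO)
log = logging.getLogger("my-server")  # hypothetical logger name


def error(request_id, code, message):
    """Build a JSON-RPC 2.0 error response."""
    return {"jsonrpc": "2.0", "id": request_id, "error": {"code": code, "message": message}}


def serve(stdin, stdout):
    """Hypothetical loop: read one message per line, write one reply per request."""
    for line in stdin:
        if not line.strip():
            continue
        try:
            message = json.loads(line)
        except json.JSONDecodeError:
            log.warning("unparseable input: %r", line)
            reply = error(None, -32700, "Parse error")
        else:
            if not isinstance(message, dict):
                reply = error(None, -32600, "Invalid Request")
            elif "id" not in message or "method" not in message:
                continue  # notifications and responses get no reply
            elif message["method"] == "ping":
                reply = {"jsonrpc": "2.0", "id": message["id"], "result": {}}
            else:
                reply = error(message["id"], -32601, "Method not found")
        stdout.write(json.dumps(reply) + "\n")
        stdout.flush()  # deliver the reply immediately


# Demo with in-memory streams: one bad line, then a valid ping.
out = io.StringIO()
serve(io.StringIO('not json\n{"jsonrpc": "2.0", "id": 1, "method": "ping"}\n'), out)
replies = [json.loads(line) for line in out.getvalue().splitlines()]
print(replies)
```

In a real server, call `serve(sys.stdin, sys.stdout)`. Taking the streams as parameters keeps the loop testable without spawning a process.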

### Troubleshooting

**Server won't start:**
- Check that the command exists and is executable
- Verify that file paths are correct
- Check file and directory permissions
- Review `claude --debug` logs

**Communication fails:**
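- Ensure the server reads requests from stdin and writes only MCP messages to stdout
- Check for stray `print`/`console.log` statements that write to stdout
- Verify that each message is valid JSON-RPC on a single line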
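
One way to find stray output is to capture the server's stdout and flag every line that is not a JSON-RPC message. A small sketch follows; `find_stray_lines` and the captured text are made up for illustration.

```python
import json


def find_stray_lines(captured_stdout):
    """Hypothetical check: return (line number, text) for non-JSON-RPC lines."""
    stray = []
    for number, line in enumerate(captured_stdout.splitlines(), start=1):
        try:
            message = json.loads(line)
        except json.JSONDecodeError:
            message = None
        # Every valid line is a JSON object tagged with the protocol version.
        if not isinstance(message, dict) or message.get("jsonrpc") != "2.0":
            stray.append((number, line))
    return stray


# Invented sample: a debug print slipped in before a valid response.
captured = 'Server starting...\n{"jsonrpc": "2.0", "id": 1, "result": {}}\n'
print(find_stray_lines(captured))  # [(1, 'Server starting...')]
```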

## SSE (Server-Sent Events)

### Overview

Connect to hosted MCP servers via HTTP with server-sent events for streaming. Best for cloud services and OAuth authentication.

### Configuration

**Basic:**
```json
{
  "hosted-service": {
    "type": "sse",
    "url": "https://mcp.example.com/sse"
  }
}
```

**With headers:**
```json
{
  "service": {
    "type": "sse",
    "url": "https://mcp.example.com/sse",
    "headers": {
      "X-API-Version": "v1",
      "X-Client-ID": "${CLIENT_ID}"
    }
  }
}
```

### Connection Lifecycle

1. **Initialization**: The client opens an HTTP connection to the SSE URL
2. **Handshake**: Client and server negotiate the MCP protocol version and capabilities
3. **Streaming**: The server sends responses and notifications as SSE events
4. **Requests**: The client sends tool calls and other messages via HTTP POST
5. **Reconnection**: The client reconnects automatically on disconnect
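
In the HTTP+SSE transport, the server first sends an `endpoint` event naming the URL to POST to, then delivers JSON-RPC messages as `message` events. The sketch below parses such a stream; `parse_sse`, the sample stream, and the `/messages?session=abc` path are assumptions, and the `id` and `retry` fields are ignored for brevity.

```python
import json
from urllib.parse import urljoin


def parse_sse(lines):
    """Hypothetical parser: yield (event name, data) pairs from SSE lines."""
    event, data = "message", []
    for raw in lines:
        line = raw.rstrip("\r\n")
        if line == "":
            # A blank line ends the current event.
            if data:
                yield event, "\n".join(data)
            event, data = "message", []
        elif line.startswith(":"):
            continue  # comment line, often used as a keep-alive
        else:
            field, _, value = line.partition(":")
            if value.startswith(" "):
                value = value[1:]  # drop the single optional leading space
            if field == "event":
                event = value or "message"
            elif field == "data":
                data.append(value)


# Invented stream; the endpoint path is an assumption.
stream = [
    "event: endpoint", "data: /messages?session=abc", "",
    ": keep-alive", "",
    "event: message", 'data: {"jsonrpc": "2.0", "id": 1, "result": {}}', "",
]
events = list(parse_sse(stream))
post_url = urljoin("https://mcp.example.com/sse", events[0][1])
first_message = json.loads(events[1][1])
print(post_url)  # https://mcp.example.com/messages?session=abc
```

Replies to a POST arrive on the open stream rather than in the POST response, so a dropped stream also drops pending replies.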

### Authentication

**OAuth (Automatic):**
```json
{
  "hosted-service": {
    "type": "sse",
    "url": "https://mcp.example.com/sse"
  }
}
```

Claude Code handles the OAuth flow:
1. Prompts the user to authenticate on first use
2. Opens the browser to complete authorization
3. Stores tokens securely
4. Refreshes tokens automatically

**Custom Headers:**
```json
{
  "service": {
    "type": "sse",
    "url": "https://mcp.example.com/sse",
    "headers": {
      "Authorization": "Bearer ${API_TOKEN}"
    }
  }
}
```

### Use Cases

**Official Services:**
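- GitHub: `https://mcp.github.com/sse` (confirm the current URL and transport in GitHub's MCP documentation)
- Other hosted MCP servers that expose an SSE endpoint

**Custom Hosted Servers:**
Deploy your own MCP server and expose it over HTTPS with SSE.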

### Best Practices

1. **Always use HTTPS, never HTTP**
2. **Let OAuth handle authentication when available**
3. **Use environment variables for tokens**
4. **Handle connection failures gracefully**
5. **Document OAuth scopes required**

### Troubleshooting

**Connection refused:**
- Check that the URL is correct and reachable
- Verify that the HTTPS certificate is valid
- Check network connectivity
- Review firewall settings

**OAuth fails:**
- Clear cached tokens
- Check that the requested OAuth scopes are granted
- Verify redirect URLs
- Re-authenticate from the `/mcp` menu

## HTTP (REST API)

### Overview

Connect to RESTful MCP servers via standard HTTP requests. Best for token-based auth and stateless interactions.

### Configuration

**Basic:**
```json
{
  "api": {
    "type": "http",
    "url": "https://api.example.com/mcp"
  }
}
```

**With authentication:**
```json
{
  "api": {
    "type": "http",
    "url": "https://api.example.com/mcp",
    "headers": {
      "Authorization": "Bearer ${API_TOKEN}",
      "Content-Type": "application/json",
      "X-API-Version": "2024-01-01"
    }
  }
}
```

### Request/Response Flow

1. **Tool Discovery**: GET to discover available tools
2. **Tool Invocation**: POST with tool name and parameters
3. **Response**: JSON response with results or errors
4. **Stateless**: Each request independent
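
On the wire, the MCP Streamable HTTP transport carries tool invocation as a JSON-RPC message POSTed to the server URL. This sketch only builds the request and sends nothing. The `rpc_request` helper, the `search` tool, and its `query` argument are hypothetical.

```python
import itertools
import json
import os
import urllib.request

_ids = itertools.count(1)  # JSON-RPC request ids


def rpc_request(url, method, params, token):
    """Hypothetical helper: build (but do not send) one MCP POST request."""
    body = {"jsonrpc": "2.0", "id": next(_ids), "method": method, "params": params}
    headers = {
        "Content-Type": "application/json",
        # The server may answer with plain JSON or with an SSE stream.
        "Accept": "application/json, text/event-stream",
        "Authorization": f"Bearer {token}",
    }
    return urllib.request.Request(
        url, data=json.dumps(body).encode("utf-8"), headers=headers, method="POST"
    )


URL = "https://api.example.com/mcp"
token = os.environ.get("API_TOKEN", "placeholder-token")

# "search" and "query" are invented names for illustration.
invoke = rpc_request(
    URL, "tools/call", {"name": "search", "arguments": {"query": "mcp"}}, token
)
print(invoke.get_method(), json.loads(invoke.data)["method"])  # POST tools/call
```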

### Authentication

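Each snippet shows only the `headers` field; place it inside a server entry alongside `type` and `url`.

**Token-Based:**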
```json
{
  "headers": {
    "Authorization": "Bearer ${API_TOKEN}"
  }
}
```

**API Key:**
```json
{
  "headers": {
    "X-API-Key": "${API_KEY}"
  }
}
```

**Custom Auth:**
```json
{
  "headers": {
    "X-Auth-Token": "${AUTH_TOKEN}",
    "X-User-ID": "${USER_ID}"
  }
}
```

### Use Cases

- MCP servers that wrap REST API backends
- Internal services
- Microservices
- Serverless functions

### Best Practices

1. **Use HTTPS for all connections**
2. **Store tokens in environment variables**
3. **Implement retry logic for transient failures**
4. **Handle rate limiting**
5. **Set appropriate timeouts**
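
Retry and rate-limit handling can be combined, for example when your server calls an upstream API. This is a sketch using exponential backoff with full jitter; `call_with_retry`, the `send` callable returning `(status, headers, body)`, the retryable status set, and the delay values are all assumptions.

```python
import random
import time

RETRYABLE = {429, 502, 503, 504}  # assumed set of transient statuses


def call_with_retry(send, max_attempts=4, base_delay=0.5, sleep=time.sleep):
    """Hypothetical wrapper: retry `send()` on transient HTTP statuses."""
    for attempt in range(max_attempts):
        status, headers, body = send()
        if status not in RETRYABLE or attempt == max_attempts - 1:
            return status, body
        retry_after = headers.get("Retry-After", "")
        if retry_after.isdigit():
            delay = int(retry_after)  # server-specified wait in seconds
        else:
            # Random delay up to a cap that doubles on each attempt.
            delay = random.uniform(0, base_delay * 2 ** attempt)
        sleep(delay)


# Demo with canned responses; delays are recorded instead of slept.
responses = iter([(429, {"Retry-After": "2"}, ""), (503, {}, ""), (200, {}, "ok")])
delays = []
result = call_with_retry(lambda: next(responses), sleep=delays.append)
print(result)  # (200, 'ok')
```

Statuses such as 401 and 403 are returned immediately because repeating the same request will not fix them. Retry only operations that are safe to repeat.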

### Troubleshooting

**HTTP errors:**
- 401: Check authentication headers and token expiry
- 403: Verify the token's permissions or scopes
- 429: Slow down requests and retry with backoff, honoring `Retry-After` if present
- 500: Check server logs

**Timeout issues:**
- Increase the timeout if needed (`MCP_TIMEOUT` for server startup, `MCP_TOOL_TIMEOUT` for tool calls, both in milliseconds)
- Check server performance
- Optimize tool implementations

## WebSocket (Real-time)

### Overview

Connect to MCP servers via WebSocket for real-time bidirectional communication. Best for streaming and low-latency applications.

### Configuration

**Basic:**
```json
{
  "realtime": {
    "type": "ws",
    "url": "wss://mcp.example.com/ws"
  }
}
```

**With authentication:**
```json
{
  "realtime": {
    "type": "ws",
    "url": "wss://mcp.example.com/ws",
    "headers": {
      "Authorization": "Bearer ${TOKEN}",
      "X-Client-ID": "${CLIENT_ID}"
    }
  }
}
```

### Connection Lifecycle

1. **Handshake**: WebSocket upgrade request
2. **Connection**: Persistent bidirectional channel
3. **Messages**: JSON-RPC over WebSocket
4. **Heartbeat**: Keep-alive messages
5. **Reconnection**: Automatic on disconnect
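
The heartbeat and reconnection steps reduce to two timers: ping when the interval elapses, and treat the link as dead after a longer silence. A transport-agnostic sketch follows; the `Heartbeat` class and the 15 s and 45 s values are assumptions, not Claude Code defaults.

```python
import time


class Heartbeat:
    """Hypothetical keep-alive tracker; the caller performs the actual I/O."""

    def __init__(self, interval=15.0, timeout=45.0, clock=time.monotonic):
        self._interval = interval  # assumed seconds between pings
        self._timeout = timeout    # assumed silence allowed before reconnecting
        self._clock = clock
        self._last_seen = self._last_ping = clock()

    def record_message(self):
        """Call on any inbound frame, including pongs."""
        self._last_seen = self._clock()

    def next_action(self):
        """Return "reconnect", "ping", or "wait"."""
        now = self._clock()
        if now - self._last_seen >= self._timeout:
            return "reconnect"
        if now - self._last_ping >= self._interval:
            self._last_ping = now
            return "ping"
        return "wait"


# Demo with a fake clock and a peer that never replies.
now = [0.0]
heartbeat = Heartbeat(clock=lambda: now[0])
actions = []
for t in (10.0, 15.0, 45.0):
    now[0] = t
    actions.append(heartbeat.next_action())
print(actions)  # ['wait', 'ping', 'reconnect']
```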

### Use Cases

- Real-time data streaming
- Live updates and notifications
- Collaborative editing
- Low-latency tool calls
- Push notifications from server

### Best Practices

1. **Use WSS (secure WebSocket), never WS**
2. **Implement heartbeat/ping-pong**
3. **Handle reconnection logic**
4. **Buffer messages during disconnection**
5. **Set connection timeouts**
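
Buffering during a disconnect can be sketched as a bounded queue that drains in order once a connection is available. The `BufferedSender` class, the 1000-message limit, and the assumption that a failed send raises `ConnectionError` are illustrative rather than tied to a specific WebSocket library.

```python
from collections import deque


class BufferedSender:
    """Hypothetical outbound queue that survives disconnects."""

    def __init__(self, max_buffer=1000):  # assumed limit
        self._max_buffer = max_buffer
        self._pending = deque()
        self._send = None  # callable while connected, None while offline

    def on_connect(self, send):
        self._send = send
        self._flush()

    def on_disconnect(self):
        self._send = None

    def send(self, message):
        if len(self._pending) >= self._max_buffer:
            raise RuntimeError("outbound buffer full")
        self._pending.append(message)
        self._flush()

    def _flush(self):
        while self._send is not None and self._pending:
            try:
                self._send(self._pending[0])
            except ConnectionError:
                self._send = None  # keep the message for the next connection
                return
            self._pending.popleft()  # remove only after a successful send


sent = []
sender = BufferedSender()
sender.send("first")            # offline: queued
sender.on_connect(sent.append)  # reconnect: queue drains
sender.send("second")           # online: sent immediately
print(sent)  # ['first', 'second']
```

Bounding the queue turns a long outage into a visible error instead of unbounded memory growth.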

### Troubleshooting

**Connection drops:**
- Implement reconnection logic
- Check network stability
- Verify that the server and any proxies in between support WebSocket
- Review firewall settings

**Message delivery:**
- Implement message acknowledgment
- Handle out-of-order messages
- Buffer during disconnection
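
JSON-RPC ids give a simple basis for both acknowledgment and ordering: match each response to its request by `id` rather than by arrival order. The `RequestTracker` class below is a hypothetical sketch of that bookkeeping.

```python
import itertools


class RequestTracker:
    """Hypothetical tracker that treats a response as the acknowledgment."""

    def __init__(self):
        self._ids = itertools.count(1)
        self._pending = {}

    def start(self, method, params=None):
        request = {"jsonrpc": "2.0", "id": next(self._ids), "method": method}
        if params is not None:
            request["params"] = params
        self._pending[request["id"]] = request
        return request

    def resolve(self, response):
        """Return the matching request, or None for duplicate or unknown ids."""
        return self._pending.pop(response.get("id"), None)

    def unacknowledged(self):
        """Requests still waiting for a response, oldest first."""
        return list(self._pending.values())


tracker = RequestTracker()
tracker.start("tools/list")
tracker.start("ping")
# The reply to the second request arrives first.
matched = tracker.resolve({"jsonrpc": "2.0", "id": 2, "result": {}})
print(matched["method"])  # ping
```

After a reconnect, `unacknowledged()` lists candidates to resend; skip any that are not safe to repeat.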

## Comparison Matrix

| Feature | stdio | SSE | HTTP | WebSocket |
|---------|-------|-----|------|-----------|
| **Transport** | Process | HTTP/SSE | HTTP | WebSocket |
| **Direction** | Bidirectional | Server→Client | Request/Response | Bidirectional |
| **State** | Stateful | Stateful | Stateless | Stateful |
| **Auth** | Env vars | OAuth/Headers | Headers | Headers |
| **Use Case** | Local tools | Cloud services | REST APIs | Real-time |
| **Latency** | Lowest | Medium | Medium | Low |
| **Setup** | Easy | Medium | Easy | Medium |
| **Reconnect** | Process respawn | Automatic | N/A | Automatic |

## Choosing the Right Type

**Use stdio when:**
- Running local tools or custom servers
- You need the lowest latency
- Working with file systems or local databases
- Distributing the server with your plugin

**Use SSE when:**
- Connecting to hosted services
- Need OAuth authentication
- Using official MCP servers (Asana, GitHub)
- Want automatic reconnection

**Use HTTP when:**
- Integrating with REST APIs
- Need stateless interactions
- Using token-based auth
- Simple request/response pattern

**Use WebSocket when:**
- You need real-time updates
- Building collaborative features
- Low latency is critical
- Bidirectional streaming is required

## Migration Between Types

### From stdio to SSE

**Before (stdio):**
```json
{
  "local-server": {
    "command": "node",
    "args": ["server.js"]
  }
}
```

**After (SSE - deploy server):**
```json
{
  "hosted-server": {
    "type": "sse",
    "url": "https://mcp.example.com/sse"
  }
}
```

### From HTTP to WebSocket

**Before (HTTP):**
```json
{
  "api": {
    "type": "http",
    "url": "https://api.example.com/mcp"
  }
}
```

**After (WebSocket):**
```json
{
  "realtime": {
    "type": "ws",
    "url": "wss://api.example.com/ws"
  }
}
```

Benefits: real-time updates, lower latency, and bidirectional communication. The server must expose a WebSocket endpoint; changing the client config alone is not enough.

## Advanced Configuration

### Multiple Servers

Combine different types:

```json
{
  "local-db": {
    "command": "node",
    "args": ["${CLAUDE_PLUGIN_ROOT}/servers/local-db.js", "--db-path", "${CLAUDE_PLUGIN_DATA}/data.db"]
  },
  "cloud-api": {
    "type": "sse",
    "url": "https://mcp.example.com/sse"
  },
  "internal-service": {
    "type": "http",
    "url": "https://api.example.com/mcp",
    "headers": {
      "Authorization": "Bearer ${API_TOKEN}"
    }
  }
}
```

`${CLAUDE_PLUGIN_DATA}` is one folder per plugin, shared by all projects. It survives plugin updates; `${CLAUDE_PLUGIN_ROOT}` does not, so don't store data there.
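
A server like `local-db` can stay unaware of either variable by taking the path from `--db-path`. The sketch below shows the idea in Python with SQLite (the config above uses Node); `open_database` and the `notes` table are hypothetical, and a temporary folder stands in for `${CLAUDE_PLUGIN_DATA}`.

```python
import argparse
import sqlite3
import tempfile
from pathlib import Path


def open_database(argv):
    """Hypothetical startup step: open the database named by --db-path."""
    parser = argparse.ArgumentParser()
    parser.add_argument("--db-path", required=True, type=Path)
    args = parser.parse_args(argv)
    # Create the folder on first run in case it does not exist yet.
    args.db_path.parent.mkdir(parents=True, exist_ok=True)
    conn = sqlite3.connect(str(args.db_path))
    conn.execute("CREATE TABLE IF NOT EXISTS notes (body TEXT)")  # assumed schema
    return conn


with tempfile.TemporaryDirectory() as data_dir:  # stand-in for the data folder
    argv = ["--db-path", str(Path(data_dir) / "data.db")]
    conn = open_database(argv)
    conn.execute("INSERT INTO notes VALUES ('kept')")
    conn.commit()
    conn.close()

    # A second start, such as after a plugin update, sees the same data.
    conn = open_database(argv)
    rows = conn.execute("SELECT body FROM notes").fetchall()
    conn.close()

print(rows)  # [('kept',)]
```

Because the folder is shared by all projects, add a project column or a per-project file name if data must stay separate.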

### Conditional Configuration

Use environment variables to switch servers:

```json
{
  "api": {
    "type": "http",
    "url": "${API_URL}",
    "headers": {
      "Authorization": "Bearer ${API_TOKEN}"
    }
  }
}
```

Set a different value in each environment:
- Dev: `API_URL=http://localhost:8080/mcp`
- Prod: `API_URL=https://api.example.com/mcp`
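
To preview what a config resolves to in each environment, you can expand the placeholders yourself. This sketch approximates `${VAR}` substitution and is not Claude Code's implementation; the `expand` helper and the `dev-token` value are assumptions, and default-value syntax is not handled.

```python
import re

PLACEHOLDER = re.compile(r"\$\{([A-Za-z_][A-Za-z0-9_]*)\}")


def expand(value, env):
    """Hypothetical preview: replace ${VAR} in strings, recursing into dicts and lists."""
    if isinstance(value, str):
        # env[...] raises KeyError, so an unset variable fails loudly.
        return PLACEHOLDER.sub(lambda match: env[match.group(1)], value)
    if isinstance(value, dict):
        return {key: expand(item, env) for key, item in value.items()}
    if isinstance(value, list):
        return [expand(item, env) for item in value]
    return value


config = {
    "api": {
        "type": "http",
        "url": "${API_URL}",
        "headers": {"Authorization": "Bearer ${API_TOKEN}"},
    }
}
dev_env = {"API_URL": "http://localhost:8080/mcp", "API_TOKEN": "dev-token"}
resolved = expand(config, dev_env)
print(resolved["api"]["url"])  # http://localhost:8080/mcp
```

Pass `os.environ` as `env` to check the current shell.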

## Security Considerations

### stdio Security

- Validate command paths
- Don't execute user-provided commands
- Limit environment variable access
- Restrict file system access
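
A sketch of two of these controls inside a stdio server: confining file access to one root and passing only allowlisted variables to subprocesses. `resolve_inside`, `filtered_env`, and the allowlist contents are assumptions for illustration.

```python
import tempfile
from pathlib import Path

ALLOWED_ENV = {"PATH", "LOG_LEVEL"}  # assumed allowlist


def resolve_inside(root, requested):
    """Hypothetical guard: return the resolved path only if it stays under root."""
    base = Path(root).resolve()
    # resolve() collapses ".." and follows symlinks before the check.
    target = (base / requested).resolve()
    try:
        target.relative_to(base)
    except ValueError:
        raise PermissionError(f"path escapes allowed root: {requested}") from None
    return target


def filtered_env(env):
    """Keep only allowlisted variables, for use as a subprocess environment."""
    return {key: value for key, value in env.items() if key in ALLOWED_ENV}


with tempfile.TemporaryDirectory() as root:
    allowed = resolve_inside(root, "notes/today.txt").name
    try:
        resolve_inside(root, "../outside.txt")
        blocked = False
    except PermissionError:
        blocked = True

print(allowed, blocked)  # today.txt True
```

Checking after `resolve()` matters: a string prefix test on the raw input misses `..` segments and symlinks.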

### Network Security

- Always use HTTPS/WSS
- Validate SSL certificates
- Don't skip certificate verification
- Use secure token storage
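
A minimal sketch of a URL check for configs, plus a TLS context that keeps verification on. `is_acceptable_url` and its loopback exception for local development are assumptions, not rules enforced by Claude Code.

```python
import ssl
from urllib.parse import urlsplit

LOOPBACK_HOSTS = {"localhost", "127.0.0.1", "::1"}  # assumed dev-only exception


def is_acceptable_url(url):
    """Hypothetical check: require TLS unless the host is loopback."""
    parts = urlsplit(url)
    if parts.scheme in {"https", "wss"}:
        return True
    return parts.scheme in {"http", "ws"} and parts.hostname in LOOPBACK_HOSTS


# The default context verifies certificates and hostnames; leave both enabled.
tls_context = ssl.create_default_context()

print(is_acceptable_url("http://localhost:8080/mcp"))   # True
print(is_acceptable_url("http://api.example.com/mcp"))  # False
```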

### Token Management

- Never hardcode tokens
- Use environment variables
- Rotate tokens regularly
- Implement token refresh
- Document the required scopes
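
A simple lint can catch hardcoded tokens before a plugin is published. This heuristic sketch flags sensitive-looking keys whose value has no `${...}` placeholder; `find_hardcoded_secrets`, the key pattern, and the sample values are assumptions, and it does not replace a dedicated secret scanner.

```python
import re

# Assumed pattern for key names that usually hold credentials.
SENSITIVE_KEY = re.compile(r"authorization|token|secret|password|api[-_]?key", re.IGNORECASE)


def find_hardcoded_secrets(servers):
    """Hypothetical lint: list sensitive headers/env entries with literal values."""
    findings = []
    for name, server in servers.items():
        for section in ("headers", "env"):
            for key, value in server.get(section, {}).items():
                if SENSITIVE_KEY.search(key) and "${" not in value:
                    findings.append(f"{name}.{section}.{key}")
    return findings


servers = {
    "good": {"headers": {"Authorization": "Bearer ${API_TOKEN}"}},
    "bad": {"env": {"API_KEY": "not-a-real-key", "LOG_LEVEL": "debug"}},
}
print(find_hardcoded_secrets(servers))  # ['bad.env.API_KEY']
```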

## Conclusion

Choose the MCP server type based on your use case:
- **stdio** for local, custom, or NPM-packaged servers
- **SSE** for hosted services with OAuth
- **HTTP** for REST APIs with token auth
- **WebSocket** for real-time bidirectional communication

Test thoroughly and handle errors gracefully for robust MCP integration.
