# Using MCP Tools in Commands and Agents

How to name, allow, call, and test MCP tools in Claude Code plugin commands and agents.

## Overview

Once a plugin's MCP server is configured, each of its tools becomes available under a name of the form `mcp__plugin_<plugin-name>_<server-name>__<tool-name>`. Use these tools in commands and agents the same way you use built-in Claude Code tools.

## Tool Naming Convention

### Format

```
mcp__plugin_<plugin-name>_<server-name>__<tool-name>
```

### Examples

**Asana plugin with asana server:**
- `mcp__plugin_asana_asana__asana_create_task`
- `mcp__plugin_asana_asana__asana_search_tasks`
- `mcp__plugin_asana_asana__asana_get_project`

**Custom plugin with database server:**
- `mcp__plugin_myplug_database__query`
- `mcp__plugin_myplug_database__execute`
- `mcp__plugin_myplug_database__list_tables`
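
The single and double underscores are easy to mix up, so here is a minimal TypeScript sketch of how the parts join. `mcpToolName` is a hypothetical helper, not part of Claude Code, and it assumes the names are used as-is with no character normalization.

```typescript
// Hypothetical helper. Assumes names need no normalization.
function mcpToolName(plugin: string, server: string, tool: string): string {
  // One underscore joins plugin and server; two precede the tool name.
  return `mcp__plugin_${plugin}_${server}__${tool}`;
}

console.log(mcpToolName("myplug", "database", "query"));
// mcp__plugin_myplug_database__query
```

When writing real configuration, copy the name from `/mcp` rather than building it by hand.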

### Discovering Tool Names

**Run the `/mcp` command inside a Claude Code session (not in your shell):**
```
/mcp
```

This shows:
- All available MCP servers
- Tools provided by each server
- Tool schemas and descriptions
- Full tool names for use in configuration

## Using Tools in Commands

### Pre-Allowing Tools

List the MCP tools a command needs under `allowed-tools` in its frontmatter so it can call them without a permission prompt:

```markdown
---
description: Create a new Asana task
allowed-tools: [
  "mcp__plugin_asana_asana__asana_create_task"
]
---

# Create Task Command

To create a task:
1. Gather task details from user
2. Use mcp__plugin_asana_asana__asana_create_task with the details
3. Confirm creation to user
```

### Multiple Tools

```markdown
---
allowed-tools: [
  "mcp__plugin_asana_asana__asana_create_task",
  "mcp__plugin_asana_asana__asana_search_tasks",
  "mcp__plugin_asana_asana__asana_get_project"
]
---
```

### Wildcard (Use Sparingly)

```markdown
---
allowed-tools: ["mcp__plugin_asana_asana__*"]
---
```

**Caution:** Use a wildcard only if the command needs every tool on the server. It also covers destructive tools and any tools the server adds later.
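
A rough sketch of how far a trailing wildcard reaches, assuming it acts as a prefix match. `isPreAllowed` and the `asana_delete_task` tool name are hypothetical, and this is not Claude Code's actual matching code.

```typescript
// Hypothetical approximation. Assumes "*" appears only at the end of an entry.
function isPreAllowed(tool: string, allowed: string[]): boolean {
  return allowed.some((entry) =>
    entry.endsWith("*")
      ? tool.startsWith(entry.slice(0, -1)) // prefix match
      : tool === entry // exact match
  );
}

// Hypothetical destructive tool on the same server.
const deleteTool = "mcp__plugin_asana_asana__asana_delete_task";

console.log(isPreAllowed(deleteTool, ["mcp__plugin_asana_asana__*"])); // true
console.log(
  isPreAllowed(deleteTool, ["mcp__plugin_asana_asana__asana_create_task"])
); // false
```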

### Tool Usage in Command Instructions

**Example command:**
```markdown
---
description: Search and create Asana tasks
allowed-tools: [
  "mcp__plugin_asana_asana__asana_search_tasks",
  "mcp__plugin_asana_asana__asana_create_task"
]
---

# Asana Task Management

## Searching Tasks

To search for tasks:
1. Use mcp__plugin_asana_asana__asana_search_tasks
2. Provide search filters (assignee, project, etc.)
3. Display results to user

## Creating Tasks

To create a task:
1. Gather task details:
   - Title (required)
   - Description
   - Project
   - Assignee
   - Due date
2. Use mcp__plugin_asana_asana__asana_create_task
3. Show confirmation with task link
```

## Using Tools in Agents

### Agent Configuration

Agents can use MCP tools autonomously without pre-allowing them:

```markdown
---
name: asana-status-updater
description: This agent should be used when the user asks to "update Asana status", "generate project report", or "sync Asana tasks"
model: inherit
color: blue
---

## Role

Autonomous agent for generating Asana project status reports.

## Process

1. **Query tasks**: Use mcp__plugin_asana_asana__asana_search_tasks to get all tasks
2. **Analyze progress**: Calculate completion rates and identify blockers
3. **Generate report**: Create formatted status update
4. **Update Asana**: Use mcp__plugin_asana_asana__asana_create_comment to post report

## Available Tools

The agent has access to all Asana MCP tools without pre-approval.
```

### Agent Tool Access

Agents have broader tool access than commands:
- Can use any tool Claude determines is necessary
- Don't need pre-allowed lists
- Should document which tools they typically use

## Tool Call Patterns

### Pattern 1: Simple Tool Call

Single tool call with validation:

```markdown
Steps:
1. Validate that the user provided the required fields
2. Call mcp__plugin_api_server__create_item with validated data
3. Check for errors
4. Display confirmation
```

### Pattern 2: Sequential Tools

Chain tool calls when each one depends on the previous result:

```markdown
Steps:
1. Search for existing items: mcp__plugin_api_server__search
2. If not found, create new: mcp__plugin_api_server__create
3. Add metadata: mcp__plugin_api_server__update_metadata
4. Return final item ID
```
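
Claude follows these steps directly from the prompt, but the control flow can be sketched in TypeScript. The `callTool` function, the input fields, and the `{ id }` response shape are assumptions made for illustration.

```typescript
// Hypothetical stand-in for an MCP tool invocation.
type CallTool = (name: string, input: Record<string, unknown>) => Promise<unknown>;

interface Item {
  id: string; // assumed response shape
}

async function findOrCreate(
  callTool: CallTool,
  title: string,
  metadata: Record<string, string>
): Promise<string> {
  const found = (await callTool("mcp__plugin_api_server__search", {
    query: title,
  })) as Item[];

  // Reuse the first match; create only when the search came back empty.
  const item =
    found.length > 0
      ? found[0]
      : ((await callTool("mcp__plugin_api_server__create", { title })) as Item);

  await callTool("mcp__plugin_api_server__update_metadata", {
    id: item.id,
    metadata,
  });
  return item.id;
}
```

Searching first avoids creating a duplicate when the command is run twice.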

### Pattern 3: Batch Operations

Call the same tool once per item:

```markdown
Steps:
1. Get list of items to process
2. For each item:
   - Call mcp__plugin_api_server__update_item
   - Track success/failure
3. Report results summary
```
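
A minimal sketch of this loop, assuming a hypothetical `callTool` function that throws when a call fails and an `id` input field. The point is that one failure is recorded rather than stopping the batch.

```typescript
// Hypothetical stand-in for an MCP tool invocation; assumed to throw on failure.
type CallTool = (name: string, input: Record<string, unknown>) => Promise<unknown>;

async function updateAll(callTool: CallTool, ids: string[]) {
  const succeeded: string[] = [];
  const failed: { id: string; reason: string }[] = [];

  for (const id of ids) {
    try {
      await callTool("mcp__plugin_api_server__update_item", { id });
      succeeded.push(id);
    } catch (err) {
      // Record the failure and continue with the next item.
      failed.push({ id, reason: err instanceof Error ? err.message : String(err) });
    }
  }
  return { succeeded, failed };
}
```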

### Pattern 4: Error Handling

Retry transient failures, then tell the user what went wrong:

```markdown
Steps:
1. Try to call mcp__plugin_api_server__get_data
2. If error (rate limit, network, etc.):
   - Wait and retry (max 3 attempts)
   - If still failing, inform user
   - Suggest checking configuration
3. On success, process data
```
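
The retry step can be sketched as follows. `withRetry` and `isTransient` are hypothetical names, and the exponential backoff with a 500 ms base delay is an assumed choice; the steps only call for a wait and a limit of three attempts.

```typescript
// Hypothetical helper: retries transient errors up to maxAttempts total tries.
async function withRetry<T>(
  operation: () => Promise<T>,
  isTransient: (err: unknown) => boolean,
  maxAttempts = 3,
  baseDelayMs = 500 // assumed starting delay
): Promise<T> {
  for (let attempt = 1; ; attempt++) {
    try {
      return await operation();
    } catch (err) {
      // Give up on the last attempt, or at once if retrying cannot help.
      if (attempt >= maxAttempts || !isTransient(err)) throw err;
      // Double the wait after each failed attempt.
      const delayMs = baseDelayMs * 2 ** (attempt - 1);
      await new Promise((resolve) => setTimeout(resolve, delayMs));
    }
  }
}
```

Rate limits and network errors are worth retrying. Authentication and validation errors usually fail the same way each time, so report them immediately.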

## Tool Parameters

### Understanding Tool Schemas

Each MCP tool has a JSON Schema (`inputSchema`) that defines its parameters and marks which are required. View it with `/mcp`.

**Example schema:**
```json
{
  "name": "asana_create_task",
  "description": "Create a new Asana task",
  "inputSchema": {
    "type": "object",
    "properties": {
      "name": {
        "type": "string",
        "description": "Task title"
      },
      "notes": {
        "type": "string",
        "description": "Task description"
      },
      "workspace": {
        "type": "string",
        "description": "Workspace GID"
      }
    },
    "required": ["name", "workspace"]
  }
}
```
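
The `required` array tells a command which values it must collect before calling the tool. This sketch uses a hypothetical `missingRequired` helper that checks presence only; it is not a full JSON Schema validator.

```typescript
// Only the part of inputSchema that this check reads.
interface InputSchema {
  required?: string[];
}

// Hypothetical helper: lists required keys that have no value yet.
function missingRequired(
  schema: InputSchema,
  input: Record<string, unknown>
): string[] {
  return (schema.required ?? []).filter((key) => input[key] === undefined);
}

const schema: InputSchema = { required: ["name", "workspace"] };
console.log(missingRequired(schema, { name: "Review PR #123" }).join(", "));
// workspace
```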

### Calling Tools with Parameters

Claude automatically structures tool calls based on schema:

```typescript
// Claude generates this internally
{
  toolName: "mcp__plugin_asana_asana__asana_create_task",
  input: {
    name: "Review PR #123",
    notes: "Code review for new feature",
    workspace: "12345",
    assignee: "67890",
    due_on: "2025-01-15"
  }
}
```

### Parameter Validation

**In commands, validate before calling:**

```markdown
Steps:
1. Check required parameters:
   - Title is not empty
   - Workspace ID is provided
   - Due date is in a valid format (YYYY-MM-DD)
2. If validation fails, ask the user for the missing or corrected data
3. If validation passes, call MCP tool
4. Handle tool errors gracefully
```
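
The checks in step 1 might look like this sketch. `TaskDraft`, its field names, and the message text are hypothetical, and the due date is assumed to be optional.

```typescript
// Hypothetical shape for the values gathered from the user.
interface TaskDraft {
  title: string;
  workspaceId: string;
  dueDate?: string; // assumed optional
}

function isValidDate(value: string): boolean {
  if (!/^\d{4}-\d{2}-\d{2}$/.test(value)) return false;
  const parsed = new Date(`${value}T00:00:00Z`);
  // The round trip rejects well-formed but impossible dates such as 2025-02-30.
  return !Number.isNaN(parsed.getTime()) && parsed.toISOString().slice(0, 10) === value;
}

// Returns every problem at once so the user is asked only one time.
function validateTask(draft: TaskDraft): string[] {
  const problems: string[] = [];
  if (draft.title.trim() === "") problems.push("Title is empty");
  if (draft.workspaceId.trim() === "") problems.push("Workspace ID is missing");
  if (draft.dueDate !== undefined && !isValidDate(draft.dueDate)) {
    problems.push("Due date must be a real date in YYYY-MM-DD format");
  }
  return problems;
}
```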

## Response Handling

### Success Responses

```markdown
Steps:
1. Call MCP tool
2. On success:
   - Extract relevant data from response
   - Format for user display
   - Provide confirmation message
   - Include relevant links or IDs
```
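
MCP tool results carry a `content` array and an optional `isError` flag. This sketch turns one into a confirmation message, assuming the server returns JSON text with hypothetical `id`, `name`, and `url` fields.

```typescript
// Simplified view of an MCP tool result (text content only).
interface ToolResult {
  content: { type: string; text?: string }[];
  isError?: boolean;
}

function formatConfirmation(result: ToolResult): string {
  const text = result.content.find((part) => part.type === "text")?.text;
  if (result.isError || text === undefined) {
    throw new Error("Tool result contained no task data");
  }
  // Assumption: the text is JSON with these hypothetical fields.
  const task = JSON.parse(text) as { id: string; name: string; url: string };
  return `Created "${task.name}" (ID ${task.id}): ${task.url}`;
}
```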

### Error Responses

```markdown
Steps:
1. Call MCP tool
2. On error:
   - Check error type (auth, rate limit, validation, etc.)
   - Provide helpful error message
   - Suggest remediation steps
   - Don't expose internal error details to user
```
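
One way to map an error type to a remediation, sketched under the assumption that the failure exposes an HTTP-style status code. Servers report errors differently, so `describeError` and its wording are hypothetical.

```typescript
// Hypothetical mapping. Assumes an HTTP-style status code is available.
function describeError(status: number): string {
  switch (status) {
    case 401:
    case 403:
      return "Access was denied. Check that you are logged in and have permission.";
    case 429:
      return "The service is rate limiting requests. Wait a moment and try again.";
    case 400:
    case 422:
      return "The request was rejected. Check the values you provided.";
    default:
      // Keep raw details out of the user-facing text.
      return "The request failed. Run `claude --debug` for details.";
  }
}
```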

### Partial Success

```markdown
Steps:
1. Run the batch operation (multiple MCP calls)
2. Track successes and failures separately
3. Report summary:
   - "Successfully processed 8 of 10 items"
   - "Failed items: [item1, item2] due to [reason]"
   - Suggest retry or manual intervention
```
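
A small sketch of the summary in step 3, grouping failed items by reason. The `Failure` type, `summarize`, and the sample reason are hypothetical.

```typescript
// Hypothetical record of one failed call.
interface Failure {
  id: string;
  reason: string;
}

function summarize(total: number, failures: Failure[]): string {
  const lines = [`Successfully processed ${total - failures.length} of ${total} items`];

  // Group IDs that failed for the same reason onto one line.
  const byReason = new Map<string, string[]>();
  for (const { id, reason } of failures) {
    byReason.set(reason, [...(byReason.get(reason) ?? []), id]);
  }
  byReason.forEach((ids, reason) => {
    lines.push(`Failed items: ${ids.join(", ")} due to ${reason}`);
  });

  if (failures.length > 0) lines.push("Retry these items or update them manually.");
  return lines.join("\n");
}

console.log(
  summarize(10, [
    { id: "item1", reason: "rate limit" },
    { id: "item2", reason: "rate limit" },
  ])
);
// Successfully processed 8 of 10 items
// Failed items: item1, item2 due to rate limit
// Retry these items or update them manually.
```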

## Performance Optimization

### Batching Requests

**Good: Single query with filters**
```markdown
Steps:
1. Call mcp__plugin_api_server__search with filters:
   - project_id: "123"
   - status: "active"
   - limit: 100
2. Process all results
```

**Avoid: Many individual queries**
```markdown
Steps:
1. For each item ID:
   - Call mcp__plugin_api_server__get_item
   - Process item
```
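
The difference is the number of round trips: one for the filtered search versus one per item. A sketch of both, assuming a hypothetical `callTool` function and an `id` input for `get_item`:

```typescript
// Hypothetical stand-in for an MCP tool invocation.
type CallTool = (name: string, input: Record<string, unknown>) => Promise<unknown>;

// One call, regardless of how many items match (up to the limit).
async function fetchFiltered(callTool: CallTool): Promise<unknown[]> {
  return (await callTool("mcp__plugin_api_server__search", {
    project_id: "123",
    status: "active",
    limit: 100,
  })) as unknown[];
}

// One call per ID.
async function fetchOneByOne(callTool: CallTool, ids: string[]): Promise<unknown[]> {
  const items: unknown[] = [];
  for (const id of ids) {
    items.push(await callTool("mcp__plugin_api_server__get_item", { id }));
  }
  return items;
}
```

If more items match than `limit` allows, the search needs paging, provided the tool supports it.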

### Caching Results

```markdown
Steps:
1. Call expensive MCP operation: mcp__plugin_api_server__analyze
2. Keep the results for reuse
3. Use the cached results for subsequent operations
4. Re-fetch only if the underlying data changes
```
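
The same idea can be sketched as memoization keyed on tool name and input; `callTool` and `createCachedCaller` are hypothetical, and the key assumes input properties are always given in the same order.

```typescript
// Hypothetical stand-in for an MCP tool invocation.
type CallTool = (name: string, input: Record<string, unknown>) => Promise<unknown>;

function createCachedCaller(callTool: CallTool) {
  const cache = new Map<string, Promise<unknown>>();

  return {
    call(name: string, input: Record<string, unknown>): Promise<unknown> {
      // Assumes consistent property order in input.
      const key = `${name}:${JSON.stringify(input)}`;
      let pending = cache.get(key);
      if (!pending) {
        pending = callTool(name, input).catch((err) => {
          cache.delete(key); // do not cache failures
          throw err;
        });
        cache.set(key, pending);
      }
      return pending;
    },
    // Call this after any operation that changes the underlying data.
    invalidate(): void {
      cache.clear();
    },
  };
}
```

Cache only read operations; caching a create or update call would skip the write.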

### Parallel Tool Calls

When calls don't depend on each other's results, make them in parallel:

```markdown
Steps:
1. Make parallel calls (Claude handles this automatically):
   - mcp__plugin_api_server__get_project
   - mcp__plugin_api_server__get_users
   - mcp__plugin_api_server__get_tags
2. Wait for all to complete
3. Combine results
```
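
The start, wait, and combine steps correspond roughly to `Promise.all`. This is an analogy rather than how Claude schedules calls; `callTool` and the `project_id` input for these tools are assumptions.

```typescript
// Hypothetical stand-in for an MCP tool invocation.
type CallTool = (name: string, input: Record<string, unknown>) => Promise<unknown>;

async function loadProjectOverview(callTool: CallTool, projectId: string) {
  const input = { project_id: projectId }; // assumed input shape

  // All three calls start before any of them is awaited.
  const [project, users, tags] = await Promise.all([
    callTool("mcp__plugin_api_server__get_project", input),
    callTool("mcp__plugin_api_server__get_users", input),
    callTool("mcp__plugin_api_server__get_tags", input),
  ]);

  return { project, users, tags };
}
```

Total wait time is close to the slowest call instead of the sum of all three. `Promise.all` rejects as soon as one call fails, which suits cases where every result is needed.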

## Integration Best Practices

### User Experience

**Provide feedback:**
```markdown
Steps:
1. Inform user: "Searching Asana tasks..."
2. Call mcp__plugin_asana_asana__asana_search_tasks
3. Show progress: "Found 15 tasks, analyzing..."
4. Present results
```

**Handle long operations:**
```markdown
Steps:
1. Warn user: "This may take a minute..."
2. Break into smaller steps with updates
3. Show incremental progress
4. Give a final summary when complete
```

### Error Messages

**Good error messages:**
```
❌ "Could not create task. Please check:
   1. You're logged into Asana
   2. You have access to workspace 'Engineering'
   3. The project 'Q1 Goals' exists"
```

**Poor error messages:**
```
❌ "Error: MCP tool returned 403"
```

### Documentation

**Document MCP tool usage in the command:**
```markdown
## MCP Tools Used

This command uses the following Asana MCP tools:
- **asana_search_tasks**: Search for tasks matching criteria
- **asana_create_task**: Create new task with details
- **asana_update_task**: Update existing task properties

Ensure you're authenticated to Asana before running this command.
```

## Testing Tool Usage

### Local Testing

1. **Configure MCP server** in `.mcp.json`
2. **Install plugin locally** in `.claude-plugin/`
3. **Verify tools available** with `/mcp`
4. **Test command** that uses tools
5. **Check debug output**: `claude --debug`

### Test Scenarios

**Test successful calls:**
```markdown
Steps:
1. Create test data in external service
2. Run command that queries this data
3. Verify that the correct results are returned
```

**Test error cases:**
```markdown
Steps:
1. Test with missing authentication
2. Test with invalid parameters
3. Test with non-existent resources
4. Verify graceful error handling
```

**Test edge cases:**
```markdown
Steps:
1. Test with empty results
2. Test with maximum results
3. Test with special characters
4. Test with concurrent access
```

## Common Patterns

### Pattern: CRUD Operations

```markdown
---
allowed-tools: [
  "mcp__plugin_api_server__create_item",
  "mcp__plugin_api_server__read_item",
  "mcp__plugin_api_server__update_item",
  "mcp__plugin_api_server__delete_item"
]
---

# Item Management

## Create
Use create_item with required fields...

## Read
Use read_item with item ID...

## Update
Use update_item with item ID and changes...

## Delete
Use delete_item with item ID (ask for confirmation first)...
```

### Pattern: Search and Process

```markdown
Steps:
1. **Search**: mcp__plugin_api_server__search with filters
2. **Filter**: Apply additional local filtering if needed
3. **Transform**: Process each result
4. **Present**: Format and display to user
```

### Pattern: Multi-Step Workflow

```markdown
Steps:
1. **Setup**: Gather all required information
2. **Validate**: Check data completeness
3. **Execute**: Chain of MCP tool calls:
   - Create parent resource
   - Create child resources
   - Link resources together
   - Add metadata
4. **Verify**: Confirm all steps succeeded
5. **Report**: Provide summary to user
```
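
A chain like this can fail partway and leave resources behind, so the report should say what already exists. A sketch of the Execute step, assuming a hypothetical `callTool` that throws on failure, a hypothetical `link_items` tool, and `{ id }` responses:

```typescript
// Hypothetical stand-in for an MCP tool invocation; assumed to throw on failure.
type CallTool = (name: string, input: Record<string, unknown>) => Promise<unknown>;

async function runWorkflow(callTool: CallTool, parent: string, children: string[]) {
  const prefix = "mcp__plugin_api_server__";
  const created: string[] = []; // IDs to report even if a later step fails

  const create = async (title: string): Promise<string> => {
    const item = (await callTool(`${prefix}create_item`, { title })) as { id: string };
    created.push(item.id);
    return item.id;
  };

  try {
    const parentId = await create(parent);
    for (const title of children) {
      const childId = await create(title);
      // link_items is a hypothetical tool name.
      await callTool(`${prefix}link_items`, { parentId, childId });
    }
    await callTool(`${prefix}update_metadata`, {
      id: parentId,
      metadata: { childCount: children.length },
    });
    return { ok: true, created, error: "" };
  } catch (err) {
    const error = err instanceof Error ? err.message : String(err);
    return { ok: false, created, error };
  }
}
```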

## Troubleshooting

### Tools Not Available

**Check:**
- MCP server is configured correctly
- Server is connected (see `/mcp`)
- Tool names match exactly (case-sensitive)
- Claude Code was restarted after config changes
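
To tell a capitalization typo from a missing tool, compare the configured name against the names copied from `/mcp`. `checkToolName` is a hypothetical helper for illustration.

```typescript
// Hypothetical helper. `available` holds tool names copied from /mcp.
function checkToolName(configured: string, available: string[]): string {
  if (available.includes(configured)) return "ok";

  // A match that ignores case points to a capitalization typo.
  const lower = configured.toLowerCase();
  const nearMatch = available.find((name) => name.toLowerCase() === lower);
  return nearMatch ? `case mismatch, use ${nearMatch}` : "not found";
}

const available = ["mcp__plugin_myplug_database__query"];
console.log(checkToolName("mcp__plugin_myplug_Database__query", available));
// case mismatch, use mcp__plugin_myplug_database__query
```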

### Tool Calls Failing

**Check:**
- Authentication is valid
- Parameters match the tool schema
- All required parameters are provided
- `claude --debug` logs for the underlying error

### Performance Issues

**Check:**
- Queries are batched instead of made one item at a time
- Results are cached when appropriate
- No unnecessary tool calls are made
- Independent calls run in parallel

## Conclusion

Effective MCP tool usage requires:
1. **Understanding tool schemas** via `/mcp`
2. **Pre-allowing tools** in commands appropriately
3. **Handling errors gracefully**
4. **Optimizing performance** with batching and caching
5. **Providing good UX** with feedback and clear errors
6. **Testing thoroughly** before deployment

Follow these patterns for robust MCP tool integration in your plugin commands and agents.
