---
name: plugin-settings
description: This skill should be used when the user asks about "plugin settings", "store plugin configuration", "user-configurable plugin", ".local.md files", "plugin state files", "read YAML frontmatter", "per-project plugin settings", or wants to make plugin behavior configurable. Documents the .claude/plugin-name.local.md pattern for storing plugin-specific configuration with YAML frontmatter and markdown content.
version: 0.1.0
---

# Plugin Settings Pattern for Claude Code Plugins

## Overview

Plugins can store user-configurable settings and state in `.claude/plugin-name.local.md` files within the project directory. This pattern uses YAML frontmatter for structured configuration and markdown content for prompts or additional context.

**Key characteristics:**
- File location: `.claude/plugin-name.local.md` in project root
- Structure: YAML frontmatter + markdown body
- Purpose: Per-project plugin configuration and state
- Usage: Read from hooks, commands, and agents
- Lifecycle: User-managed (not in git, should be in `.gitignore`)

## File Structure

### Basic Template

```markdown
---
enabled: true
setting1: value1
setting2: value2
numeric_setting: 42
list_setting: ["item1", "item2"]
---

# Additional Context

This markdown body can contain:
- Task descriptions
- Additional instructions
- Prompts to feed back to Claude
- Documentation or notes
```

### Example: Plugin State File

**.claude/my-plugin.local.md:**
```markdown
---
enabled: true
strict_mode: false
max_retries: 3
notification_level: info
coordinator_session: team-leader
---

# Plugin Configuration

This plugin is configured for standard validation mode.
Contact @team-lead with questions.
```

## Reading Settings Files

### From Hooks (Bash Scripts)

**Pattern: Check existence and parse frontmatter**

```bash
#!/bin/bash
set -euo pipefail

# Define state file path
STATE_FILE=".claude/my-plugin.local.md"

# Quick exit if file doesn't exist
if [[ ! -f "$STATE_FILE" ]]; then
  exit 0  # Plugin not configured, skip
fi

# Parse YAML frontmatter (between --- markers)
FRONTMATTER=$(sed -n '/^---$/,/^---$/{ /^---$/d; p; }' "$STATE_FILE")

# Extract individual fields
ENABLED=$(echo "$FRONTMATTER" | grep '^enabled:' | sed 's/enabled: *//' | sed 's/^"\(.*\)"$/\1/')
STRICT_MODE=$(echo "$FRONTMATTER" | grep '^strict_mode:' | sed 's/strict_mode: *//' | sed 's/^"\(.*\)"$/\1/')

# Check if enabled
if [[ "$ENABLED" != "true" ]]; then
  exit 0  # Disabled
fi

# Use configuration in hook logic
if [[ "$STRICT_MODE" == "true" ]]; then
  # Apply strict validation
  : # ... (no-op placeholder; bash rejects an if body that has only comments)
fi
```

See `examples/read-settings-hook.sh` for a complete working example.

### From Commands

Commands can read settings files to customize behavior:

```markdown
---
description: Process data with plugin
allowed-tools: ["Read", "Bash"]
---

# Process Command

Steps:
1. Check if settings exist at `.claude/my-plugin.local.md`
2. Read configuration using Read tool
3. Parse YAML frontmatter to extract settings
4. Apply settings to processing logic
5. Execute with configured behavior
```
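
Because this command allows `Bash`, steps 1-3 could be delegated to a small script whose output Claude then acts on. This is a minimal sketch, assuming flat `key: value` frontmatter; the `print_settings` helper and its `settings=missing` output are hypothetical names.

```bash
#!/bin/bash
set -euo pipefail

# Hypothetical helper: print flat frontmatter fields as key=value lines
print_settings() {
  local file=$1
  if [[ ! -f "$file" ]]; then
    echo "settings=missing"  # Assumed marker telling the command to use defaults
    return 0
  fi
  # Keep only the frontmatter, then rewrite "key: value" as "key=value"
  awk '/^---$/{i++; next} i==1' "$file" |
    sed -n 's/^\([A-Za-z_][A-Za-z0-9_]*\): */\1=/p'
}

print_settings ".claude/my-plugin.local.md"
```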

### From Agents

Agents can reference settings in their instructions:

```markdown
---
name: configured-agent
description: Agent that adapts to project settings
---

Check for plugin settings at `.claude/my-plugin.local.md`.
If present, parse YAML frontmatter and adapt behavior according to:
- enabled: Whether plugin is active
- mode: Processing mode (strict, standard, lenient)
- Additional configuration fields
```

## Parsing Techniques

### Extract Frontmatter

```bash
# Extract everything between --- markers
FRONTMATTER=$(sed -n '/^---$/,/^---$/{ /^---$/d; p; }' "$FILE")
```
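
Hand-edited files may have Windows line endings, no frontmatter at all, or `---` horizontal rules in the body. The sketch below shows one way to handle all three, assuming frontmatter must start on line 1; `extract_frontmatter` is a hypothetical helper name.

```bash
#!/bin/bash
set -euo pipefail

# Hypothetical helper: print the frontmatter of a file, or nothing if it has none
extract_frontmatter() {
  awk '
    { sub(/\r$/, "") }                        # tolerate CRLF line endings
    NR == 1 { if ($0 != "---") exit; next }   # assumed: must open on line 1
    $0 == "---" { exit }                      # stop at the closing marker
    { print }
  ' "$1"
}

# Demo file whose body contains a horizontal rule and a look-alike field
DEMO_FILE=$(mktemp)
trap 'rm -f "$DEMO_FILE"' EXIT
printf '%s\n' '---' 'enabled: true' '---' 'Intro' '---' 'enabled: false' > "$DEMO_FILE"

extract_frontmatter "$DEMO_FILE"  # prints: enabled: true
```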

### Read Individual Fields

**String fields:**
```bash
VALUE=$(echo "$FRONTMATTER" | grep '^field_name:' | sed 's/field_name: *//' | sed 's/^"\(.*\)"$/\1/')
```

**Boolean fields:**
```bash
ENABLED=$(echo "$FRONTMATTER" | grep '^enabled:' | sed 's/enabled: *//')
# Compare: if [[ "$ENABLED" == "true" ]]; then
```

**Numeric fields:**
```bash
MAX=$(echo "$FRONTMATTER" | grep '^max_value:' | sed 's/max_value: *//')
# Use: if [[ $MAX -gt 100 ]]; then
```
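
**List fields:** values such as `list_setting: ["item1", "item2"]` need one more step. This is a minimal sketch, assuming a single-line list whose items contain no commas or embedded quotes; `get_list` is a hypothetical helper, not a full YAML parser.

```bash
#!/bin/bash
set -euo pipefail

# Hypothetical helper: print one list item per line
# Assumes a single-line [a, b] list with no commas inside items
get_list() {
  local frontmatter=$1 key=$2
  printf '%s\n' "$frontmatter" |
    sed -n "s/^${key}: *\[\(.*\)\] *\$/\1/p" |  # keep the text inside [...]
    tr ',' '\n' |                               # one item per line
    sed -e 's/^ *"\{0,1\}//' -e 's/"\{0,1\} *$//' -e '/^$/d'  # trim quotes, drop blanks
}

FRONTMATTER='enabled: true
list_setting: ["item1", "item2"]'

get_list "$FRONTMATTER" list_setting | while IFS= read -r item; do
  echo "item: $item"
done
```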

### Read Markdown Body

Extract the content after the second `---`:

```bash
# Get everything after closing ---
BODY=$(awk '/^---$/{i++; next} i>=2' "$FILE")
```

## Common Patterns

### Pattern 1: Temporarily Active Hooks

Use the settings file to control hook activation:

```bash
#!/bin/bash
STATE_FILE=".claude/security-scan.local.md"

# Quick exit if not configured
if [[ ! -f "$STATE_FILE" ]]; then
  exit 0
fi

# Read enabled flag
FRONTMATTER=$(sed -n '/^---$/,/^---$/{ /^---$/d; p; }' "$STATE_FILE")
ENABLED=$(echo "$FRONTMATTER" | grep '^enabled:' | sed 's/enabled: *//')

if [[ "$ENABLED" != "true" ]]; then
  exit 0  # Disabled
fi

# Run hook logic
# ...
```

**Use case:** Enable/disable hooks without editing hooks.json (requires restart).
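
Flipping the flag can also be scripted. The following sketch rewrites only the frontmatter `enabled:` line, assuming that line already exists; `set_enabled` is a hypothetical helper name.

```bash
#!/bin/bash
set -euo pipefail

# Hypothetical helper: set the frontmatter "enabled" field to the given value
set_enabled() {
  local file=$1 value=$2 tmp
  tmp=$(mktemp "${file}.XXXXXX")  # same directory, so mv is a rename
  awk -v v="$value" '
    /^---$/ { i++ }
    i == 1 && /^enabled:/ { print "enabled: " v; next }  # frontmatter only
    { print }
  ' "$file" > "$tmp"
  mv "$tmp" "$file"
}

# Demo in a throwaway directory
DEMO_DIR=$(mktemp -d)
trap 'rm -rf "$DEMO_DIR"' EXIT
STATE_FILE="$DEMO_DIR/security-scan.local.md"
printf '%s\n' '---' 'enabled: true' '---' 'Scan notes' > "$STATE_FILE"

set_enabled "$STATE_FILE" false
grep '^enabled:' "$STATE_FILE"  # prints: enabled: false
```

Writing to a temporary file and renaming it means a hook running at the same moment reads either the old file or the new one, never a half-written one.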

### Pattern 2: Agent State Management

Store agent-specific state and configuration:

**.claude/multi-agent-swarm.local.md:**
```markdown
---
agent_name: auth-agent
task_number: 3.5
pr_number: 1234
coordinator_session: team-leader
enabled: true
dependencies: ["Task 3.4"]
---

# Task Assignment

Implement JWT authentication for the API.

**Success Criteria:**
- Authentication endpoints created
- Tests passing
- PR created and CI green
```

Read from hooks to coordinate agents:

```bash
AGENT_NAME=$(echo "$FRONTMATTER" | grep '^agent_name:' | sed 's/agent_name: *//')
COORDINATOR=$(echo "$FRONTMATTER" | grep '^coordinator_session:' | sed 's/coordinator_session: *//')

# Send notification to coordinator
tmux send-keys -t "$COORDINATOR" "Agent $AGENT_NAME completed task" Enter
```

### Pattern 3: Configuration-Driven Behavior

**.claude/my-plugin.local.md:**
```markdown
---
validation_level: strict
max_file_size: 1000000
allowed_extensions: [".js", ".ts", ".tsx"]
enable_logging: true
---

# Validation Configuration

Strict mode enabled for this project.
All writes validated against security policies.
```

Use in hooks or commands:

```bash
LEVEL=$(echo "$FRONTMATTER" | grep '^validation_level:' | sed 's/validation_level: *//')

case "$LEVEL" in
  strict)
    # Apply strict validation
    ;;
  standard)
    # Apply standard validation
    ;;
  lenient)
    # Apply lenient validation
    ;;
esac
```
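
The `max_file_size` and `allowed_extensions` fields could back the `strict` branch. This is a minimal sketch, assuming the size is in bytes and the extension list is a single line of double-quoted items; `check_write` is a hypothetical helper name.

```bash
#!/bin/bash
set -euo pipefail

FRONTMATTER='max_file_size: 1000000
allowed_extensions: [".js", ".ts", ".tsx"]'

MAX_FILE_SIZE=$(echo "$FRONTMATTER" | sed -n 's/^max_file_size: *//p')
ALLOWED=$(echo "$FRONTMATTER" | sed -n 's/^allowed_extensions: *//p')

# Hypothetical helper: return 2 if a write breaks the configured limits
check_write() {
  local path=$1 size=$2          # size is assumed to be in bytes
  local ext=".${path##*.}"       # text after the last dot, with the dot restored
  if [[ "$MAX_FILE_SIZE" =~ ^[0-9]+$ ]] && (( size > MAX_FILE_SIZE )); then
    echo "File too large: $path" >&2
    return 2
  fi
  # Match the extension with its quotes so the comparison is on a whole item
  if [[ "$ALLOWED" != *"\"$ext\""* ]]; then
    echo "Extension not allowed: $path" >&2
    return 2
  fi
}

check_write src/app.ts 2048 && echo "allowed"
check_write setup.py 10 || echo "blocked"
```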

## Creating Settings Files

### From Commands

Commands can create settings files:

```markdown
# Setup Command

Steps:
1. Ask user for configuration preferences
2. Create `.claude/my-plugin.local.md` with YAML frontmatter
3. Set appropriate values based on user input
4. Inform user that settings are saved
5. Remind user to restart Claude Code for hooks to recognize changes
```
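
Steps 2-3 can be sketched as a script the command runs. It assumes the `enabled`, `mode`, and `max_retries` fields and refuses to overwrite an existing file; `create_settings` is a hypothetical helper name.

```bash
#!/bin/bash
set -euo pipefail

# Hypothetical helper: write a new settings file under <root>/.claude/
create_settings() {
  local root=$1 mode=$2 retries=$3
  local file="$root/.claude/my-plugin.local.md"

  # Accept only known values so nothing unexpected lands in the YAML
  case "$mode" in strict|standard|lenient) ;; *) return 1 ;; esac
  [[ "$retries" =~ ^[0-9]+$ ]] || return 1

  if [[ -e "$file" ]]; then
    echo "Settings already exist: $file" >&2
    return 1
  fi

  mkdir -p "$root/.claude"
  cat > "$file" <<EOF
---
enabled: true
mode: $mode
max_retries: $retries
---

# Plugin Configuration
EOF
}

# Demo in a throwaway directory
DEMO_DIR=$(mktemp -d)
trap 'rm -rf "$DEMO_DIR"' EXIT
create_settings "$DEMO_DIR" standard 3
cat "$DEMO_DIR/.claude/my-plugin.local.md"
```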

### Template Generation

Provide a template in the plugin README:

````markdown
## Configuration

Create `.claude/my-plugin.local.md` in your project:

```markdown
---
enabled: true
mode: standard
max_retries: 3
---

# Plugin Configuration

Your settings are active.
```

After creating or editing, restart Claude Code for changes to take effect.
````

## Best Practices

### File Naming

✅ **DO:**
- Use the `.claude/plugin-name.local.md` format
- Match the plugin name exactly
- Use `.local.md` suffix for user-local files

❌ **DON'T:**
- Use a directory other than `.claude/`
- Use inconsistent naming
- Use `.md` without `.local` (the file might be committed)

### Gitignore

Always add these patterns to `.gitignore`:

```gitignore
.claude/*.local.md
.claude/*.local.json
```

Document this in the plugin README.
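
A setup script could also add the entries itself. This minimal sketch appends each pattern only when it is missing, so it can be run repeatedly; `ensure_ignored` is a hypothetical helper name.

```bash
#!/bin/bash
set -euo pipefail

# Hypothetical helper: add the settings patterns to a .gitignore once
ensure_ignored() {
  local gitignore=$1 pattern
  touch "$gitignore"
  # If the last line has no trailing newline, add one before appending
  if [[ -s "$gitignore" && -n "$(tail -c 1 "$gitignore")" ]]; then
    echo >> "$gitignore"
  fi
  for pattern in '.claude/*.local.md' '.claude/*.local.json'; do
    # -x: whole line, -F: literal string (no regex meaning for * and .)
    grep -qxF -- "$pattern" "$gitignore" || printf '%s\n' "$pattern" >> "$gitignore"
  done
}

# Demo in a throwaway directory; the second call changes nothing
DEMO_DIR=$(mktemp -d)
trap 'rm -rf "$DEMO_DIR"' EXIT
ensure_ignored "$DEMO_DIR/.gitignore"
ensure_ignored "$DEMO_DIR/.gitignore"
cat "$DEMO_DIR/.gitignore"
```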

### Defaults

Provide sensible defaults when the settings file doesn't exist:

```bash
if [[ ! -f "$STATE_FILE" ]]; then
  # Use defaults
  ENABLED=true
  MODE=standard
else
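  # Read from file
  FRONTMATTER=$(awk '/^---$/{i++; next} i==1' "$STATE_FILE")
  ENABLED=$(echo "$FRONTMATTER" | sed -n 's/^enabled: *//p')
  MODE=$(echo "$FRONTMATTER" | sed -n 's/^mode: *//p')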
fi
```
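
The file may also exist but omit a field. A per-field fallback covers both cases; this is a minimal sketch assuming flat `key: value` frontmatter, with `get_setting` as a hypothetical helper name.

```bash
#!/bin/bash
set -euo pipefail

# Hypothetical helper: print a field, or the default if the file or field is missing
get_setting() {
  local file=$1 key=$2 default=$3 value=""
  if [[ -f "$file" ]]; then
    value=$(awk '/^---$/{i++; next} i==1' "$file" |
      sed -n "s/^${key}: *//p" |
      sed 's/^"\(.*\)"$/\1/')
  fi
  printf '%s\n' "${value:-$default}"  # an empty value also falls back
}

STATE_FILE=".claude/my-plugin.local.md"
ENABLED=$(get_setting "$STATE_FILE" enabled true)
MODE=$(get_setting "$STATE_FILE" mode standard)
echo "enabled=$ENABLED mode=$MODE"
```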

### Validation

Validate settings values:

```bash
MAX=$(echo "$FRONTMATTER" | grep '^max_value:' | sed 's/max_value: *//')

# Validate numeric range
if ! [[ "$MAX" =~ ^[0-9]+$ ]] || [[ $MAX -lt 1 ]] || [[ $MAX -gt 100 ]]; then
  echo "⚠️  Invalid max_value in settings (must be 1-100)" >&2
  MAX=10  # Use default
fi
```
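
Boolean and fixed-choice fields can follow the same warn-and-fall-back approach. A minimal sketch, using the `strict`/`standard`/`lenient` values from this document; `validate_choice` is a hypothetical helper name.

```bash
#!/bin/bash
set -euo pipefail

# Hypothetical helper: validate_choice <name> <value> <default> <allowed...>
validate_choice() {
  local name=$1 value=$2 default=$3 allowed
  shift 3  # remaining arguments are the allowed values
  for allowed in "$@"; do
    if [[ "$value" == "$allowed" ]]; then
      printf '%s\n' "$value"
      return 0
    fi
  done
  echo "⚠️  Invalid $name in settings (must be one of: $*)" >&2
  printf '%s\n' "$default"
}

MODE=$(validate_choice mode "stricct" standard strict standard lenient)
ENABLED=$(validate_choice enabled "true" false true false)
echo "mode=$MODE enabled=$ENABLED"  # prints: mode=standard enabled=true
```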

### Restart Requirement

**Important:** Settings changes require Claude Code restart.

Document in your README:

```markdown
## Changing Settings

After editing `.claude/my-plugin.local.md`:
1. Save the file
2. Exit Claude Code
3. Restart: `claude` or `cc`
4. New settings will be loaded
```

Hooks cannot be hot-swapped within a session.

## Security Considerations

### Sanitize User Input

When writing settings files from user input:

```bash
# Escape quotes in user input
SAFE_VALUE=$(echo "$USER_INPUT" | sed 's/"/\\"/g')

# Write to file
cat > "$STATE_FILE" <<EOF
---
user_setting: "$SAFE_VALUE"
---
EOF
```

### Validate File Paths

If settings contain file paths:

```bash
FILE_PATH=$(echo "$FRONTMATTER" | grep '^data_file:' | sed 's/data_file: *//')

# Check for path traversal
if [[ "$FILE_PATH" == *".."* ]]; then
  echo "⚠️  Invalid path in settings (path traversal)" >&2
  exit 2
fi
```
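
A string check cannot see symlinks that lead out of the project. One stricter option is to resolve the directory physically and compare it with the project root. This sketch assumes the setting names an existing regular file relative to the root; `path_inside` is a hypothetical helper name.

```bash
#!/bin/bash
set -euo pipefail

# Hypothetical helper: succeed only if <relative path> is a regular file under <root>
path_inside() {
  local root target dir
  [[ "$2" != /* ]] || return 1                     # reject absolute paths
  root=$(cd -P "$1" && pwd -P) || return 1
  target="$root/$2"
  [[ -f "$target" && ! -L "$target" ]] || return 1 # reject symlinked files
  dir=$(cd -P "$(dirname "$target")" && pwd -P) || return 1  # resolve .. and symlinks
  [[ "$dir/" == "$root/"* ]]
}

# Demo: project/link is a symlink to a directory outside the project
DEMO_DIR=$(mktemp -d)
trap 'rm -rf "$DEMO_DIR"' EXIT
mkdir -p "$DEMO_DIR/project/data" "$DEMO_DIR/outside"
touch "$DEMO_DIR/project/data/a.json" "$DEMO_DIR/outside/secret.txt"
ln -s "$DEMO_DIR/outside" "$DEMO_DIR/project/link"

path_inside "$DEMO_DIR/project" data/a.json && echo "accepted"
path_inside "$DEMO_DIR/project" link/secret.txt || echo "rejected"
```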

### Permissions

Settings files should be:
- Readable and writable by the owner only (`chmod 600`)
- Not committed to git
- Not shared between users
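
To avoid a window in which the contents are readable by others, the mode can be restricted before anything is written. A minimal sketch; `write_private` is a hypothetical helper name.

```bash
#!/bin/bash
set -euo pipefail

# Hypothetical helper: write stdin to a file readable and writable by the owner only
write_private() {
  local file=$1
  ( umask 077; touch "$file" )  # a new file is created as 600
  chmod 600 "$file"             # tighten an existing file before writing
  cat > "$file"
}

# Demo in a throwaway directory
DEMO_DIR=$(mktemp -d)
trap 'rm -rf "$DEMO_DIR"' EXIT
printf '%s\n' '---' 'enabled: true' '---' | write_private "$DEMO_DIR/my-plugin.local.md"
ls -l "$DEMO_DIR/my-plugin.local.md"
```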

## Real-World Examples

### multi-agent-swarm Plugin

**.claude/multi-agent-swarm.local.md:**
```markdown
---
agent_name: auth-implementation
task_number: 3.5
pr_number: 1234
coordinator_session: team-leader
enabled: true
dependencies: ["Task 3.4"]
additional_instructions: Use JWT tokens, not sessions
---

# Task: Implement Authentication

Build JWT-based authentication for the REST API.
Coordinate with auth-agent on shared types.
```

**Hook usage (agent-stop-notification.sh):**
- Checks if the file exists (lines 15-18: quick exit if not)
- Parses frontmatter to get `coordinator_session`, `agent_name`, and `enabled`
- Sends notifications to coordinator if enabled
- Allows quick activation/deactivation via `enabled: true/false`
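
The behavior listed above can be sketched as follows. This is an approximation, not the plugin's actual script; `send_to_session` and `notify_coordinator` are hypothetical helpers.

```bash
#!/bin/bash
set -euo pipefail

# Hypothetical wrapper around tmux, kept separate so it is easy to stub out
send_to_session() {
  tmux send-keys -t "$1" "$2" Enter
}

# Hypothetical helper: notify the coordinator if the state file says to
notify_coordinator() {
  local file=$1 fm enabled agent coordinator task pr
  [[ -f "$file" ]] || return 0  # quick exit: not configured

  fm=$(awk '/^---$/{i++; next} i==1' "$file")
  enabled=$(echo "$fm" | sed -n 's/^enabled: *//p')
  agent=$(echo "$fm" | sed -n 's/^agent_name: *//p')
  coordinator=$(echo "$fm" | sed -n 's/^coordinator_session: *//p')
  task=$(echo "$fm" | sed -n 's/^task_number: *//p')
  pr=$(echo "$fm" | sed -n 's/^pr_number: *//p')

  # Skip when disabled or when there is no session to notify
  [[ "$enabled" == "true" && -n "$coordinator" ]] || return 0
  send_to_session "$coordinator" "🤖 Agent ${agent} (Task ${task}, PR #${pr}) is idle."
}

notify_coordinator ".claude/multi-agent-swarm.local.md"
```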

### ralph-loop Plugin

**.claude/ralph-loop.local.md:**
```markdown
---
iteration: 1
max_iterations: 10
completion_promise: "All tests passing and build successful"
---

Fix all the linting errors in the project.
Make sure tests pass after each fix.
```

**Hook usage (stop-hook.sh):**
- Checks if the file exists (lines 15-18: quick exit if not active)
- Reads `iteration` and `max_iterations`
- Extracts `completion_promise` for loop termination
- Reads the body as the prompt to feed back
- Updates `iteration` on each loop
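
The counter and prompt handling can be sketched as below. This is not the plugin's actual script: `next_iteration` is a hypothetical helper, and the `completion_promise` check is left out. As in the plugin's hook, the loop stops once `iteration` reaches `max_iterations`, if `max_iterations` is greater than 0.

```bash
#!/bin/bash
set -euo pipefail

# Hypothetical helper: bump "iteration" and print the prompt, or fail when the loop is over
next_iteration() {
  local file=$1 fm iter max tmp
  [[ -f "$file" ]] || return 1  # loop not active

  fm=$(awk '/^---$/{i++; next} i==1' "$file")
  iter=$(echo "$fm" | sed -n 's/^iteration: *//p')
  max=$(echo "$fm" | sed -n 's/^max_iterations: *//p')
  [[ "$iter" =~ ^[0-9]+$ && "$max" =~ ^[0-9]+$ ]] || return 1
  (( 10#$max == 0 || 10#$iter < 10#$max )) || return 1  # stop at max_iterations when it is above 0

  # Rewrite only the frontmatter counter, then swap the file in
  tmp=$(mktemp "${file}.XXXXXX")
  awk -v n="$(( 10#$iter + 1 ))" '
    /^---$/ { i++ }
    i == 1 && /^iteration:/ { print "iteration: " n; next }
    { print }
  ' "$file" > "$tmp"
  mv "$tmp" "$file"

  awk 'i>=2{print; next} /^---$/{i++}' "$file"  # the body is the prompt
}

# Demo in a throwaway directory
DEMO_DIR=$(mktemp -d)
trap 'rm -rf "$DEMO_DIR"' EXIT
STATE_FILE="$DEMO_DIR/ralph-loop.local.md"
printf '%s\n' '---' 'iteration: 1' 'max_iterations: 10' '---' \
  'Fix all the linting errors in the project.' > "$STATE_FILE"

if PROMPT=$(next_iteration "$STATE_FILE"); then
  echo "$PROMPT"  # prints: Fix all the linting errors in the project.
fi
```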

## Quick Reference

### File Location

```
project-root/
└── .claude/
    └── plugin-name.local.md
```

### Frontmatter Parsing

```bash
# Extract frontmatter
FRONTMATTER=$(sed -n '/^---$/,/^---$/{ /^---$/d; p; }' "$FILE")

# Read field
VALUE=$(echo "$FRONTMATTER" | grep '^field:' | sed 's/field: *//' | sed 's/^"\(.*\)"$/\1/')
```

### Body Parsing

```bash
# Extract body (after second ---)
BODY=$(awk '/^---$/{i++; next} i>=2' "$FILE")
```

### Quick Exit Pattern

```bash
if [[ ! -f ".claude/my-plugin.local.md" ]]; then
  exit 0  # Not configured
fi
```

## Additional Resources

### Reference Files

For detailed implementation patterns:

- **`references/parsing-techniques.md`** - Complete guide to parsing YAML frontmatter and markdown bodies
- **`references/real-world-examples.md`** - Deep dive into multi-agent-swarm and ralph-loop implementations

### Example Files

Working examples in `examples/`:

- **`read-settings-hook.sh`** - Hook that reads and uses settings
- **`create-settings-command.md`** - Command that creates settings file
- **`example-settings.md`** - Template settings file

### Utility Scripts

Development tools in `scripts/`:

- **`validate-settings.sh`** - Validate settings file structure
- **`parse-frontmatter.sh`** - Extract frontmatter fields

## Implementation Workflow

To add settings to a plugin:

1. Design settings schema (which fields, types, defaults)
2. Create template file in plugin documentation
3. Add gitignore entry for `.claude/*.local.md`
4. Implement settings parsing in hooks/commands
5. Use quick-exit pattern (check file exists, check enabled field)
6. Document settings in plugin README with template
7. Remind users that changes require Claude Code restart

Keep settings simple, and provide good defaults for when the settings file doesn't exist.
