---
description: "Create plugin settings file with user preferences"
allowed-tools: ["Write", "AskUserQuestion"]
---

# Create Plugin Settings

This command helps users create a `.claude/my-plugin.local.md` settings file.

## Steps

### Step 1: Ask User for Preferences

Use the AskUserQuestion tool to gather the configuration:

```json
{
  "questions": [
    {
      "question": "Enable plugin for this project?",
      "header": "Enable Plugin",
      "multiSelect": false,
      "options": [
        {
          "label": "Yes",
          "description": "Plugin will be active"
        },
        {
          "label": "No",
          "description": "Plugin will be disabled"
        }
      ]
    },
    {
      "question": "Validation mode?",
      "header": "Mode",
      "multiSelect": false,
      "options": [
        {
          "label": "Strict",
          "description": "Maximum validation and security checks"
        },
        {
          "label": "Standard",
          "description": "Balanced validation (recommended)"
        },
        {
          "label": "Lenient",
          "description": "Minimal validation only"
        }
      ]
    }
  ]
}
```

### Step 2: Parse Answers

Extract the answers from the AskUserQuestion result:

- `answers["0"]`: whether the plugin is enabled (Yes/No)
- `answers["1"]`: validation mode (Strict/Standard/Lenient)
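
The mapping from labels to setting values can be sketched in Python. This is an illustration of the logic only, since the command itself is limited to the Write and AskUserQuestion tools. It assumes the answers arrive as option labels keyed by `"0"` and `"1"` as listed above; `parse_answers` and `ENABLED_LABELS` are hypothetical names.

```python
# Hypothetical lookup table: option label (lowercased) -> boolean setting.
ENABLED_LABELS = {"yes": True, "no": False}


def parse_answers(answers: dict[str, str]) -> dict[str, object]:
    """Hypothetical helper: turn raw option labels into setting values."""
    # Assumption: keys are question indexes as strings, values are labels.
    enabled_label = answers["0"].strip().lower()
    if enabled_label not in ENABLED_LABELS:
        raise ValueError(f"expected Yes or No, got {answers['0']!r}")
    return {
        "enabled": ENABLED_LABELS[enabled_label],
        # The settings file stores the mode in lowercase.
        "validation_mode": answers["1"].strip().lower(),
    }


settings = parse_answers({"0": "Yes", "1": "Standard"})
print(settings)  # {'enabled': True, 'validation_mode': 'standard'}
```

Rejecting an unexpected label avoids silently disabling the plugin when the answer is neither Yes nor No.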

### Step 3: Create Settings File

Use the Write tool to create `.claude/my-plugin.local.md`, replacing each `<...>` placeholder with the parsed value:

```markdown
---
enabled: <true if Yes, false if No>
validation_mode: <strict, standard, or lenient>
max_file_size: 1000000
notify_on_errors: true
---

# Plugin Configuration

Your plugin is configured with <mode> validation mode.

To modify settings, edit this file and restart Claude Code.
```
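
A minimal sketch of how the template gets filled in, assuming a boolean `enabled` flag and a lowercase mode string as inputs. The `render_settings` name is hypothetical; the keys and default values come from the template above.

```python
def render_settings(enabled: bool, mode: str) -> str:
    """Hypothetical helper: build the text of .claude/my-plugin.local.md."""
    # Assumption: mode is already lowercase and validated.
    lines = [
        "---",
        # Write lowercase true/false to match the template.
        f"enabled: {'true' if enabled else 'false'}",
        f"validation_mode: {mode}",
        "max_file_size: 1000000",
        "notify_on_errors: true",
        "---",
        "",
        "# Plugin Configuration",
        "",
        f"Your plugin is configured with {mode} validation mode.",
        "",
        "To modify settings, edit this file and restart Claude Code.",
    ]
    # End the file with a trailing newline.
    return "\n".join(lines) + "\n"


content = render_settings(True, "standard")
print(content)
```

The returned string is the content to pass to the Write tool.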

### Step 4: Inform User

Tell the user:
- Settings file created at `.claude/my-plugin.local.md`
- Current configuration summary
- How to edit manually if needed
- Reminder: Restart Claude Code for changes to take effect
- Settings file is gitignored (won't be committed)
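
The file stays out of commits only once a matching ignore pattern exists. One way to add it without creating duplicates is sketched here; the `.claude/*.local.md` pattern and the `add_ignore_entry` name are assumptions, and the check looks only for an identical line rather than evaluating gitignore rules.

```python
# Assumed pattern: matches any *.local.md file directly under .claude/.
PATTERN = ".claude/*.local.md"


def add_ignore_entry(gitignore_text: str, pattern: str = PATTERN) -> str:
    """Hypothetical helper: return .gitignore text that contains pattern."""
    existing = [line.strip() for line in gitignore_text.splitlines()]
    if pattern in existing:
        # Already listed verbatim, so leave the text unchanged.
        return gitignore_text
    if gitignore_text and not gitignore_text.endswith("\n"):
        # Keep the new pattern from joining the last line.
        gitignore_text += "\n"
    return gitignore_text + pattern + "\n"


updated = add_ignore_entry("node_modules/")
print(updated)
```

An ignore pattern has no effect on a file Git already tracks, so add it before the settings file is first committed.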

## Implementation Notes

Always validate user input before writing:
- Check mode is valid
- Validate numeric fields are numbers
- Ensure paths don't have traversal attempts
- Sanitize any free-text fields
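
The four checks can be sketched as small functions. All function names are hypothetical, and the specific rules (positive integers only, paths confined to the project root, free text collapsed to one quoted line) are assumptions to adapt per plugin. `Path.is_relative_to` requires Python 3.9 or later.

```python
import json
from pathlib import Path

VALID_MODES = {"strict", "standard", "lenient"}


def validate_mode(value: str) -> str:
    """Hypothetical helper: accept only a known mode, in lowercase."""
    mode = value.strip().lower()
    if mode not in VALID_MODES:
        raise ValueError(f"invalid mode: {value!r}")
    return mode


def validate_size(value: str) -> int:
    """Hypothetical helper. Assumption: sizes are positive integers."""
    text = value.strip()
    if not (text.isascii() and text.isdigit()) or int(text) == 0:
        raise ValueError(f"not a positive integer: {value!r}")
    return int(text)


def validate_path(project_root: Path, user_path: str) -> Path:
    """Hypothetical helper. Assumption: paths must stay in the project."""
    root = project_root.resolve()
    # resolve() collapses ".." and follows symlinks before the comparison.
    candidate = (root / user_path).resolve()
    if not candidate.is_relative_to(root):
        raise ValueError(f"path escapes project root: {user_path!r}")
    return candidate


def sanitize_text(value: str) -> str:
    """Hypothetical helper. Assumption: free text fits on one line."""
    # Drop non-printable characters but keep whitespace for the next step.
    kept = "".join(c for c in value if c.isprintable() or c.isspace())
    # Collapse newlines so the text cannot start a new YAML key.
    one_line = " ".join(kept.split())
    # JSON quoting escapes quotes and backslashes in a YAML-compatible way.
    return json.dumps(one_line, ensure_ascii=False)


print(sanitize_text("hi\nenabled: false"))  # "hi enabled: false"
```

Resolving the path before comparing also rejects absolute paths and symlinks that point outside the project, which a plain search for `..` would miss.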
