# Example Plugin Settings File

## Template: Basic Configuration

**.claude/my-plugin.local.md:**

```markdown
---
enabled: true
mode: standard
---

# My Plugin Configuration

Plugin is active in standard mode.
```
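
A plugin may want to create this file on first use. The following is a minimal sketch, assuming a hypothetical helper named `init_settings` (not part of Claude Code) that writes the basic template only when no settings file exists yet.

```bash
# Hypothetical helper: write the basic template without overwriting user edits.
init_settings() {
  local file="$1"
  if [ -e "$file" ]; then
    echo "exists"
    return 0
  fi
  mkdir -p "$(dirname "$file")"
  # The quoted 'EOF' delimiter disables variable expansion in the template
  cat > "$file" <<'EOF'
---
enabled: true
mode: standard
---

# My Plugin Configuration

Plugin is active in standard mode.
EOF
  echo "created"
}

# Demo in a throwaway project directory
project=$(mktemp -d)
init_settings "$project/.claude/my-plugin.local.md"  # prints "created"
init_settings "$project/.claude/my-plugin.local.md"  # prints "exists"
```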

## Template: Advanced Configuration

**.claude/my-plugin.local.md:**

```markdown
---
enabled: true
strict_mode: false
max_file_size: 1000000
allowed_extensions: [".js", ".ts", ".tsx"]
enable_logging: true
notification_level: info
retry_attempts: 3
timeout_seconds: 60
custom_path: "/path/to/data"
---

# My Plugin Advanced Configuration

This project uses custom plugin configuration with:
- Standard validation mode
- 1MB file size limit
- JavaScript/TypeScript files allowed
- Info-level logging
- 3 retry attempts

## Additional Notes

Contact @team-lead with questions about this configuration.
```
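
One way a hook could enforce `max_file_size` and `allowed_extensions` is sketched here. The helpers `get_field` and `file_allowed` are hypothetical, and the sketch assumes `max_file_size` is in bytes and that `allowed_extensions` is written on a single line, as in the template.

```bash
# Hypothetical helper: print the raw value of a top-level frontmatter key.
get_field() {
  awk -v key="$2" '
    /^---$/ { if (++n == 2) exit; next }
    n == 1 && index($0, key ":") == 1 { sub(/^[^:]*: */, ""); print; exit }
  ' "$1"
}

# Hypothetical helper: succeed only if the file passes both checks.
file_allowed() {
  local settings="$1" path="$2" max exts size ext
  max=$(get_field "$settings" max_file_size)  # assumption: bytes
  # Replace brackets, quotes, and commas with spaces to get a word list
  exts=$(get_field "$settings" allowed_extensions | tr '][",' '    ')
  size=$(( $(wc -c < "$path") ))
  [ "$size" -le "$max" ] || return 1
  for ext in $exts; do
    case "$path" in
      *"$ext") return 0 ;;
    esac
  done
  return 1
}

# Demo with a trimmed copy of the advanced template
dir=$(mktemp -d)
cat > "$dir/my-plugin.local.md" <<'EOF'
---
max_file_size: 1000000
allowed_extensions: [".js", ".ts", ".tsx"]
---
EOF
echo 'export {};' > "$dir/app.ts"
if file_allowed "$dir/my-plugin.local.md" "$dir/app.ts"; then
  echo "allowed"  # prints "allowed"
fi
```

This is line-based text matching, not YAML parsing, so nested or multi-line values would need a real YAML parser.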

## Template: Agent State File

**.claude/multi-agent-swarm.local.md:**

```markdown
---
agent_name: database-implementation
task_number: 4.2
pr_number: 5678
coordinator_session: team-leader
enabled: true
dependencies: ["Task 3.5", "Task 4.1"]
additional_instructions: "Use PostgreSQL, not MySQL"
---

# Task Assignment: Database Schema Implementation

Implement the database schema for the new features module.

## Requirements

- Create migration files
- Add indexes for performance
- Write tests for constraints
- Document schema in README

## Success Criteria

- Migrations run successfully
- All tests pass
- PR created with CI green
- Schema documented

## Coordination

Depends on:
- Task 3.5: API endpoint definitions
- Task 4.1: Data model design

Report status to coordinator session 'team-leader'.
```
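
A state file like this has two useful parts: the frontmatter fields and the markdown body holding the task description. The sketch below reads both, assuming hypothetical helpers `state_field` and `state_body`; the status line format is also an assumption for illustration.

```bash
# Hypothetical helper: print a frontmatter value without surrounding double quotes.
state_field() {
  awk -v key="$2" '
    /^---$/ { if (++n == 2) exit; next }
    n == 1 && index($0, key ":") == 1 {
      sub(/^[^:]*: */, ""); sub(/^"/, ""); sub(/"$/, ""); print; exit
    }
  ' "$1"
}

# Hypothetical helper: print everything after the closing --- marker.
state_body() {
  awk '/^---$/ && n < 2 { n++; next } n == 2' "$1"
}

# Demo with a trimmed copy of the agent state template
state=$(mktemp)
cat > "$state" <<'EOF'
---
agent_name: database-implementation
task_number: 4.2
pr_number: 5678
additional_instructions: "Use PostgreSQL, not MySQL"
---
# Task Assignment: Database Schema Implementation
EOF

# Assumed status format; prints "database-implementation: task 4.2, PR #5678"
printf '%s: task %s, PR #%s\n' \
  "$(state_field "$state" agent_name)" \
  "$(state_field "$state" task_number)" \
  "$(state_field "$state" pr_number)"
state_body "$state"
```

Reading `task_number` as text preserves it exactly. A YAML parser would load an unquoted `4.10` as the number 4.1, so quote such values if the file is also parsed as YAML.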

## Template: Feature Flag Pattern

**.claude/experimental-features.local.md:**

```markdown
---
enabled: true
features:
  - ai_suggestions
  - auto_formatting
  - advanced_refactoring
experimental_mode: false
---

# Experimental Features Configuration

Current enabled features:
- AI-powered code suggestions
- Automatic code formatting
- Advanced refactoring tools

Experimental mode is OFF (stable features only).
```
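
Because `features` is a multi-line list, a single `grep '^features:'` does not return its items. A minimal sketch of checking one flag, assuming hypothetical helpers `list_features` and `feature_enabled` and one unquoted item per line:

```bash
# Hypothetical helper: print each item of the frontmatter "features" list.
list_features() {
  awk '
    /^---$/ { if (++n == 2) exit; next }
    n != 1 { next }
    /^features:/ { inlist = 1; next }
    inlist && /^ *- / { sub(/^ *- +/, ""); print; next }
    { inlist = 0 }
  ' "$1"
}

# Hypothetical helper: succeed on an exact, whole-line match of the flag name.
feature_enabled() {
  list_features "$1" | grep -qxF -- "$2"
}

# Demo with the frontmatter of the feature flag template
flags=$(mktemp)
cat > "$flags" <<'EOF'
---
enabled: true
features:
  - ai_suggestions
  - auto_formatting
  - advanced_refactoring
experimental_mode: false
---
EOF

if feature_enabled "$flags" auto_formatting; then
  echo "auto_formatting is on"  # prints "auto_formatting is on"
fi
```

The sketch checks list membership only; a hook would likely also check `enabled` before acting on any flag.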

## Usage in Hooks

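Hooks can read files created from these templates. This example skips the hook when the settings file is missing and runs its logic only when `enabled` is `true`: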

```bash
# Check if plugin is configured
if [[ ! -f ".claude/my-plugin.local.md" ]]; then
  exit 0  # Not configured, skip hook
fi

# Read settings
FRONTMATTER=$(sed -n '/^---$/,/^---$/{ /^---$/d; p; }' ".claude/my-plugin.local.md")
ENABLED=$(echo "$FRONTMATTER" | grep '^enabled:' | sed 's/enabled: *//')

# Apply settings
if [[ "$ENABLED" == "true" ]]; then
  # Hook is active
  # ...
fi
```
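
A hook that reads several keys may be easier to maintain with one lookup function that supports defaults. This is a sketch assuming a hypothetical `get_setting FILE KEY DEFAULT` helper and simple `key: value` lines; the fallback values shown are borrowed from the templates above.

```bash
# Hypothetical helper: print the frontmatter value for KEY, or DEFAULT when
# the file is missing, the key is absent, or the value is empty.
get_setting() {
  local value=""
  if [ -f "$1" ]; then
    value=$(awk -v key="$2" '
      /^---$/ { if (++n == 2) exit; next }
      n == 1 && index($0, key ":") == 1 { sub(/^[^:]*: */, ""); print; exit }
    ' "$1")
  fi
  printf '%s\n' "${value:-$3}"
}

# Demo: "mode" appears only in the body, after a horizontal rule
settings=$(mktemp)
cat > "$settings" <<'EOF'
---
enabled: true
retry_attempts: 5
---
Notes
---
mode: strict
EOF

get_setting "$settings" retry_attempts 3    # prints "5"
get_setting "$settings" timeout_seconds 60  # prints "60" (default)
get_setting "$settings" mode standard       # prints "standard" (body is ignored)
```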

## Gitignore

Always add these patterns to the project's `.gitignore` so user-local settings stay out of version control:

```gitignore
# Plugin settings (user-local, not committed)
.claude/*.local.md
.claude/*.local.json
```
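
A setup script could add these patterns automatically. A minimal sketch, assuming a hypothetical `ensure_ignored` helper that is safe to run more than once:

```bash
# Hypothetical helper: append each pattern only if it is not already present.
ensure_ignored() {
  local gitignore="$1" pattern
  touch "$gitignore"
  # Add a missing trailing newline so a pattern never joins the last line
  if [ -n "$(tail -c 1 "$gitignore")" ]; then
    echo >> "$gitignore"
  fi
  for pattern in '.claude/*.local.md' '.claude/*.local.json'; do
    grep -qxF -- "$pattern" "$gitignore" || printf '%s\n' "$pattern" >> "$gitignore"
  done
}

# Demo: the second call leaves the file unchanged
repo=$(mktemp -d)
printf 'node_modules/' > "$repo/.gitignore"
ensure_ignored "$repo/.gitignore"
ensure_ignored "$repo/.gitignore"
cat "$repo/.gitignore"
```

`git check-ignore -v .claude/my-plugin.local.md` shows which rule matches the file. Ignore rules do not affect files that are already tracked; remove those from the index with `git rm --cached`.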

## Editing Settings

Users can edit settings files manually:

```bash
# Edit settings
vim .claude/my-plugin.local.md

# Changes take effect after restart
exit  # Exit Claude Code
claude  # Restart
```

Changes require a Claude Code restart because hooks can't be hot-swapped.
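
The same kind of edit can be scripted. This sketch assumes a hypothetical `set_field` helper that rewrites one existing frontmatter key and leaves the markdown body untouched; it does not add missing keys or quote values.

```bash
# Hypothetical helper: set_field FILE KEY VALUE
set_field() {
  local file="$1" tmp
  # Write to a temporary file in the same directory, then rename it into place
  tmp=$(mktemp "$file.XXXXXX")
  awk -v key="$2" -v value="$3" '
    /^---$/ { n++ }
    n == 1 && index($0, key ":") == 1 { print key ": " value; next }
    { print }
  ' "$file" > "$tmp" && mv "$tmp" "$file"
}

# Demo with a trimmed copy of the basic template
config=$(mktemp)
cat > "$config" <<'EOF'
---
enabled: true
mode: standard
---
# My Plugin Configuration
EOF

set_field "$config" enabled false
grep '^enabled:' "$config"  # prints "enabled: false"
```

Renaming a finished temporary file avoids leaving a half-written settings file behind if the script is interrupted.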
