# Settings File Parsing Techniques

Complete guide to parsing `.claude/plugin-name.local.md` files in bash scripts.

## File Structure

Settings files use markdown with YAML frontmatter:

```markdown
---
field1: value1
field2: "value with spaces"
numeric_field: 42
boolean_field: true
list_field: ["item1", "item2", "item3"]
---

# Markdown Content

This body content can be extracted separately.
It's useful for prompts, documentation, or additional context.
```

## Parsing Frontmatter

### Extract Frontmatter Block

```bash
#!/bin/bash
FILE=".claude/my-plugin.local.md"

# Extract everything between --- markers (excluding the markers themselves)
FRONTMATTER=$(sed -n '/^---$/,/^---$/{ /^---$/d; p; }' "$FILE")
```

**How it works:**
- `sed -n` - Suppress automatic printing
- `/^---$/,/^---$/` - Range from first `---` to second `---`
- `{ /^---$/d; p; }` - Delete the `---` lines, print everything else
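
If a file might lack frontmatter entirely, the extraction can also check the opening marker. This is a minimal `awk` sketch; the `extract_frontmatter` name and the sample file are hypothetical, and it assumes the opening `---` must be on line 1.

```bash
#!/bin/bash
# Hypothetical helper: print the frontmatter of file $1 without its markers.
# Assumption: the opening --- is on line 1.
extract_frontmatter() {
  awk 'NR == 1 { if ($0 != "---") exit; next }  # no opening marker: print nothing
       $0 == "---" { exit }                     # closing marker: stop reading
       { print }' "$1"
}

# Hypothetical sample file
SAMPLE=$(mktemp)
printf '%s\n' '---' 'enabled: true' '---' 'Body text' > "$SAMPLE"

FRONTMATTER=$(extract_frontmatter "$SAMPLE")
echo "$FRONTMATTER"  # enabled: true
rm -f "$SAMPLE"
```

Because `awk` exits at the closing marker, it never reads the body.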

### Extract Individual Fields

**String fields:**
```bash
# Simple value
VALUE=$(echo "$FRONTMATTER" | grep '^field_name:' | sed 's/field_name: *//')

# Quoted value (removes surrounding quotes)
VALUE=$(echo "$FRONTMATTER" | grep '^field_name:' | sed 's/field_name: *//' | sed 's/^"\(.*\)"$/\1/')
```
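
The same pipeline is needed for every field, so it can be wrapped in a function. A minimal sketch, assuming flat `key: value` lines and keys made only of letters, digits, and underscores; `get_field` is a hypothetical name.

```bash
#!/bin/bash
# Hypothetical helper: print the value of key $2 from frontmatter text $1.
# Assumption: $2 contains no regex metacharacters.
get_field() {
  # First sed prints the matching line without its key; second strips double quotes
  sed -n "s/^${2}: *//p" <<< "$1" | sed 's/^"\(.*\)"$/\1/'
}

FRONTMATTER='field1: value1
field2: "value with spaces"'

get_field "$FRONTMATTER" field1  # value1
get_field "$FRONTMATTER" field2  # value with spaces
```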

**Boolean fields:**
```bash
ENABLED=$(echo "$FRONTMATTER" | grep '^enabled:' | sed 's/enabled: *//')

# Use in condition
if [[ "$ENABLED" == "true" ]]; then
  echo "Plugin is enabled"
fi
```

**Numeric fields:**
```bash
MAX=$(echo "$FRONTMATTER" | grep '^max_value:' | sed 's/max_value: *//')

# Validate it's a number
if [[ "$MAX" =~ ^[0-9]+$ ]]; then
  # Use in numeric comparison
  if [[ $MAX -gt 100 ]]; then
    # Too large
  fi
fi
```

**List fields (simple):**
```bash
# YAML: list: ["item1", "item2", "item3"]
LIST=$(echo "$FRONTMATTER" | grep '^list:' | sed 's/list: *//')
# Result: ["item1", "item2", "item3"]

# For simple checks:
if [[ "$LIST" == *"item1"* ]]; then
  # List contains item1
fi
```
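
To iterate over a simple list without extra tools, the inline array can be split in bash. This sketch assumes a single-line list whose items contain no commas or escaped quotes; the variable names other than `LIST` are illustrative.

```bash
#!/bin/bash
LIST='["item1", "item2", "item3"]'

# Drop the surrounding brackets, then split on commas
# (assumption: no item contains a comma)
inner="${LIST#\[}"
inner="${inner%\]}"
IFS=',' read -r -a raw_items <<< "$inner"

ITEMS=()
for item in "${raw_items[@]}"; do
  item="${item#"${item%%[![:space:]]*}"}"  # trim leading whitespace
  item="${item%"${item##*[![:space:]]}"}"  # trim trailing whitespace
  item="${item#\"}"                        # remove opening quote
  item="${item%\"}"                        # remove closing quote
  ITEMS+=("$item")
done

printf '%s\n' "${ITEMS[@]}"  # one item per line
```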

**List fields (proper parsing with yq and jq):**
```bash
# Convert the YAML list to JSON with yq, then iterate with jq
# Requires both yq (brew install yq) and jq

# Extract list as JSON array
LIST=$(echo "$FRONTMATTER" | yq -o json '.list' 2>/dev/null)

# Iterate over items
echo "$LIST" | jq -r '.[]' | while read -r item; do
  echo "Processing: $item"
done
```

## Parsing Markdown Body

### Extract Body Content

```bash
#!/bin/bash
FILE=".claude/my-plugin.local.md"

# Extract everything after the closing ---
# Counts --- markers: first is opening, second is closing, everything after is body
BODY=$(awk '/^---$/{i++; next} i>=2' "$FILE")
```

**How it works:**
- `/^---$/` - Match `---` lines
- `{i++; next}` - Increment counter and skip the `---` line
- `i>=2` - Print all lines after second `---`

**Handles edge case:** If `---` appears in the markdown body, it still works because we only count the first two `---` at the start.

### Use Body as Prompt

```bash
# Extract body
PROMPT=$(awk '/^---$/{i++; next} i>=2' "$RALPH_STATE_FILE")

# Feed back to Claude
echo '{"decision": "block", "reason": "'"$PROMPT"'"}' | jq .
```

**Important:** Build JSON from user content with `jq -n --arg`, which escapes quotes, backslashes, and newlines that would break string concatenation:

```bash
PROMPT=$(awk '/^---$/{i++; next} i>=2' "$FILE")

# Safe JSON construction
jq -n --arg prompt "$PROMPT" '{
  "decision": "block",
  "reason": $prompt
}'
```

## Common Parsing Patterns

### Pattern: Field with Default

```bash
VALUE=$(echo "$FRONTMATTER" | grep '^field:' | sed 's/field: *//' | sed 's/^"\(.*\)"$/\1/')

# Use default if empty
if [[ -z "$VALUE" ]]; then
  VALUE="default_value"
fi
```
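
Parameter expansion expresses the same default in one line. The sketch below uses `sed -n ...p` instead of `grep`, because `grep` exits with status 1 when the field is missing and would abort a script running under `set -euo pipefail`. The sample frontmatter is hypothetical.

```bash
#!/bin/bash
set -euo pipefail

FRONTMATTER='enabled: true'  # hypothetical input with no mode field

# sed exits 0 even when nothing matches, so the script keeps running
MODE=$(echo "$FRONTMATTER" | sed -n 's/^mode: *//p')

# :- substitutes the default when MODE is unset or empty
MODE="${MODE:-standard}"
echo "$MODE"  # standard
```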

### Pattern: Optional Field

```bash
OPTIONAL=$(echo "$FRONTMATTER" | grep '^optional_field:' | sed 's/optional_field: *//' | sed 's/^"\(.*\)"$/\1/')

# Only use if present
if [[ -n "$OPTIONAL" ]] && [[ "$OPTIONAL" != "null" ]]; then
  # Field is set, use it
  echo "Optional field: $OPTIONAL"
fi
```

### Pattern: Multiple Fields at Once

```bash
# Parse all fields in one pass
while IFS=': ' read -r key value; do
  # Remove quotes if present
  value=$(echo "$value" | sed 's/^"\(.*\)"$/\1/')

  case "$key" in
    enabled)
      ENABLED="$value"
      ;;
    mode)
      MODE="$value"
      ;;
    max_size)
      MAX_SIZE="$value"
      ;;
  esac
done <<< "$FRONTMATTER"
```
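
When the field names are not known in advance, an associative array can hold them all. A sketch assuming bash 4 or later (the bash 3.2 that ships with macOS has no associative arrays) and flat frontmatter; `SETTINGS` and the sample values are hypothetical.

```bash
#!/bin/bash
# Hypothetical input
FRONTMATTER='enabled: true
mode: "strict"
# a comment line
max_size: 500'

declare -A SETTINGS  # assumption: bash 4+

while IFS= read -r line; do
  # Accept only unindented "key: value" lines; skip comments and nested keys
  if [[ "$line" =~ ^([A-Za-z_][A-Za-z0-9_]*):[[:space:]]*(.*)$ ]]; then
    key="${BASH_REMATCH[1]}"
    value="${BASH_REMATCH[2]}"
    # Remove surrounding double quotes if present
    if [[ "$value" =~ ^\"(.*)\"$ ]]; then
      value="${BASH_REMATCH[1]}"
    fi
    SETTINGS["$key"]="$value"
  fi
done <<< "$FRONTMATTER"

echo "${SETTINGS[mode]}"  # strict
```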

## Updating Settings Files

### Atomic Updates

Always write to a temp file in the same directory, then rename it over the original, so readers never see a partially written file:

```bash
#!/bin/bash
FILE=".claude/my-plugin.local.md"
NEW_VALUE="updated_value"

# Create temp file
TEMP_FILE="${FILE}.tmp.$$"

# Update field using sed
sed "s/^field_name: .*/field_name: $NEW_VALUE/" "$FILE" > "$TEMP_FILE"

# Atomic replace
mv "$TEMP_FILE" "$FILE"
```
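
For values that come from user input, one option is to swap `sed` for `awk` and pass the value through the environment, so it is never interpreted as part of an expression. A minimal sketch; `set_field` and the sample file are hypothetical, and it assumes the key already exists and the value is a single line.

```bash
#!/bin/bash
# Hypothetical helper: set frontmatter key $2 to value $3 in file $1.
# Assumption: the key already exists and the value is one line.
set_field() {
  local file="$1" tmp="${1}.tmp.$$"
  if KEY="$2" VALUE="$3" awk '
      /^---$/ { markers++; print; next }
      markers == 1 && index($0, ENVIRON["KEY"] ":") == 1 {
        print ENVIRON["KEY"] ": " ENVIRON["VALUE"]; next
      }
      { print }' "$file" > "$tmp"; then
    mv "$tmp" "$file"  # atomic replace
  else
    rm -f "$tmp"       # leave the original untouched
    return 1
  fi
}

# Hypothetical sample file with the same key in the frontmatter and the body
SAMPLE=$(mktemp)
printf '%s\n' '---' 'field_name: old' '---' 'field_name: body text' > "$SAMPLE"

set_field "$SAMPLE" field_name 'a/b & c'
RESULT=$(cat "$SAMPLE")
echo "$RESULT"
rm -f "$SAMPLE"
```

Only lines between the first two markers are rewritten, so the matching line in the body is preserved.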

### Update Single Field

```bash
# Increment iteration counter
CURRENT=$(echo "$FRONTMATTER" | grep '^iteration:' | sed 's/iteration: *//')
NEXT=$((CURRENT + 1))

# Update file
TEMP_FILE="${FILE}.tmp.$$"
sed "s/^iteration: .*/iteration: $NEXT/" "$FILE" > "$TEMP_FILE"
mv "$TEMP_FILE" "$FILE"
```
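
Bash arithmetic evaluates whatever text the variable holds, and it reads a leading zero as octal, so it is worth validating the counter before incrementing it. A small sketch with a hypothetical `next_count` helper:

```bash
#!/bin/bash
# Hypothetical helper: print $1 + 1, or fail if $1 is not a non-negative integer
next_count() {
  if [[ "$1" =~ ^[0-9]+$ ]]; then
    echo $((10#$1 + 1))  # 10# forces base 10
  else
    echo "iteration is not a number: $1" >&2
    return 1
  fi
}

next_count 7   # 8
next_count 08  # 9
```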

### Update Multiple Fields

```bash
# Update several fields at once
TEMP_FILE="${FILE}.tmp.$$"

sed -e "s/^iteration: .*/iteration: $NEXT_ITERATION/" \
    -e "s/^pr_number: .*/pr_number: $PR_NUMBER/" \
    -e "s/^status: .*/status: $NEW_STATUS/" \
    "$FILE" > "$TEMP_FILE"

mv "$TEMP_FILE" "$FILE"
```
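
In a `sed` replacement, `/` ends the expression, `&` expands to the matched text, and `\` starts an escape, so free-text values need escaping first. A minimal sketch for single-line values; `escape_sed` and the sample status are hypothetical.

```bash
#!/bin/bash
# Hypothetical helper: backslash-escape /, &, and \ for use in a sed replacement.
# Assumption: the value contains no newline.
escape_sed() {
  printf '%s\n' "$1" | sed 's|[/&\\]|\\&|g'
}

NEW_STATUS='review/merge & close'  # hypothetical value
SAFE_STATUS=$(escape_sed "$NEW_STATUS")

UPDATED=$(echo 'status: old' | sed "s/^status: .*/status: $SAFE_STATUS/")
echo "$UPDATED"  # status: review/merge & close
```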

## Validation Techniques

### Validate File Exists and Is Readable

```bash
FILE=".claude/my-plugin.local.md"

if [[ ! -f "$FILE" ]]; then
  echo "Settings file not found" >&2
  exit 1
fi

if [[ ! -r "$FILE" ]]; then
  echo "Settings file not readable" >&2
  exit 1
fi
```

### Validate Frontmatter Structure

```bash
# Count --- markers (should be exactly 2 at start)
MARKER_COUNT=$(grep -c '^---$' "$FILE" 2>/dev/null || echo "0")

if [[ $MARKER_COUNT -lt 2 ]]; then
  echo "Invalid settings file: missing frontmatter markers" >&2
  exit 1
fi
```
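
Counting markers also accepts a file that merely has two `---` separators in its text. A stricter sketch checks their position; `has_frontmatter` is a hypothetical name, and it assumes the opening marker must be on line 1.

```bash
#!/bin/bash
# Hypothetical helper: succeed only if line 1 is --- and a closing --- follows
has_frontmatter() {
  awk 'NR == 1 && $0 != "---" { exit }              # no opening marker
       NR > 1 && $0 == "---" { closed = 1; exit }   # closing marker found
       END { exit (closed ? 0 : 1) }' "$1"
}

# Hypothetical sample: two markers, but not at the start of the file
SAMPLE=$(mktemp)
printf '%s\n' 'Intro' '---' 'text' '---' > "$SAMPLE"

if has_frontmatter "$SAMPLE"; then
  echo "valid"
else
  echo "invalid"  # this branch runs
fi
rm -f "$SAMPLE"
```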

### Validate Field Values

```bash
MODE=$(echo "$FRONTMATTER" | grep '^mode:' | sed 's/mode: *//')

case "$MODE" in
  strict|standard|lenient)
    # Valid mode
    ;;
  *)
    echo "Invalid mode: $MODE (must be strict, standard, or lenient)" >&2
    exit 1
    ;;
esac
```

### Validate Numeric Ranges

```bash
MAX_SIZE=$(echo "$FRONTMATTER" | grep '^max_size:' | sed 's/max_size: *//')

if ! [[ "$MAX_SIZE" =~ ^[0-9]+$ ]]; then
  echo "max_size must be a number" >&2
  exit 1
fi

if [[ $MAX_SIZE -lt 1 ]] || [[ $MAX_SIZE -gt 10000000 ]]; then
  echo "max_size out of range (1-10000000)" >&2
  exit 1
fi
```
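
With several numeric fields, the format and range checks can share one function. A sketch with a hypothetical `in_range` helper, assuming non-negative integers that fit in bash's integer type:

```bash
#!/bin/bash
# Hypothetical helper: succeed if $1 is an integer with $2 <= $1 <= $3
in_range() {
  [[ "$1" =~ ^[0-9]+$ ]] && (( 10#$1 >= $2 && 10#$1 <= $3 ))
}

MAX_SIZE=500  # hypothetical value
if in_range "$MAX_SIZE" 1 10000000; then
  echo "max_size ok"  # this branch runs
else
  echo "max_size must be an integer in 1-10000000" >&2
fi
```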

## Edge Cases and Gotchas

### Quotes in Values

YAML allows both quoted and unquoted strings:

```yaml
# These are equivalent:
field1: value
field2: "value"
field3: 'value'
```

**Handle all three forms:**
```bash
# Remove surrounding quotes if present
VALUE=$(echo "$FRONTMATTER" | grep '^field:' | sed 's/field: *//' | sed 's/^"\(.*\)"$/\1/' | sed "s/^'\\(.*\\)'$/\\1/")
```
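
Chaining two quote-stripping commands removes two layers, so `"'x'"` becomes `x` instead of `'x'`. A sketch that strips only the outer pair; `unquote` is a hypothetical name, and YAML escape sequences inside the quotes are not decoded.

```bash
#!/bin/bash
# Hypothetical helper: remove one matching pair of surrounding quotes from $1.
# Assumption: escape sequences such as \" are left as-is.
unquote() {
  local v="$1"
  if [[ ${#v} -ge 2 && ( "$v" == \"*\" || "$v" == \'*\' ) ]]; then
    v="${v:1:${#v}-2}"  # drop the first and last character
  fi
  printf '%s\n' "$v"
}

unquote 'value'    # value
unquote '"value"'  # value
unquote "'value'"  # value
unquote "\"'x'\""  # 'x'
```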

### --- in Markdown Body

If the markdown body contains `---`, the parsing still works because we only match the first two:

```markdown
---
field: value
---

# Body

Here's a separator:
---

More content after the separator.
```

The `awk '/^---$/{i++; next} i>=2'` pattern handles this correctly.
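
A self-contained check makes this case easy to verify. This is a minimal sketch using a hypothetical sample file with a separator in its body:

```bash
#!/bin/bash
# Hypothetical sample with a third --- inside the body
SAMPLE=$(mktemp)
cat > "$SAMPLE" <<'EOF'
---
field: value
---
Before
---
After
EOF

# A range anchored at line 1 matches once and ends at the closing marker
FRONTMATTER=$(sed -n '1,/^---$/{ /^---$/d; p; }' "$SAMPLE")

# Printing before counting keeps --- lines that belong to the body
BODY=$(awk 'i>=2{print} /^---$/{i++}' "$SAMPLE")

echo "$FRONTMATTER"  # field: value
echo "$BODY"         # Before, ---, After (three lines)
rm -f "$SAMPLE"
```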

### Empty Values

Handle missing or empty fields:

```yaml
field1:
field2: ""
field3: null
```

**Parsing:**
```bash
VALUE=$(echo "$FRONTMATTER" | grep '^field1:' | sed 's/field1: *//')
# VALUE will be empty string

# Check for empty/null
if [[ -z "$VALUE" ]] || [[ "$VALUE" == "null" ]]; then
  VALUE="default"
fi
```
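
An empty-string check cannot tell a missing field from one that was deliberately left blank. If that difference matters, a sketch like the following separates the cases; `field_state` and its output words are hypothetical.

```bash
#!/bin/bash
# Hypothetical helper: report whether key $2 in frontmatter $1 is missing, empty, or set.
# Assumption: $2 contains no regex metacharacters.
field_state() {
  local value
  if ! grep -q "^${2}:" <<< "$1"; then
    echo "missing"
    return
  fi
  value=$(sed -n "s/^${2}: *//p" <<< "$1")
  case "$value" in
    ''|'""'|"''"|null|'~') echo "empty" ;;  # blank, empty quotes, or YAML null
    *) echo "set" ;;
  esac
}

FRONTMATTER='field1:
field2: ""
field3: null
field4: value'

field_state "$FRONTMATTER" field2  # empty
field_state "$FRONTMATTER" field4  # set
field_state "$FRONTMATTER" field5  # missing
```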

### Special Characters

Values with special characters need careful handling:

```yaml
message: "Error: Something went wrong!"
path: "/path/with spaces/file.txt"
regex: "^[a-zA-Z0-9_]+$"
```

**Safe parsing:**
```bash
# Always quote variables when using
MESSAGE=$(echo "$FRONTMATTER" | grep '^message:' | sed 's/message: *//' | sed 's/^"\(.*\)"$/\1/')

echo "Message: $MESSAGE"  # Quoted!
```
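
The `path` value shows why quoting matters: unquoted, bash splits it at the space into two arguments. A short sketch using a hypothetical `count_args` function:

```bash
#!/bin/bash
FRONTMATTER='path: "/path/with spaces/file.txt"'
FILE_PATH=$(echo "$FRONTMATTER" | grep '^path:' | sed 's/path: *//' | sed 's/^"\(.*\)"$/\1/')

# Hypothetical helper: print how many arguments it received
count_args() {
  echo "$#"
}

count_args $FILE_PATH    # 2 (split at the space)
count_args "$FILE_PATH"  # 1
```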

## Performance Optimization

### Cache Parsed Values

When reading several settings, extract the frontmatter once and reuse it:

```bash
# Parse once
FRONTMATTER=$(sed -n '/^---$/,/^---$/{ /^---$/d; p; }' "$FILE")

# Extract multiple fields from cached frontmatter
FIELD1=$(echo "$FRONTMATTER" | grep '^field1:' | sed 's/field1: *//')
FIELD2=$(echo "$FRONTMATTER" | grep '^field2:' | sed 's/field2: *//')
FIELD3=$(echo "$FRONTMATTER" | grep '^field3:' | sed 's/field3: *//')
```

**Don't:** Re-parse the file for each field.

### Lazy Loading

Only parse settings when needed:

```bash
#!/bin/bash
input=$(cat)

# Quick checks first (no file I/O)
tool_name=$(echo "$input" | jq -r '.tool_name')
if [[ "$tool_name" != "Write" ]]; then
  exit 0  # Not a write operation, skip
fi

# Only now check settings file
if [[ -f ".claude/my-plugin.local.md" ]]; then
  # Parse settings
  :  # ... (no-op placeholder; bash rejects an empty if body)
fi
```

## Debugging

### Print Parsed Values

```bash
#!/bin/bash
set -x  # Enable debug tracing

FILE=".claude/my-plugin.local.md"

if [[ -f "$FILE" ]]; then
  echo "Settings file found" >&2

  FRONTMATTER=$(sed -n '/^---$/,/^---$/{ /^---$/d; p; }' "$FILE")
  echo "Frontmatter:" >&2
  echo "$FRONTMATTER" >&2

  ENABLED=$(echo "$FRONTMATTER" | grep '^enabled:' | sed 's/enabled: *//')
  echo "Enabled: $ENABLED" >&2
fi
```

### Validate Parsing

```bash
# Show what was parsed
echo "Parsed values:" >&2
echo "  enabled: $ENABLED" >&2
echo "  mode: $MODE" >&2
echo "  max_size: $MAX_SIZE" >&2

# Verify expected values
if [[ "$ENABLED" != "true" ]] && [[ "$ENABLED" != "false" ]]; then
  echo "⚠️  Unexpected enabled value: $ENABLED" >&2
fi
```

## Alternative: Using yq

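For complex YAML, consider `yq`. The commands here use the syntax of the Go implementation (mikefarah/yq), which is what `brew install yq` provides: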

```bash
# Install: brew install yq

# Parse YAML properly
FRONTMATTER=$(sed -n '/^---$/,/^---$/{ /^---$/d; p; }' "$FILE")

# Extract fields with yq
ENABLED=$(echo "$FRONTMATTER" | yq '.enabled')
MODE=$(echo "$FRONTMATTER" | yq '.mode')
LIST=$(echo "$FRONTMATTER" | yq -o json '.list_field')

# Iterate list properly
echo "$LIST" | jq -r '.[]' | while read -r item; do
  echo "Item: $item"
done
```

**Pros:**
- Proper YAML parsing
- Handles complex structures
- Better list/object support

**Cons:**
- Adds a dependency that users must install
- May not be available on all systems

**Recommendation:** Use sed/grep for simple fields, yq for complex structures.

## Complete Example

```bash
#!/bin/bash
set -euo pipefail

# Configuration
SETTINGS_FILE=".claude/my-plugin.local.md"

# Fall back to defaults if not configured
if [[ ! -f "$SETTINGS_FILE" ]]; then
  # Use defaults
  ENABLED=true
  MODE=standard
  MAX_SIZE=1000000
else
  # Parse frontmatter
  FRONTMATTER=$(sed -n '/^---$/,/^---$/{ /^---$/d; p; }' "$SETTINGS_FILE")

  # Extract fields with defaults
  ENABLED=$(echo "$FRONTMATTER" | grep '^enabled:' | sed 's/enabled: *//')
  ENABLED=${ENABLED:-true}

  MODE=$(echo "$FRONTMATTER" | grep '^mode:' | sed 's/mode: *//' | sed 's/^"\(.*\)"$/\1/')
  MODE=${MODE:-standard}

  MAX_SIZE=$(echo "$FRONTMATTER" | grep '^max_size:' | sed 's/max_size: *//')
  MAX_SIZE=${MAX_SIZE:-1000000}

  # Validate values
  if [[ "$ENABLED" != "true" ]] && [[ "$ENABLED" != "false" ]]; then
    echo "⚠️  Invalid enabled value, using default" >&2
    ENABLED=true
  fi

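  if ! [[ "$MAX_SIZE" =~ ^[0-9]+$ ]]; then
    echo "⚠️  Invalid max_size, using default" >&2
    MAX_SIZE=1000000
  fi

  case "$MODE" in
    strict|standard|lenient) ;;
    *)
      echo "⚠️  Invalid mode, using default" >&2
      MODE=standard
      ;;
  esac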
fi

# Quick exit if disabled
if [[ "$ENABLED" != "true" ]]; then
  exit 0
fi

# Use configuration
echo "Configuration loaded: mode=$MODE, max_size=$MAX_SIZE" >&2

# Apply logic based on settings
case "$MODE" in
  strict)
    # Strict validation
    ;;
  standard)
    # Standard validation
    ;;
  lenient)
    # Lenient validation
    ;;
esac
```

This script is designed to use defaults when the file or a field is missing, and to warn and fall back to a default when a validated value is invalid.
