# Real-World Plugin Settings Examples

Detailed analysis of how production plugins use the `.claude/plugin-name.local.md` pattern.

## multi-agent-swarm Plugin

### Settings File Structure

**.claude/multi-agent-swarm.local.md:**

```markdown
---
agent_name: auth-implementation
task_number: 3.5
pr_number: 1234
coordinator_session: team-leader
enabled: true
dependencies: ["Task 3.4"]
additional_instructions: "Use JWT tokens, not sessions"
---

# Task: Implement Authentication

Build JWT-based authentication for the REST API.

## Requirements
- JWT token generation and validation
- Refresh token flow
- Secure password hashing

## Success Criteria
- Auth endpoints implemented
- Tests passing (100% coverage)
- PR created and CI green
- Documentation updated

## Coordination
Depends on Task 3.4 (user model).
Report status to 'team-leader' session.
```

### How It's Used

**File:** `hooks/agent-stop-notification.sh`

**Purpose:** Notify the coordinator session when the agent becomes idle

**Implementation:**

```bash
#!/bin/bash
set -euo pipefail

SWARM_STATE_FILE=".claude/multi-agent-swarm.local.md"

# Quick exit if no swarm active
if [[ ! -f "$SWARM_STATE_FILE" ]]; then
  exit 0
fi

# Parse frontmatter
FRONTMATTER=$(sed -n '/^---$/,/^---$/{ /^---$/d; p; }' "$SWARM_STATE_FILE")

# Extract configuration
COORDINATOR_SESSION=$(echo "$FRONTMATTER" | grep '^coordinator_session:' | sed 's/coordinator_session: *//' | sed 's/^"\(.*\)"$/\1/')
AGENT_NAME=$(echo "$FRONTMATTER" | grep '^agent_name:' | sed 's/agent_name: *//' | sed 's/^"\(.*\)"$/\1/')
TASK_NUMBER=$(echo "$FRONTMATTER" | grep '^task_number:' | sed 's/task_number: *//' | sed 's/^"\(.*\)"$/\1/')
PR_NUMBER=$(echo "$FRONTMATTER" | grep '^pr_number:' | sed 's/pr_number: *//' | sed 's/^"\(.*\)"$/\1/')
ENABLED=$(echo "$FRONTMATTER" | grep '^enabled:' | sed 's/enabled: *//')

# Check if enabled
if [[ "$ENABLED" != "true" ]]; then
  exit 0
fi

# Send notification to coordinator
NOTIFICATION="🤖 Agent ${AGENT_NAME} (Task ${TASK_NUMBER}, PR #${PR_NUMBER}) is idle."

if tmux has-session -t "$COORDINATOR_SESSION" 2>/dev/null; then
  tmux send-keys -t "$COORDINATOR_SESSION" "$NOTIFICATION" Enter
  sleep 0.5
  tmux send-keys -t "$COORDINATOR_SESSION" Enter
fi

exit 0
```

**Key patterns:**
1. **Quick exit** (line 7-9): Returns immediately if file doesn't exist
2. **Field extraction** (lines 11-17): Parses each frontmatter field
3. **Enabled check** (lines 19-21): Respects enabled flag
4. **Action based on settings** (lines 23-29): Uses coordinator_session to send notification
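
The repeated `grep | sed | sed` pipelines can be folded into one function. This also avoids a subtle failure: `grep` exits non-zero when a field is missing, and under `set -euo pipefail` that aborts the hook. A minimal sketch, assuming flat single-line `key: value` frontmatter; `get_field` and the demo file are hypothetical, not part of the plugin:

```bash
#!/bin/bash
set -euo pipefail

# Hypothetical helper: print one frontmatter field, or nothing if it is absent.
# Assumes flat, single-line "key: value" entries.
get_field() {
  local file="$1" key="$2"
  awk -v key="$key" '
    /^---$/ { i++; next }                     # count frontmatter delimiters
    i == 1 && index($0, key ":") == 1 {       # key at line start, inside frontmatter
      value = substr($0, length(key) + 2)     # text after the colon
      sub(/^ +/, "", value)                   # drop leading spaces
      if (value ~ /^".*"$/) value = substr(value, 2, length(value) - 2)
      print value
      exit
    }
  ' "$file"
}

# Hypothetical demo file: pr_number appears only in the body
DEMO_FILE=$(mktemp)
cat > "$DEMO_FILE" <<'EOF'
---
agent_name: auth-implementation
additional_instructions: "Use JWT tokens, not sessions"
---
pr_number: 999
EOF

AGENT_NAME=$(get_field "$DEMO_FILE" agent_name)
INSTRUCTIONS=$(get_field "$DEMO_FILE" additional_instructions)
PR_NUMBER=$(get_field "$DEMO_FILE" pr_number)  # Empty, and the script keeps running
rm -f "$DEMO_FILE"

echo "$AGENT_NAME: $INSTRUCTIONS (PR: ${PR_NUMBER:-none})"
```

Nested maps, lists, and multi-line values still call for a real YAML parser.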

### Creation

**File:** `commands/launch-swarm.md`

Settings files are created during swarm launch with:

```bash
mkdir -p "$WORKTREE_PATH/.claude"  # A fresh worktree may not have this directory yet
cat > "$WORKTREE_PATH/.claude/multi-agent-swarm.local.md" <<EOF
---
agent_name: $AGENT_NAME
task_number: $TASK_ID
pr_number: TBD
coordinator_session: $COORDINATOR_SESSION
enabled: true
dependencies: [$DEPENDENCIES]
additional_instructions: "$EXTRA_INSTRUCTIONS"
---

# Task: $TASK_DESCRIPTION

$TASK_DETAILS
EOF
```
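
Because `$EXTRA_INSTRUCTIONS` is pasted between double quotes, a value that itself contains `"` produces invalid YAML. One way to guard against this is to escape the value first. A sketch assuming single-line values; `yaml_quote` and the sample values are hypothetical:

```bash
#!/bin/bash
set -euo pipefail

# Hypothetical helper: emit a YAML double-quoted scalar for a single-line value
# by prefixing every backslash and double quote with a backslash.
yaml_quote() {
  printf '"%s"' "$(printf '%s\n' "$1" | sed 's/[\\"]/\\&/g')"
}

# Hypothetical values standing in for the launch-time variables
WORKTREE_PATH=$(mktemp -d)
EXTRA_INSTRUCTIONS='Name the cookie "session_id"'
SETTINGS_FILE="$WORKTREE_PATH/.claude/multi-agent-swarm.local.md"

mkdir -p "$WORKTREE_PATH/.claude"
cat > "$SETTINGS_FILE" <<EOF
---
enabled: true
additional_instructions: $(yaml_quote "$EXTRA_INSTRUCTIONS")
---
EOF

cat "$SETTINGS_FILE"
```

A reader that only strips the outer quotes will still see the `\"` escapes, so escaped values are best read back with a YAML parser.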

### Updates

The `pr_number` field starts as `TBD` and is updated once the PR is created:

```bash
# Update pr_number field
sed "s/^pr_number: .*/pr_number: $PR_NUM/" \
  ".claude/multi-agent-swarm.local.md" > temp.md
mv temp.md ".claude/multi-agent-swarm.local.md"
```
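
The `sed` substitution is fine for a numeric PR number, but it breaks on values containing `/` or `&`, and it also rewrites matching lines in the markdown body. A possible alternative swaps in `awk`, passes the value through the environment so it is treated literally, and touches only the frontmatter. `set_field` and the demo file are hypothetical:

```bash
#!/bin/bash
set -euo pipefail

# Hypothetical helper: replace an existing frontmatter field with a literal value.
set_field() {
  local file="$1" tmp="$1.tmp.$$"
  KEY="$2" VALUE="$3" awk '
    /^---$/ { i++ }                                  # i == 1 inside the frontmatter
    i == 1 && index($0, ENVIRON["KEY"] ":") == 1 {
      print ENVIRON["KEY"] ": " ENVIRON["VALUE"]     # no regex or escape processing
      next
    }
    { print }                                        # copy all other lines unchanged
  ' "$file" > "$tmp" && mv "$tmp" "$file"
}

# Hypothetical demo file with a look-alike line in the body
DEMO_FILE=$(mktemp)
cat > "$DEMO_FILE" <<'EOF'
---
pr_number: TBD
coordinator_session: team-leader
---
pr_number: TBD
EOF

set_field "$DEMO_FILE" pr_number 1234
set_field "$DEMO_FILE" coordinator_session 'team/a&b'
cat "$DEMO_FILE"
```

The helper does not add a field that is missing; it leaves the file content unchanged in that case.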

## ralph-loop Plugin

### Settings File Structure

**.claude/ralph-loop.local.md:**

```markdown
---
iteration: 1
max_iterations: 10
completion_promise: "All tests passing and build successful"
started_at: "2025-01-15T14:30:00Z"
---

Fix all the linting errors in the project.
Make sure tests pass after each fix.
Document any changes needed in CLAUDE.md.
```

### How It's Used

**File:** `hooks/stop-hook.sh`

**Purpose:** Prevent session exit and loop Claude's output back as input

**Implementation:**

```bash
#!/bin/bash
set -euo pipefail

RALPH_STATE_FILE=".claude/ralph-loop.local.md"

# Quick exit if no active loop
if [[ ! -f "$RALPH_STATE_FILE" ]]; then
  exit 0
fi

# Parse frontmatter
FRONTMATTER=$(sed -n '/^---$/,/^---$/{ /^---$/d; p; }' "$RALPH_STATE_FILE")

# Extract configuration
ITERATION=$(echo "$FRONTMATTER" | grep '^iteration:' | sed 's/iteration: *//')
MAX_ITERATIONS=$(echo "$FRONTMATTER" | grep '^max_iterations:' | sed 's/max_iterations: *//')
COMPLETION_PROMISE=$(echo "$FRONTMATTER" | grep '^completion_promise:' | sed 's/completion_promise: *//' | sed 's/^"\(.*\)"$/\1/')

# Check max iterations
if [[ $MAX_ITERATIONS -gt 0 ]] && [[ $ITERATION -ge $MAX_ITERATIONS ]]; then
  echo "🛑 Ralph loop: Max iterations ($MAX_ITERATIONS) reached."
  rm "$RALPH_STATE_FILE"
  exit 0
fi

# Read the hook's JSON input from stdin
HOOK_INPUT=$(cat)

# Get the transcript and extract the text of the last assistant message
TRANSCRIPT_PATH=$(echo "$HOOK_INPUT" | jq -r '.transcript_path')
LAST_OUTPUT=$(grep '"role":"assistant"' "$TRANSCRIPT_PATH" | tail -1 | jq -r '.message.content | map(select(.type == "text")) | map(.text) | join("\n")')

# Check for completion
if [[ "$COMPLETION_PROMISE" != "null" ]] && [[ -n "$COMPLETION_PROMISE" ]]; then
  PROMISE_TEXT=$(echo "$LAST_OUTPUT" | perl -0777 -pe 's/.*?<promise>(.*?)<\/promise>.*/$1/s; s/^\s+|\s+$//g')

  if [[ "$PROMISE_TEXT" = "$COMPLETION_PROMISE" ]]; then
    echo "✅ Ralph loop: Detected completion"
    rm "$RALPH_STATE_FILE"
    exit 0
  fi
fi

# Continue loop - increment iteration
NEXT_ITERATION=$((ITERATION + 1))

# Extract prompt from markdown body
PROMPT_TEXT=$(awk '/^---$/{i++; next} i>=2' "$RALPH_STATE_FILE")

# Update iteration counter
TEMP_FILE="${RALPH_STATE_FILE}.tmp.$$"
sed "s/^iteration: .*/iteration: $NEXT_ITERATION/" "$RALPH_STATE_FILE" > "$TEMP_FILE"
mv "$TEMP_FILE" "$RALPH_STATE_FILE"

# Block exit and feed prompt back
jq -n \
  --arg prompt "$PROMPT_TEXT" \
  --arg msg "🔄 Ralph iteration $NEXT_ITERATION" \
  '{
    "decision": "block",
    "reason": $prompt,
    "systemMessage": $msg
  }'

exit 0
```

**Key patterns:**
1. **Quick exit** (line 7-9): Skip if not active
2. **Iteration tracking** (lines 11-20): Count and enforce max iterations
3. **Promise detection** (lines 25-33): Check for completion signal in output
4. **Prompt extraction** (line 38): Read markdown body as next prompt
5. **State update** (lines 40-43): Increment iteration atomically
6. **Loop continuation** (lines 45-53): Block exit and feed prompt back
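
The stop-or-continue decision is easier to test when it is separated from file and transcript handling. The sketch below isolates that logic in a hypothetical `next_action` function and swaps the `perl` one-liner for a bash regex. It assumes numeric counters and a promise that contains no `<`. Unlike the `perl` version, which falls back to the whole output when no tag is present, it requires the `<promise>` tags:

```bash
#!/bin/bash
set -euo pipefail

# Hypothetical helper: print "stop-max", "stop-promise", or "continue".
# Assumes iteration and max are integers; max = 0 means unlimited.
next_action() {
  local iteration="$1" max="$2" promise="$3" output="$4"
  local tag='<promise>([^<]*)</promise>' found

  if (( max > 0 && iteration >= max )); then
    echo "stop-max"
    return 0
  fi

  if [[ -n "$promise" && "$promise" != "null" && "$output" =~ $tag ]]; then
    found="${BASH_REMATCH[1]}"
    found="${found#"${found%%[![:space:]]*}"}"  # trim leading whitespace
    found="${found%"${found##*[![:space:]]}"}"  # trim trailing whitespace
    if [[ "$found" == "$promise" ]]; then
      echo "stop-promise"
      return 0
    fi
  fi

  echo "continue"
}

next_action 10 10 "DONE" "still working"                     # stop-max
next_action 3 10 "DONE" "ok <promise> DONE </promise>"       # stop-promise
next_action 3 10 "DONE" "DONE"                               # continue
```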

### Creation

**File:** `scripts/setup-ralph-loop.sh`

```bash
#!/bin/bash
PROMPT="$1"
MAX_ITERATIONS="${2:-0}"
COMPLETION_PROMISE="${3:-}"

# Create state file (and its directory, if missing)
mkdir -p .claude
cat > ".claude/ralph-loop.local.md" <<EOF
---
iteration: 1
max_iterations: $MAX_ITERATIONS
completion_promise: "$COMPLETION_PROMISE"
started_at: "$(date -Iseconds)"
---

$PROMPT
EOF

echo "Ralph loop initialized: .claude/ralph-loop.local.md"
```
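
The setup script writes its arguments straight into the state file, so a bad value only surfaces later, inside the stop hook. One option is to reject such input before writing. A sketch with a hypothetical `validate_setup_args` function; the specific rules are assumptions derived from how the hook parses each field:

```bash
#!/bin/bash
set -euo pipefail

# Hypothetical helper: return non-zero if the arguments would produce
# a state file the stop hook cannot parse (rules are assumptions).
validate_setup_args() {
  local prompt="${1:-}" max="${2:-0}" promise="${3:-}"

  if [[ -z "$prompt" ]]; then
    echo "Error: prompt is required" >&2
    return 1
  fi

  # No leading zeros: bash arithmetic would read them as octal
  if [[ ! "$max" =~ ^(0|[1-9][0-9]*)$ ]]; then
    echo "Error: max iterations must be a non-negative integer" >&2
    return 1
  fi

  # The promise is stored as a one-line, double-quoted value
  if [[ "$promise" == *'"'* || "$promise" == *$'\n'* ]]; then
    echo "Error: promise must not contain double quotes or newlines" >&2
    return 1
  fi
}

if validate_setup_args "Fix all the linting errors" 10 "All tests passing"; then
  echo "Arguments OK"
fi
```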

## Pattern Comparison

| Feature | multi-agent-swarm | ralph-loop |
|---------|-------------------|--------------|
| **File** | `.claude/multi-agent-swarm.local.md` | `.claude/ralph-loop.local.md` |
| **Purpose** | Agent coordination state | Loop iteration state |
| **Frontmatter** | Agent metadata | Loop configuration |
| **Body** | Task assignment | Prompt to loop |
| **Updates** | PR number, status | Iteration counter |
| **Deletion** | Manual or on completion | On loop exit |
| **Hook** | Stop (notifications) | Stop (loop control) |

## Best Practices from Real Plugins

### 1. Quick Exit Pattern

Both plugins check file existence first:

```bash
if [[ ! -f "$STATE_FILE" ]]; then
  exit 0  # Not active
fi
```

**Why:** Avoids errors when the plugin isn't configured and keeps the hook fast, since no parsing happens.

### 2. Enabled Flag

Both use an `enabled` field for explicit control:

```yaml
enabled: true
```

**Why:** Allows temporary deactivation without deleting the file and losing its settings.
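
The existence check and the flag check can be combined into one guard at the top of a hook. A minimal sketch, assuming the flag is written as an unquoted `enabled: true`; `is_active` and the demo files are hypothetical:

```bash
#!/bin/bash
set -euo pipefail

# Hypothetical helper: succeed only if the file exists and its
# frontmatter contains an unquoted "enabled: true".
is_active() {
  local file="$1"
  [[ -f "$file" ]] || return 1
  awk '/^---$/{i++; next} i==1 && /^enabled: *true *$/{found=1} END{exit !found}' "$file"
}

# Hypothetical demo files: enabled, disabled, and missing
DEMO_DIR=$(mktemp -d)
printf '%s\n' '---' 'enabled: true' '---' > "$DEMO_DIR/on.md"
printf '%s\n' '---' 'enabled: false' '---' > "$DEMO_DIR/off.md"

for name in on.md off.md missing.md; do
  if is_active "$DEMO_DIR/$name"; then
    echo "$name: active"
  else
    echo "$name: inactive"
  fi
done
```

In a hook this reduces to `is_active "$STATE_FILE" || exit 0`.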

### 3. Atomic Updates

Both use temp file + atomic move:

```bash
TEMP_FILE="${FILE}.tmp.$$"
sed "s/^field: .*/field: $NEW_VALUE/" "$FILE" > "$TEMP_FILE"
mv "$TEMP_FILE" "$FILE"
```

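**Why:** An interrupted write leaves the original file intact. Keep the temp file in the same directory, because `mv` is only an atomic rename within one filesystem.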
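
Without `set -e`, the pattern still runs `mv` after a failed `sed`, and with `set -e` it leaves the temp file behind. A sketch that handles both cases, using `mktemp` in place of the `$$` suffix; `atomic_rewrite` and the demo file are hypothetical:

```bash
#!/bin/bash
set -euo pipefail

# Hypothetical helper: filter FILE through a command and replace it
# only if the command succeeds. Usage: atomic_rewrite FILE CMD [ARGS...]
atomic_rewrite() {
  local file="$1" tmp
  shift
  tmp=$(mktemp "${file}.XXXXXX")  # same directory, so mv is a rename
  if "$@" < "$file" > "$tmp"; then
    mv "$tmp" "$file"
  else
    rm -f "$tmp"                  # clean up and keep the original
    return 1
  fi
}

# Hypothetical demo state file
DEMO_DIR=$(mktemp -d)
echo 'iteration: 1' > "$DEMO_DIR/state.md"

atomic_rewrite "$DEMO_DIR/state.md" sed 's/^iteration: .*/iteration: 2/'
atomic_rewrite "$DEMO_DIR/state.md" false || echo "Update failed, original kept"
cat "$DEMO_DIR/state.md"
```

`mktemp` creates owner-only files, so the rewritten file ends up with those permissions.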

### 4. Quote Handling

Both strip surrounding quotes from YAML values:

```bash
sed 's/^"\(.*\)"$/\1/'
```

**Why:** YAML allows both `field: value` and `field: "value"`.
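
YAML also accepts single-quoted values (`field: 'value'`), which this `sed` expression leaves untouched. A possible extension strips one layer of either quote style; `strip_quotes` is a hypothetical name, and escape sequences inside the value are not decoded:

```bash
#!/bin/bash
set -euo pipefail

# Hypothetical filter: strip one layer of matching double or single quotes.
# "t" skips the second substitution when the first one matched.
strip_quotes() {
  sed -e 's/^"\(.*\)"$/\1/' -e t -e "s/^'\(.*\)'\$/\1/"
}

echo '"team-leader"' | strip_quotes   # team-leader
echo "'team-leader'" | strip_quotes   # team-leader
echo 'team-leader' | strip_quotes     # team-leader
```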

### 5. Error Handling

Both handle missing/corrupt files gracefully:

```bash
if [[ ! -f "$FILE" ]]; then
  exit 0  # No error, just not configured
fi

if [[ -z "$CRITICAL_FIELD" ]]; then
  echo "Settings file corrupt" >&2
  rm "$FILE"  # Clean up
  exit 0
fi
```

**Why:** A missing or broken settings file deactivates the plugin instead of crashing the hook.
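
Deleting a corrupt file also discards the user's prompt or task notes. A gentler variant moves it aside, which deactivates the plugin just the same. A sketch that treats a non-numeric `iteration` as corruption; `check_state` and the `.corrupt` suffix are assumptions, not plugin behavior:

```bash
#!/bin/bash
set -euo pipefail

# Hypothetical helper: if the iteration field is missing or non-numeric,
# rename the file with an assumed ".corrupt" suffix and return non-zero.
check_state() {
  local file="$1" iteration
  iteration=$(awk '/^---$/{i++; next} i==1 && /^iteration:/{print $2; exit}' "$file")
  if [[ ! "$iteration" =~ ^[0-9]+$ ]]; then
    echo "Settings file corrupt, moved to $file.corrupt" >&2
    mv "$file" "$file.corrupt"
    return 1
  fi
}

# Hypothetical demo files
DEMO_DIR=$(mktemp -d)
printf '%s\n' '---' 'iteration: 3' '---' 'Prompt' > "$DEMO_DIR/good.md"
printf '%s\n' '---' 'iteration: three' '---' 'Prompt' > "$DEMO_DIR/bad.md"

check_state "$DEMO_DIR/good.md" && echo "good.md is valid"
check_state "$DEMO_DIR/bad.md" || echo "bad.md was set aside"
```

A renamed file no longer ends in `.local.md`, so it may need its own `.gitignore` entry.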

## Anti-Patterns to Avoid

### ❌ Hardcoded Paths

```bash
# BAD
FILE="/Users/alice/.claude/my-plugin.local.md"

# GOOD
FILE=".claude/my-plugin.local.md"
```
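
A relative path only resolves correctly when the hook runs from the project root. A sketch that anchors the path explicitly, assuming the hook environment provides a `CLAUDE_PROJECT_DIR` variable (verify this against the hooks documentation) and falling back to the current directory otherwise; `settings_path` is hypothetical:

```bash
#!/bin/bash
set -euo pipefail

# Hypothetical helper: build the settings path for a plugin name.
# Assumption: CLAUDE_PROJECT_DIR points at the project root when set.
settings_path() {
  printf '%s/.claude/%s.local.md\n' "${CLAUDE_PROJECT_DIR:-.}" "$1"
}

FILE=$(settings_path my-plugin)
echo "$FILE"
```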

### ❌ Unquoted Variables

```bash
# BAD
echo $VALUE

# GOOD
echo "$VALUE"
```
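
An unquoted expansion is split on whitespace (and glob-expanded) before the command sees it. A small sketch makes the split visible by counting arguments; `count_args` and the sample value are hypothetical, and the default `IFS` is assumed:

```bash
#!/bin/bash
set -euo pipefail

# Hypothetical helper: print how many arguments it received
count_args() {
  echo "$#"
}

VALUE="Use JWT   tokens"            # Hypothetical settings value
UNQUOTED=$(count_args $VALUE)       # 3: split into separate words
QUOTED=$(count_args "$VALUE")       # 1: passed through intact

echo "unquoted=$UNQUOTED quoted=$QUOTED"
```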

### ❌ Non-Atomic Updates

```bash
# BAD: Can corrupt file if interrupted
sed -i "s/field: .*/field: $VALUE/" "$FILE"

# GOOD: Atomic
TEMP_FILE="${FILE}.tmp.$$"
sed "s/field: .*/field: $VALUE/" "$FILE" > "$TEMP_FILE"
mv "$TEMP_FILE" "$FILE"
```

### ❌ No Default Values

```bash
# BAD: Fails if field missing
if [[ $MAX -gt 100 ]]; then
  # MAX might be empty!
fi

# GOOD: Provide default
MAX=${MAX:-10}
```
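
The colon in `${MAX:-10}` matters: a missing frontmatter field leaves the variable set but empty, and only the colon form substitutes the default for an empty value. A short sketch with a hypothetical `max` field:

```bash
#!/bin/bash
set -euo pipefail

FRONTMATTER='enabled: true'  # Hypothetical frontmatter without a max field

# "|| true" keeps set -e and pipefail from aborting when grep finds nothing
MAX=$(echo "$FRONTMATTER" | grep '^max:' | sed 's/max: *//' || true)

WITH_COLON="${MAX:-10}"     # 10: default applies when unset or empty
WITHOUT_COLON="${MAX-10}"   # empty: default applies only when unset

echo "with colon: '$WITH_COLON', without colon: '$WITHOUT_COLON'"
```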

### ❌ Ignoring Edge Cases

```bash
# BAD: Assumes exactly 2 --- markers
sed -n '/^---$/,/^---$/{ /^---$/d; p; }'

# GOOD: Handles --- in body
awk '/^---$/{i++; next} i>=2'  # For body
```
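
To see the difference, run the approaches against a file whose body contains a horizontal rule. In this sketch (the demo file is hypothetical), the `sed` range leaks body text into the frontmatter, and an `awk` rule that skips every `---` line drops the rule from the body:

```bash
#!/bin/bash
set -euo pipefail

# Hypothetical state file with a third --- in the body
DEMO_FILE=$(mktemp)
printf '%s\n' '---' 'iteration: 1' '---' 'Step one' '---' 'iteration: 99' > "$DEMO_FILE"

# The third --- reopens the range, so "iteration: 99" is included
SED_FRONT=$(sed -n '/^---$/,/^---$/{ /^---$/d; p; }' "$DEMO_FILE")

# Counting markers keeps only the real frontmatter
AWK_FRONT=$(awk '/^---$/{i++; next} i==1' "$DEMO_FILE")

# Skips every --- line, including the one that belongs to the body
LOSSY_BODY=$(awk '/^---$/{i++; next} i>=2' "$DEMO_FILE")

# Stops counting after the second marker, so the body is preserved
FULL_BODY=$(awk 'i<2 && /^---$/{i++; next} i>=2' "$DEMO_FILE")
rm -f "$DEMO_FILE"

printf '%s\n\n' "$SED_FRONT" "$AWK_FRONT" "$LOSSY_BODY" "$FULL_BODY"
```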

## Conclusion

The `.claude/plugin-name.local.md` pattern provides:
- Simple, human-readable configuration
- Local settings that stay out of version control (when gitignored)
- Per-project settings
- Easy parsing with standard shell tools
- Support for both structured config (YAML) and freeform content (markdown)
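
Git ignores these files only if a matching pattern exists. A setup script could add one idempotently, as in this sketch; `ensure_ignored` and the `.claude/*.local.md` pattern are assumptions, and an existing `.gitignore` is assumed to end with a newline:

```bash
#!/bin/bash
set -euo pipefail

# Hypothetical helper: append the assumed pattern unless that exact line exists
ensure_ignored() {
  local gitignore="$1" pattern='.claude/*.local.md'
  grep -qxF "$pattern" "$gitignore" 2>/dev/null || printf '%s\n' "$pattern" >> "$gitignore"
}

# Hypothetical demo directory; the second call adds nothing
DEMO_DIR=$(mktemp -d)
ensure_ignored "$DEMO_DIR/.gitignore"
ensure_ignored "$DEMO_DIR/.gitignore"
cat "$DEMO_DIR/.gitignore"
```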

Use this pattern for any plugin that needs user-configurable behavior or state persistence.
