# Plugin Structure Skill

Guidance on Claude Code plugin architecture, directory layout, and best practices.

## Overview

This skill covers:
- Plugin directory structure and organization
- `plugin.json` manifest configuration
- Component organization (commands, agents, skills, hooks)
- Auto-discovery mechanisms
- Portable path references with `${CLAUDE_PLUGIN_ROOT}`
- File naming conventions
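
The idea behind portable path references can be shown with a minimal sketch, assuming the placeholder is replaced with the plugin's install directory. The `expand_plugin_root` helper, the script name, and both install paths are hypothetical.

```python
def expand_plugin_root(command: str, plugin_root: str) -> str:
    """Hypothetical helper: replace the placeholder with an install directory."""
    # Plain replacement leaves other variables such as ${HOME} untouched.
    return command.replace("${CLAUDE_PLUGIN_ROOT}", plugin_root)


# Hypothetical command string, as it might appear in a hook definition.
command = "bash ${CLAUDE_PLUGIN_ROOT}/scripts/check.sh"

# Hypothetical install locations: the same command resolves under either one.
print(expand_plugin_root(command, "/opt/plugins/demo"))
# bash /opt/plugins/demo/scripts/check.sh
print(expand_plugin_root(command, "/home/dev/demo"))
# bash /home/dev/demo/scripts/check.sh
```

A hardcoded absolute path would work in only one of those locations.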

## Skill Structure

### SKILL.md (1,619 words)

Core skill content covering:
- Directory structure overview
- Plugin manifest (`plugin.json`) fields
- Component organization patterns
- `${CLAUDE_PLUGIN_ROOT}` usage
- File naming conventions
- Auto-discovery mechanism
- Best practices
- Common patterns
- Troubleshooting
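
Auto-discovery ties directory structure and file naming together: a component is found because of where it sits. A minimal sketch, assuming one conventional location per component type. The glob patterns are assumptions, and the `discover` function and sample file names are hypothetical, so treat `SKILL.md` as the authority on the real rules.

```python
import tempfile
from pathlib import Path

# Assumed conventional locations, relative to the plugin root.
PATTERNS = {
    "commands": "commands/*.md",
    "agents": "agents/*.md",
    "skills": "skills/*/SKILL.md",
    "hooks": "hooks/hooks.json",
}


def discover(plugin_root: Path) -> dict:
    """Hypothetical helper: map each component type to its matching files."""
    return {
        kind: sorted(
            path.relative_to(plugin_root).as_posix()
            for path in plugin_root.glob(pattern)
        )
        for kind, pattern in PATTERNS.items()
    }


with tempfile.TemporaryDirectory() as tmp:
    root = Path(tmp)
    # Hypothetical files; notes.txt matches no pattern and is skipped.
    for rel in ("commands/review.md", "commands/notes.txt", "skills/demo/SKILL.md"):
        path = root / rel
        path.parent.mkdir(parents=True, exist_ok=True)
        path.touch()
    found = discover(root)

print(found["commands"])  # ['commands/review.md']
print(found["skills"])    # ['skills/demo/SKILL.md']
```

Under these assumptions a misplaced or misnamed file is skipped without an error, which makes location and naming a reasonable first check when troubleshooting.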

### References

Detailed documentation in `references/` for topics that need more depth than `SKILL.md` provides:

- **manifest-reference.md**: Complete `plugin.json` field reference
  - All field descriptions and examples
  - Path resolution rules
  - Validation guidelines
  - Minimal vs. complete manifest examples

- **component-patterns.md**: Advanced organization patterns
  - Component lifecycle (discovery, activation)
  - Command organization patterns
  - Agent organization patterns
  - Skill organization patterns
  - Hook organization patterns
  - Script organization patterns
  - Cross-component patterns
  - Best practices for scalability
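
To give a feel for the validation and path resolution topics in `manifest-reference.md`, here is a minimal sketch of a manifest check. The rules are assumptions (a required kebab-case `name`, and `commands` or `agents` paths that start with `./` and contain no `..`), and `validate_manifest` is a hypothetical helper, not a Claude Code API.

```python
import re
from pathlib import PurePosixPath

# Assumed naming rule: lowercase words separated by single hyphens.
KEBAB_CASE = re.compile(r"[a-z][a-z0-9]*(-[a-z0-9]+)*")


def validate_manifest(manifest: dict) -> list:
    """Hypothetical helper: return a list of problems (empty if none are found)."""
    errors = []

    name = manifest.get("name")
    if not isinstance(name, str) or not KEBAB_CASE.fullmatch(name):
        errors.append("name must be a kebab-case string")

    # Assumed path fields; each may hold one path or a list of paths.
    for field in ("commands", "agents"):
        value = manifest.get(field, [])
        paths = [value] if isinstance(value, str) else value
        for path in paths:
            # Assumed path rule: starts with ./ and has no .. segment.
            if not path.startswith("./") or ".." in PurePosixPath(path).parts:
                errors.append(f"{field}: invalid path {path}")

    return errors


# Hypothetical manifests.
print(validate_manifest({"name": "my-plugin", "commands": "./extra"}))
# []
print(validate_manifest({"name": "my-plugin", "agents": ["/abs/agents"]}))
# ['agents: invalid path /abs/agents']
```

Collecting errors instead of raising on the first one reports every problem in a single run.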

### Examples

Three complete plugin examples in `examples/`, in order of increasing complexity:

- **minimal-plugin.md**: Simplest possible plugin
  - Single command
  - Minimal manifest
  - When to use this pattern

- **standard-plugin.md**: Well-structured production plugin
  - Multiple components (commands, agents, skills, hooks)
  - Complete manifest with metadata
  - Rich skill structure
  - Integration between components

- **advanced-plugin.md**: Enterprise-grade plugin
  - Multi-level organization
  - MCP server integration
  - Shared libraries
  - Configuration management
  - Security automation
  - Monitoring integration
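
The simplest pattern (one command plus a minimal manifest) can be sketched as a small scaffolding script. It assumes the manifest lives at `.claude-plugin/plugin.json` and needs only a `name`. The function and plugin name are hypothetical and are not taken from `minimal-plugin.md`.

```python
import json
import tempfile
from pathlib import Path


def scaffold_minimal_plugin(root: Path, name: str) -> list:
    """Hypothetical helper: write a manifest and one command, then list the files."""
    # Assumed manifest location, containing only a name field.
    manifest_dir = root / ".claude-plugin"
    manifest_dir.mkdir(parents=True)
    manifest = json.dumps({"name": name}, indent=2) + "\n"
    (manifest_dir / "plugin.json").write_text(manifest, encoding="utf-8")

    # Assumed command format: markdown with YAML frontmatter.
    commands_dir = root / "commands"
    commands_dir.mkdir()
    command = "---\ndescription: Print a greeting\n---\n\nGreet the user.\n"
    (commands_dir / "hello.md").write_text(command, encoding="utf-8")

    return sorted(
        path.relative_to(root).as_posix()
        for path in root.rglob("*")
        if path.is_file()
    )


with tempfile.TemporaryDirectory() as tmp:
    files = scaffold_minimal_plugin(Path(tmp) / "hello-plugin", "hello-plugin")

print(files)  # ['.claude-plugin/plugin.json', 'commands/hello.md']
```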

## When This Skill Triggers

Claude Code activates this skill when users:
- Ask to "create a plugin" or "scaffold a plugin"
- Need to "understand plugin structure"
- Want to "organize plugin components"
- Need to "set up plugin.json"
- Ask about "${CLAUDE_PLUGIN_ROOT}" usage
- Want to "add commands/agents/skills/hooks"
- Need "configure auto-discovery" help
- Ask about plugin architecture or best practices
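
Assuming activation is guided by the `description` field in the `SKILL.md` frontmatter, it may help to check that the description still mentions these phrases after an edit. The sketch below is a hypothetical authoring check with a made-up description; it does not model how Claude Code decides to activate a skill.

```python
# A subset of the trigger phrases listed in this README.
TRIGGERS = [
    "create a plugin",
    "scaffold a plugin",
    "set up plugin.json",
    "configure auto-discovery",
]


def missing_triggers(description: str, triggers: list) -> list:
    """Hypothetical helper: return the phrases absent from the description."""
    # Case-insensitive substring check.
    text = description.lower()
    return [phrase for phrase in triggers if phrase.lower() not in text]


# Hypothetical description text.
description = 'Use when the user asks to "create a plugin" or "scaffold a plugin".'
print(missing_triggers(description, TRIGGERS))
# ['set up plugin.json', 'configure auto-discovery']
```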

## Progressive Disclosure

The skill uses progressive disclosure to limit how much content enters the context window:

1. **SKILL.md** (~1,600 words): Core concepts and workflows
2. **References** (~6,000 words): Detailed field references and patterns
3. **Examples** (~8,000 words): Complete working examples

Claude loads references and examples only when the task requires them.
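
A rough sketch of the savings, using the approximate word counts above. It assumes `SKILL.md` is loaded whenever the skill triggers and that each optional tier is loaded whole, which overstates the cost if only one file is read. The `words_loaded` helper is hypothetical.

```python
# Approximate word counts from this README.
CORE_WORDS = 1600
OPTIONAL_WORDS = {"references": 6000, "examples": 8000}


def words_loaded(*tiers: str) -> int:
    """Hypothetical helper: core words plus each requested tier, counted once."""
    # Assumption: a requested tier is loaded in full.
    return CORE_WORDS + sum(OPTIONAL_WORDS[tier] for tier in set(tiers))


everything = words_loaded("references", "examples")
print(words_loaded())                        # 1600
print(words_loaded("references"))            # 7600
print(everything)                            # 15600
print(f"{words_loaded() / everything:.0%}")  # 10%
```

Under these assumptions, a task that needs only the core concepts loads about a tenth of the skill's content.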

## Related Skills

Use this skill alongside:
- **hook-development**: For creating plugin hooks
- **mcp-integration**: For integrating MCP servers (when available)
- **marketplace-publishing**: For publishing plugins (when available)

## Maintenance

To update this skill:
1. Keep `SKILL.md` lean and focused on core concepts
2. Move detailed information to `references/`
3. Add files to `examples/` for new common patterns
4. Update the version in the `SKILL.md` frontmatter
5. Write all documentation in imperative/infinitive form
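
Steps 1 and 4 lend themselves to automation. A minimal sketch, assuming the frontmatter is delimited by `---` lines and holds an unquoted `version: X.Y.Z` entry. The 2,000-word budget, both helper functions, and the sample text are hypothetical.

```python
import re

WORD_BUDGET = 2000  # Hypothetical limit for a lean SKILL.md body.

# Assumed frontmatter shape: a leading block between two --- lines.
FRONTMATTER = re.compile(r"\A---\n.*?\n---\n", re.DOTALL)
VERSION = re.compile(r"^version: (\d+)\.(\d+)\.(\d+)$", re.MULTILINE)


def body_word_count(text: str) -> int:
    """Hypothetical helper: count words outside the frontmatter."""
    return len(FRONTMATTER.sub("", text, count=1).split())


def bump_patch(text: str) -> str:
    """Hypothetical helper: increment the patch number in the frontmatter only."""
    front = FRONTMATTER.match(text)
    if front is None:
        raise ValueError("missing frontmatter")
    updated, count = VERSION.subn(
        lambda m: f"version: {m[1]}.{m[2]}.{int(m[3]) + 1}",
        front.group(),
        count=1,
    )
    if count == 0:
        raise ValueError("missing version field")
    return updated + text[front.end():]


# Hypothetical SKILL.md contents.
sample = "---\nname: demo\nversion: 0.1.0\n---\nUse kebab-case names.\n"
print(body_word_count(sample) <= WORD_BUDGET)  # True
print("version: 0.1.1" in bump_patch(sample))  # True
```

Restricting the substitution to the frontmatter keeps version strings in the body, such as those in sample manifests, unchanged.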
