---
name: plugin-structure
description: This skill should be used when the user asks to "create a plugin", "scaffold a plugin", "understand plugin structure", "organize plugin components", "set up plugin.json", "use ${CLAUDE_PLUGIN_ROOT}", "add commands/agents/skills/hooks", "configure auto-discovery", or needs guidance on plugin directory layout, manifest configuration, component organization, file naming conventions, or Claude Code plugin architecture best practices.
version: 0.1.0
---

# Plugin Structure for Claude Code

## Overview

Claude Code plugins follow a standard directory structure, and Claude Code discovers components automatically from their location in it. Following this structure keeps a plugin organized and maintainable, and lets its components load without extra configuration.

**Key concepts:**
- Conventional directory layout for automatic discovery
- Manifest-driven configuration in `.claude-plugin/plugin.json`
- Component-based organization (commands, agents, skills, hooks)
- Portable path references using `${CLAUDE_PLUGIN_ROOT}`
- Explicit vs. auto-discovered component loading

## Directory Structure

Every Claude Code plugin follows this organizational pattern:

```
plugin-name/
├── .claude-plugin/
│   └── plugin.json          # Required: Plugin manifest
├── commands/                 # Slash commands (.md files)
├── agents/                   # Subagent definitions (.md files)
├── skills/                   # Agent skills (subdirectories)
│   └── skill-name/
│       └── SKILL.md         # Required for each skill
├── hooks/
│   └── hooks.json           # Event handler configuration
├── .mcp.json                # MCP server definitions
└── scripts/                 # Helper scripts and utilities
```

**Critical rules:**

1. **Manifest location**: The `plugin.json` manifest MUST be in the `.claude-plugin/` directory
2. **Component locations**: All component directories (commands, agents, skills, hooks) MUST be at the plugin root, NOT nested inside `.claude-plugin/`
3. **Optional components**: Only create directories for components the plugin actually uses
4. **Naming convention**: Use kebab-case for directory and file names, except fixed names such as `SKILL.md` and `README.md`
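
The two location rules can be checked mechanically. A minimal sketch, where `check_layout` is a hypothetical helper (not part of Claude Code) that takes the plugin root as its argument:

```bash
#!/bin/bash
# check_layout is a hypothetical helper, not a Claude Code command.
# Prints each problem found and returns 1 if there are any.
check_layout() {
  local root="$1" rc=0 dir

  # Manifest location: plugin.json must be inside .claude-plugin/
  if [ ! -f "$root/.claude-plugin/plugin.json" ]; then
    echo "missing: .claude-plugin/plugin.json"
    rc=1
  fi

  # Component locations: none of these may be nested in .claude-plugin/
  for dir in commands agents skills hooks; do
    if [ -d "$root/.claude-plugin/$dir" ]; then
      echo "misplaced: .claude-plugin/$dir (move to plugin root)"
      rc=1
    fi
  done

  return "$rc"
}
```

**Usage**: `check_layout ./my-plugin && echo "layout ok"`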

## Plugin Manifest (plugin.json)

The manifest, located at `.claude-plugin/plugin.json`, defines plugin metadata and configuration.

### Required Fields

```json
{
  "name": "plugin-name"
}
```

**Name requirements:**
- Use kebab-case format (lowercase with hyphens)
- Must be unique across installed plugins
- No spaces or special characters other than hyphens
- Examples: `code-review-assistant`, `test-runner`, `api-docs`
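
The format rules can be expressed as one regular expression. A sketch, where `is_kebab_case` is a hypothetical helper and allowing digits is an assumption; it does not check uniqueness across installed plugins:

```bash
#!/bin/bash
# is_kebab_case is a hypothetical helper.
# Assumption: digits are allowed alongside lowercase letters.
# Accepts lowercase words joined by single hyphens.
is_kebab_case() {
  printf '%s\n' "$1" | LC_ALL=C grep -Eq '^[a-z0-9]+(-[a-z0-9]+)*$'
}

for name in code-review-assistant Test_Runner; do
  if is_kebab_case "$name"; then
    echo "ok: $name"
  else
    echo "invalid: $name"
  fi
done
```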

### Recommended Metadata

```json
{
  "name": "plugin-name",
  "version": "1.0.0",
  "description": "Brief explanation of plugin purpose",
  "author": {
    "name": "Author Name",
    "email": "author@example.com",
    "url": "https://example.com"
  },
  "homepage": "https://docs.example.com",
  "repository": "https://github.com/user/plugin-name",
  "license": "MIT",
  "keywords": ["testing", "automation", "ci-cd"]
}
```

**Version format**: Follow semantic versioning (MAJOR.MINOR.PATCH)
**Keywords**: Use for plugin discovery and categorization
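
A quick way to check the version string before a release. This sketch uses a hypothetical `is_semver_core` helper and accepts the MAJOR.MINOR.PATCH form, with an optional pre-release suffix such as `1.0.0-beta.2`:

```bash
#!/bin/bash
# is_semver_core is a hypothetical helper.
# Accepts MAJOR.MINOR.PATCH with an optional pre-release suffix.
# Each part is 0 or a number without leading zeros.
is_semver_core() {
  local n='(0|[1-9][0-9]*)'
  printf '%s\n' "$1" | grep -Eq "^$n\\.$n\\.$n(-[0-9A-Za-z.-]+)?\$"
}
```

**Usage**: `is_semver_core 1.0.0 && echo "version ok"`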

### Component Path Configuration

Specify custom paths for components stored outside the default locations:

```json
{
  "name": "plugin-name",
  "commands": "./custom-commands",
  "agents": ["./agents", "./specialized-agents"],
  "hooks": "./config/hooks.json",
  "mcpServers": "./.mcp.json"
}
```

**Important**: Custom paths supplement the defaults; they don't replace them. Components in both the default directories and the custom paths load.

**Path rules:**
- Must be relative to the plugin root
- Must start with `./`
- Cannot be absolute
- Can be given as an array to list multiple locations
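
The `./` prefix rule also excludes absolute paths, so a single prefix test covers both. A sketch using a hypothetical `check_component_path` helper; the existence check is an extra convenience, not one of the path rules:

```bash
#!/bin/bash
# check_component_path is a hypothetical helper.
# Arguments: plugin root, then one path value from plugin.json.
check_component_path() {
  local root="$1" rel="$2"

  # Must start with ./ (this also rejects absolute paths)
  case "$rel" in
    ./*) ;;
    *)
      echo "must start with ./: $rel"
      return 1
      ;;
  esac

  # Extra check: the path should resolve against the plugin root
  if [ ! -e "$root/$rel" ]; then
    echo "not found: $rel"
    return 1
  fi
  return 0
}
```

**Usage**: `check_component_path ./my-plugin ./custom-commands`. For an array value, call it once per entry.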

## Component Organization

### Commands

**Location**: `commands/` directory
**Format**: Markdown files with YAML frontmatter
**Auto-discovery**: All `.md` files in `commands/` load automatically

**Example structure**:
```
commands/
├── review.md        # /review command
├── test.md          # /test command
└── deploy.md        # /deploy command
```

**File format**:
```markdown
---
name: command-name
description: Command description
---

Command implementation instructions...
```

**Usage**: Commands appear as native slash commands in Claude Code, named after their file (`review.md` becomes `/review`)

### Agents

**Location**: `agents/` directory
**Format**: Markdown files with YAML frontmatter
**Auto-discovery**: All `.md` files in `agents/` load automatically

**Example structure**:
```
agents/
├── code-reviewer.md
├── test-generator.md
└── refactorer.md
```

**File format**:
```markdown
---
description: Agent role and expertise
capabilities:
  - Specific task 1
  - Specific task 2
---

Detailed agent instructions and knowledge...
```

**Usage**: Users can invoke agents manually, or Claude Code can select them automatically based on task context

### Skills

**Location**: `skills/` directory, with one subdirectory per skill
**Format**: Each skill directory contains a `SKILL.md` file
**Auto-discovery**: All `SKILL.md` files in skill subdirectories load automatically

**Example structure**:
```
skills/
├── api-testing/
│   ├── SKILL.md
│   ├── scripts/
│   │   └── test-runner.py
│   └── references/
│       └── api-spec.md
└── database-migrations/
    ├── SKILL.md
    └── examples/
        └── migration-template.sql
```

**SKILL.md format**:
```markdown
---
name: Skill Name
description: When to use this skill
version: 1.0.0
---

Skill instructions and guidance...
```

**Supporting files**: Skills can include scripts, references, examples, or assets in subdirectories

**Usage**: Claude Code activates a skill on its own when the task context matches the skill's `description`

### Hooks

**Location**: `hooks/hooks.json` or inline in `plugin.json`
**Format**: JSON configuration defining event handlers
**Registration**: Hooks register automatically when the plugin is enabled

**Example structure**:
```
hooks/
├── hooks.json           # Hook configuration
└── scripts/
    ├── validate.sh      # Hook script
    └── check-style.sh   # Hook script
```

**Configuration format**:
```json
{
  "PreToolUse": [{
    "matcher": "Write|Edit",
    "hooks": [{
      "type": "command",
      "command": "bash ${CLAUDE_PLUGIN_ROOT}/hooks/scripts/validate.sh",
      "timeout": 30
    }]
  }]
}
```

**Available events**: PreToolUse, PostToolUse, Stop, SubagentStop, SessionStart, SessionEnd, UserPromptSubmit, PreCompact, Notification

**Usage**: Hooks execute automatically in response to Claude Code events
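
One possible body for `validate.sh`. This sketch assumes the hook receives the event as JSON on stdin with a `tool_input.file_path` field, and that exit status 2 blocks the tool call. The `validate_write` function and the `.env` rule are hypothetical:

```bash
#!/bin/bash
# validate_write and the .env rule are hypothetical examples.
# Assumptions: event JSON arrives on stdin, and exit status 2 blocks the call.
validate_write() {
  local file_path
  # Simplified extraction of "file_path"; a JSON parser is more robust
  file_path=$(sed -n 's/.*"file_path"[[:space:]]*:[[:space:]]*"\([^"]*\)".*/\1/p')

  case "$file_path" in
    .env|*/.env)
      echo "Blocked: refusing to modify $file_path" >&2
      return 2
      ;;
  esac
  return 0
}

# Local check with a sample payload
echo '{"tool_input":{"file_path":"/app/.env"}}' | validate_write || echo "exit status: $?"
```

In the real hook script, replace the local check with a bare `validate_write` as the last line so its return value becomes the script's exit status.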

### MCP Servers

**Location**: `.mcp.json` at the plugin root or inline in `plugin.json`
**Format**: JSON configuration for MCP server definitions
**Auto-start**: Servers start automatically when the plugin is enabled

**Example format**:
```json
{
  "mcpServers": {
    "server-name": {
      "command": "node",
      "args": ["${CLAUDE_PLUGIN_ROOT}/servers/server.js"],
      "env": {
        "API_KEY": "${API_KEY}"
      }
    }
  }
}
```

**Usage**: Tools exposed by MCP servers become available through Claude Code's tool system

## Portable Path References

### ${CLAUDE_PLUGIN_ROOT}

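Use the `${CLAUDE_PLUGIN_ROOT}` environment variable, which holds the plugin's install directory, whenever a command or script references a file inside the plugin. Component paths in `plugin.json` are the exception and use the `./` form: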

```json
{
  "command": "bash ${CLAUDE_PLUGIN_ROOT}/scripts/run.sh"
}
```

**Why it matters**: A plugin's install location varies with:
- Installation method (marketplace, local, npm)
- Operating system conventions
- User preferences

**Where to use it**:
- Hook command paths
- MCP server command arguments
- Script execution references
- Resource file paths

**Never use**:
- Hardcoded absolute paths (`/Users/name/plugins/...`)
- Paths relative to the working directory (`./scripts/...` in commands), which resolve against the user's project rather than the plugin
- Home directory shortcuts (`~/plugins/...`)
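
A rough search can flag hardcoded absolute paths and home shortcuts before release. The `check_hardcoded_paths` helper and its pattern list are assumptions for illustration; it skips `./` paths because the manifest uses them legitimately:

```bash
#!/bin/bash
# check_hardcoded_paths is a hypothetical helper.
# Assumption: /Users/, /home/ and ~/ cover the common non-portable prefixes.
# Prints matching lines and returns 1 if any are found.
check_hardcoded_paths() {
  if grep -rnE '/Users/|/home/|~/' "$1"; then
    return 1
  fi
  return 0
}
```

**Usage**: `check_hardcoded_paths ./my-plugin`. Review matches by hand, since documentation may mention these prefixes on purpose.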

### Path Resolution Rules

**In JSON configuration fields** (hooks, MCP servers):
```json
{
  "command": "${CLAUDE_PLUGIN_ROOT}/scripts/tool.sh"
}
```

**In component files** (commands, agents, skills):
```markdown
Reference scripts at: ${CLAUDE_PLUGIN_ROOT}/scripts/helper.py
```

**In executed scripts**:
```bash
#!/bin/bash
# CLAUDE_PLUGIN_ROOT is available as an environment variable; quote it in case the path contains spaces
source "${CLAUDE_PLUGIN_ROOT}/lib/common.sh"
```
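
When a script is run by hand for testing, the variable is likely unset. One way to handle both cases, sketched with a hypothetical `plugin_root` helper and assuming the script sits one level below the plugin root (for example in `scripts/`):

```bash
#!/bin/bash
# plugin_root is a hypothetical helper; its argument is the script path.
plugin_root() {
  if [ -n "${CLAUDE_PLUGIN_ROOT:-}" ]; then
    # Prefer the value provided by Claude Code
    printf '%s\n' "$CLAUDE_PLUGIN_ROOT"
  else
    # Assumption: the script lives one level below the plugin root
    (cd "$(dirname "$1")/.." && pwd)
  fi
}

root=$(plugin_root "$0")
echo "plugin root: $root"
```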

## File Naming Conventions

### Component Files

**Commands**: Use kebab-case `.md` files
- `code-review.md` → `/code-review`
- `run-tests.md` → `/run-tests`
- `api-docs.md` → `/api-docs`

**Agents**: Use kebab-case `.md` files describing role
- `test-generator.md`
- `code-reviewer.md`
- `performance-analyzer.md`

**Skills**: Use kebab-case directory names
- `api-testing/`
- `database-migrations/`
- `error-handling/`

### Supporting Files

**Scripts**: Use descriptive kebab-case names with appropriate extensions
- `validate-input.sh`
- `generate-report.py`
- `process-data.js`

**Documentation**: Use kebab-case markdown files
- `api-reference.md`
- `migration-guide.md`
- `best-practices.md`

**Configuration**: Use standard names
- `hooks.json`
- `.mcp.json`
- `plugin.json`

## Auto-Discovery Mechanism

Claude Code automatically discovers and loads components:

1. **Plugin manifest**: Reads `.claude-plugin/plugin.json` when the plugin is enabled
2. **Commands**: Scans the `commands/` directory for `.md` files
3. **Agents**: Scans the `agents/` directory for `.md` files
4. **Skills**: Scans `skills/` for subdirectories containing `SKILL.md`
5. **Hooks**: Loads configuration from `hooks/hooks.json` or the manifest
6. **MCP servers**: Loads configuration from `.mcp.json` or the manifest
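
The default-location scan can be approximated locally to preview what should be found. This is a sketch, not Claude Code's loader: `list_components` is a hypothetical helper that ignores custom paths, inline manifest configuration, and nested subdirectories:

```bash
#!/bin/bash
# list_components is a hypothetical approximation of default discovery.
# Assumption: only default locations, one directory level deep.
list_components() {
  local root="$1" f

  for f in "$root"/commands/*.md; do
    [ -f "$f" ] || continue   # skip the unexpanded glob when nothing matches
    echo "command: /$(basename "$f" .md)"
  done

  for f in "$root"/agents/*.md; do
    [ -f "$f" ] || continue
    echo "agent: $(basename "$f" .md)"
  done

  # A skill is a subdirectory that contains SKILL.md
  for f in "$root"/skills/*/SKILL.md; do
    [ -f "$f" ] || continue
    echo "skill: $(basename "$(dirname "$f")")"
  done

  for f in hooks/hooks.json .mcp.json; do
    if [ -f "$root/$f" ]; then
      echo "config: $f"
    fi
  done
}
```

**Usage**: `list_components ./my-plugin`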

**Discovery timing**:
- Plugin installation: Components register with Claude Code
- Plugin enable: Components become available for use
- No restart required: Changes take effect on next Claude Code session

**Override behavior**: Custom paths in `plugin.json` supplement (not replace) default directories

## Best Practices

### Organization

1. **Logical grouping**: Group related components
   - Keep related commands, agents, and skills (for example, everything test-related) in the same plugin, each in its own component directory
   - Create subdirectories in `scripts/` for different purposes

2. **Minimal manifest**: Keep `plugin.json` lean
   - Only specify custom paths when necessary
   - Rely on auto-discovery for standard layouts
   - Use inline configuration only for simple cases

3. **Documentation**: Include README files
   - Plugin root: Overall purpose and usage
   - Component directories: Specific guidance (avoid `commands/` and `agents/`, where every `.md` file loads as a component)
   - Script directories: Usage and requirements

### Naming

1. **Consistency**: Use consistent naming across components
   - If a command is named `test-runner`, name the related agent `test-runner-agent`
   - Match skill directory names to their purpose

2. **Clarity**: Use descriptive names that indicate purpose
   - Good: `api-integration-testing/`, `code-quality-checker.md`
   - Avoid: `utils/`, `misc.md`, `temp.sh`

3. **Length**: Balance brevity with clarity
   - Commands: 2-3 words (`review-pr`, `run-ci`)
   - Agents: Describe role clearly (`code-reviewer`, `test-generator`)
   - Skills: Topic-focused (`error-handling`, `api-design`)

### Portability

1. **Always use `${CLAUDE_PLUGIN_ROOT}`**: Never hardcode paths
2. **Test on multiple systems**: Verify on macOS, Linux, Windows
3. **Document dependencies**: List required tools and versions
4. **Avoid system-specific features**: Use portable bash/Python constructs

### Maintenance

1. **Version consistently**: Update `version` in `plugin.json` for each release
2. **Deprecate gracefully**: Mark old components clearly before removal
3. **Document breaking changes**: Note changes affecting existing users
4. **Test thoroughly**: Verify all components work after changes

## Common Patterns

### Minimal Plugin

Single command with no dependencies:
```
my-plugin/
├── .claude-plugin/
│   └── plugin.json    # Just name field
└── commands/
    └── hello.md       # Single command
```
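
This layout can be scaffolded in a few lines. A sketch, where `scaffold_plugin` is a hypothetical helper, the plugin name is taken from the directory name, and the contents of `hello.md` are placeholder text:

```bash
#!/bin/bash
# scaffold_plugin is a hypothetical helper.
# Assumption: the directory name is already a valid kebab-case plugin name.
scaffold_plugin() {
  local root="$1"
  mkdir -p "$root/.claude-plugin" "$root/commands"

  # Manifest with only the required name field
  printf '{\n  "name": "%s"\n}\n' "$(basename "$root")" \
    > "$root/.claude-plugin/plugin.json"

  # Placeholder command file
  cat > "$root/commands/hello.md" <<'EOF'
---
description: Greet the user
---

Greet the user and ask what they are working on.
EOF
}
```

**Usage**: `scaffold_plugin ./my-plugin`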

### Full-Featured Plugin

Complete plugin with all component types:
```
my-plugin/
├── .claude-plugin/
│   └── plugin.json
├── commands/          # User-facing commands
├── agents/            # Specialized subagents
├── skills/            # Auto-activating skills
├── hooks/             # Event handlers
│   ├── hooks.json
│   └── scripts/
├── .mcp.json          # External integrations
└── scripts/           # Shared utilities
```

### Skill-Focused Plugin

Plugin providing only skills:
```
my-plugin/
├── .claude-plugin/
│   └── plugin.json
└── skills/
    ├── skill-one/
    │   └── SKILL.md
    └── skill-two/
        └── SKILL.md
```

## Troubleshooting

**Component not loading**:
- Verify the file is in the correct directory and has the correct extension
- Check YAML frontmatter syntax (commands, agents, skills)
- Ensure each skill directory contains `SKILL.md` (not `README.md` or another name)
- Confirm the plugin is enabled in Claude Code settings
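
The skill file and frontmatter checks can be partly automated. A sketch using a hypothetical `check_components` helper; it only looks for the `---` delimiters and does not validate the YAML between them:

```bash
#!/bin/bash
# check_components is a hypothetical helper.
# Prints each problem found and returns 1 if there are any.
check_components() {
  local root="$1" rc=0 d f

  # Every skill directory needs a SKILL.md
  for d in "$root"/skills/*/; do
    [ -d "$d" ] || continue
    if [ ! -f "${d}SKILL.md" ]; then
      echo "no SKILL.md: $d"
      rc=1
    fi
  done

  # Assumption: frontmatter opens on line 1 and a second --- line closes it
  for f in "$root"/commands/*.md "$root"/agents/*.md "$root"/skills/*/SKILL.md; do
    [ -f "$f" ] || continue
    if [ "$(head -n 1 "$f")" != "---" ] || [ "$(grep -c '^---$' "$f")" -lt 2 ]; then
      echo "bad frontmatter: $f"
      rc=1
    fi
  done

  return "$rc"
}
```

**Usage**: `check_components ./my-plugin`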

**Path resolution errors**:
- Replace all hardcoded paths with `${CLAUDE_PLUGIN_ROOT}`
- Verify that component paths in the manifest are relative and start with `./`
- Check that referenced files exist at the specified paths
- Inspect the value with `echo "$CLAUDE_PLUGIN_ROOT"` in a hook script
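
Hook output is not always visible in the session, so writing the value to a file can be easier to inspect. A sketch, where `log_plugin_root` and the log file name are hypothetical:

```bash
#!/bin/bash
# log_plugin_root and plugin-debug.log are hypothetical names.
# Appends the current value, or <unset>, to the file given as the argument.
log_plugin_root() {
  printf 'CLAUDE_PLUGIN_ROOT=%s\n' "${CLAUDE_PLUGIN_ROOT:-<unset>}" >> "$1"
}

log_plugin_root "${TMPDIR:-/tmp}/plugin-debug.log"
```

Trigger the hook, read the log file, and remove the call once the path is confirmed.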

**Auto-discovery not working**:
- Confirm component directories are at the plugin root (not in `.claude-plugin/`)
- Check that file names follow conventions (kebab-case, correct extensions)
- Verify that custom paths in the manifest are correct
- Restart Claude Code to reload plugin configuration

**Conflicts between plugins**:
- Use unique, descriptive component names
- Namespace commands with the plugin name if needed
- Document potential conflicts in the plugin README
- Consider command prefixes for related functionality

---

For detailed examples and advanced patterns, see the files in the `references/` and `examples/` directories.
