# Advanced Plugin Example

An enterprise-scale DevOps plugin that combines nested commands and agents, skills, hooks, three MCP servers, and shared libraries.

## Directory Structure

```
enterprise-devops/
├── .claude-plugin/
│   └── plugin.json
├── commands/
│   ├── ci/
│   │   ├── build.md
│   │   ├── test.md
│   │   └── deploy.md
│   ├── monitoring/
│   │   ├── status.md
│   │   └── logs.md
│   └── admin/
│       ├── configure.md
│       └── manage.md
├── agents/
│   ├── orchestration/
│   │   ├── deployment-orchestrator.md
│   │   └── rollback-manager.md
│   └── specialized/
│       ├── kubernetes-expert.md
│       ├── terraform-expert.md
│       └── security-auditor.md
├── skills/
│   ├── kubernetes-ops/
│   │   ├── SKILL.md
│   │   ├── references/
│   │   │   ├── deployment-patterns.md
│   │   │   ├── troubleshooting.md
│   │   │   └── security.md
│   │   ├── examples/
│   │   │   ├── basic-deployment.yaml
│   │   │   ├── stateful-set.yaml
│   │   │   └── ingress-config.yaml
│   │   └── scripts/
│   │       ├── validate-manifest.sh
│   │       └── health-check.sh
│   ├── terraform-iac/
│   │   ├── SKILL.md
│   │   ├── references/
│   │   │   └── best-practices.md
│   │   └── examples/
│   │       └── module-template/
│   └── ci-cd-pipelines/
│       ├── SKILL.md
│       └── references/
│           └── pipeline-patterns.md
├── hooks/
│   ├── hooks.json
│   └── scripts/
│       ├── security/
│       │   ├── scan-secrets.sh
│       │   ├── validate-permissions.sh
│       │   └── audit-changes.sh
│       ├── quality/
│       │   ├── check-config.sh
│       │   └── verify-tests.sh
│       └── workflow/
│           ├── notify-team.sh
│           └── update-status.sh
├── .mcp.json
├── servers/
│   ├── kubernetes-mcp/
│   │   ├── index.js
│   │   ├── package.json
│   │   └── lib/
│   ├── terraform-mcp/
│   │   ├── main.py
│   │   └── requirements.txt
│   └── github-actions-mcp/
│       ├── server.js
│       └── package.json
├── lib/
│   ├── core/
│   │   ├── logger.js
│   │   ├── config.js
│   │   └── auth.js
│   ├── integrations/
│   │   ├── slack.js
│   │   ├── pagerduty.js
│   │   └── datadog.js
│   └── utils/
│       ├── retry.js
│       └── validation.js
└── config/
    ├── environments/
    │   ├── production.json
    │   ├── staging.json
    │   └── development.json
    └── templates/
        ├── deployment.yaml
        └── service.yaml
```

## File Contents

### .claude-plugin/plugin.json

```json
{
  "name": "enterprise-devops",
  "version": "2.3.1",
  "description": "Comprehensive DevOps automation for enterprise CI/CD pipelines, infrastructure management, and monitoring",
  "author": {
    "name": "DevOps Platform Team",
    "email": "devops-platform@company.com",
    "url": "https://company.com/teams/devops"
  },
  "homepage": "https://docs.company.com/plugins/devops",
  "repository": {
    "type": "git",
    "url": "https://github.com/company/devops-plugin.git"
  },
  "license": "Apache-2.0",
  "keywords": [
    "devops",
    "ci-cd",
    "kubernetes",
    "terraform",
    "automation",
    "infrastructure",
    "deployment",
    "monitoring"
  ],
  "commands": [
    "./commands/ci",
    "./commands/monitoring",
    "./commands/admin"
  ],
  "agents": [
    "./agents/orchestration",
    "./agents/specialized"
  ],
  "hooks": "./hooks/hooks.json",
  "mcpServers": "./.mcp.json"
}
```
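
A manifest that lists this many component paths is easy to break with a typo. The sketch below is one way to check them before release, assuming each string path should start with `./` and exist under the plugin root. `findPathProblems` and the sample paths are hypothetical, not part of any plugin tooling.

```javascript
const fs = require('node:fs')
const path = require('node:path')

// Hypothetical helper: returns one message per suspicious component path.
// `exists` is injectable so the check can run without touching the disk.
function findPathProblems(manifest, pluginRoot, exists = fs.existsSync) {
  const problems = []
  for (const field of ['commands', 'agents', 'hooks', 'mcpServers']) {
    // Accept a single value or an array, and skip inline (non-string) configs
    const entries = [].concat(manifest[field] ?? []).filter((e) => typeof e === 'string')
    for (const entry of entries) {
      if (!entry.startsWith('./')) {
        // Assumption: component paths are relative and start with "./"
        problems.push(`${field}: "${entry}" does not start with ./`)
      } else if (!exists(path.join(pluginRoot, entry))) {
        problems.push(`${field}: "${entry}" not found`)
      }
    }
  }
  return problems
}

// Pretend that only commands/ci exists under a hypothetical root
const root = '/plugins/enterprise-devops'
const present = new Set([path.join(root, 'commands/ci')])
const problems = findPathProblems(
  { commands: ['./commands/ci', './commands/admin'], hooks: 'hooks/hooks.json' },
  root,
  (p) => present.has(p)
)
console.log(problems)
// [ 'commands: "./commands/admin" not found',
//   'hooks: "hooks/hooks.json" does not start with ./' ]
```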

### .mcp.json

```json
{
  "mcpServers": {
    "kubernetes": {
      "command": "node",
      "args": ["${CLAUDE_PLUGIN_ROOT}/servers/kubernetes-mcp/index.js"],
      "env": {
        "KUBECONFIG": "${KUBECONFIG}",
        "K8S_NAMESPACE": "${K8S_NAMESPACE:-default}"
      }
    },
    "terraform": {
      "command": "python",
      "args": ["${CLAUDE_PLUGIN_ROOT}/servers/terraform-mcp/main.py"],
      "env": {
        "TF_STATE_BUCKET": "${TF_STATE_BUCKET}",
        "AWS_REGION": "${AWS_REGION}"
      }
    },
    "github-actions": {
      "command": "node",
      "args": ["${CLAUDE_PLUGIN_ROOT}/servers/github-actions-mcp/server.js"],
      "env": {
        "GITHUB_TOKEN": "${GITHUB_TOKEN}",
        "GITHUB_ORG": "${GITHUB_ORG}"
      }
    }
  }
}
```
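
This config uses two placeholder forms: `${VAR}` and `${VAR:-default}`. A minimal sketch of how such values resolve (the default applies when the variable is unset); `expandEnv` is a hypothetical illustration, not the loader Claude Code uses.

```javascript
// Hypothetical expander for ${VAR} and ${VAR:-default}
function expandEnv(value, env) {
  const placeholder = /\$\{([A-Za-z_][A-Za-z0-9_]*)(?::-([^}]*))?\}/g
  return value.replace(placeholder, (_match, name, fallback) => {
    // ":-" supplies the default when the variable is unset
    if (fallback !== undefined) return env[name] ?? fallback
    // This sketch fails loudly when a required variable is missing
    if (env[name] === undefined) throw new Error(`Missing variable: ${name}`)
    return env[name]
  })
}

// Sample values; K8S_NAMESPACE is deliberately left unset
const env = { CLAUDE_PLUGIN_ROOT: '/plugins/devops' }
const entryPoint = expandEnv('${CLAUDE_PLUGIN_ROOT}/servers/kubernetes-mcp/index.js', env)
const namespace = expandEnv('${K8S_NAMESPACE:-default}', env)

console.log(entryPoint) // /plugins/devops/servers/kubernetes-mcp/index.js
console.log(namespace) // default
```

Only `K8S_NAMESPACE` has a fallback in this config; the other variables, such as `GITHUB_TOKEN`, have none.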

### commands/ci/build.md

```markdown
---
name: build
description: Trigger and monitor CI build pipeline
---

# Build Command

Trigger the CI/CD build pipeline and monitor its progress in real time.

## Process

1. **Validation**: Check prerequisites
   - Verify branch status
   - Check for uncommitted changes
   - Validate configuration files

2. **Trigger**: Start build via MCP server
   \`\`\`javascript
   // Uses github-actions MCP server
   const build = await tools.github_actions_trigger_workflow({
     workflow: 'build.yml',
     ref: currentBranch
   })
   \`\`\`

3. **Monitor**: Track build progress
   - Display real-time logs
   - Show test results as they complete
   - Alert on failures

4. **Report**: Summarize results
   - Build status
   - Test coverage
   - Performance metrics
   - Deployment readiness

## Integration

After a successful build:
- Offer to deploy to staging
- Suggest performance optimizations
- Generate deployment checklist
```
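
The Trigger and Monitor steps of this command amount to starting a run and polling until it finishes. A minimal sketch of that loop, assuming a hypothetical `client` with `triggerWorkflow` and `getRun` methods; the status values, interval, and poll limit are also assumptions.

```javascript
const sleep = (ms) => new Promise((resolve) => setTimeout(resolve, ms))

// `client` is a hypothetical wrapper around the github-actions MCP server
async function runBuild(client, ref, { intervalMs = 5000, maxPolls = 120 } = {}) {
  const { id } = await client.triggerWorkflow({ workflow: 'build.yml', ref })
  for (let poll = 1; poll <= maxPolls; poll++) {
    const run = await client.getRun(id)
    // Assumption: "completed" is the only terminal status
    if (run.status === 'completed') {
      return { id, conclusion: run.conclusion, polls: poll }
    }
    await sleep(intervalMs)
  }
  throw new Error(`Run ${id} did not finish after ${maxPolls} polls`)
}

// Stub client that walks through a fixed list of statuses, then repeats the last one
function stubClient(statuses) {
  let index = 0
  return {
    triggerWorkflow: async () => ({ id: 1 }),
    getRun: async () => ({
      status: statuses[Math.min(index++, statuses.length - 1)],
      conclusion: 'success'
    })
  }
}

runBuild(stubClient(['queued', 'in_progress', 'completed']), 'main', { intervalMs: 1 })
  .then((result) => console.log(result)) // { id: 1, conclusion: 'success', polls: 3 }
```

The poll limit keeps a stuck run from blocking the command indefinitely.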

### agents/orchestration/deployment-orchestrator.md

```markdown
---
description: Orchestrates complex multi-environment deployments with rollback capabilities and health monitoring
capabilities:
  - Plan and execute multi-stage deployments
  - Coordinate service dependencies
  - Monitor deployment health
  - Execute automated rollbacks
  - Manage deployment approvals
---

# Deployment Orchestrator Agent

Specialized agent for orchestrating complex deployments across multiple environments.

## Expertise

- **Deployment strategies**: Blue-green, canary, rolling updates
- **Dependency management**: Service startup ordering, dependency injection
- **Health monitoring**: Service health checks, metric validation
- **Rollback automation**: Automatic rollback on failure detection
- **Approval workflows**: Multi-stage approval processes

## Orchestration Process

1. **Planning Phase**
   - Analyze deployment requirements
   - Identify service dependencies
   - Generate deployment plan
   - Calculate rollback strategy

2. **Validation Phase**
   - Verify environment readiness
   - Check resource availability
   - Validate configurations
   - Run pre-deployment tests

3. **Execution Phase**
   - Deploy services in dependency order
   - Monitor health after each stage
   - Validate metrics and logs
   - Proceed to next stage on success

4. **Verification Phase**
   - Run smoke tests
   - Validate service integration
   - Check performance metrics
   - Confirm deployment success

5. **Rollback Phase** (if needed)
   - Detect failure conditions
   - Execute rollback plan
   - Restore previous state
   - Notify stakeholders

## MCP Integration

Uses multiple MCP servers:
- `kubernetes`: Deploy and manage containers
- `terraform`: Provision infrastructure
- `github-actions`: Trigger deployment pipelines

## Monitoring Integration

Integrates with monitoring tools via lib:
\`\`\`javascript
const { DatadogClient } = require('${CLAUDE_PLUGIN_ROOT}/lib/integrations/datadog')
const metrics = await DatadogClient.getMetrics(service, timeRange)
\`\`\`

## Notification Integration

Sends updates via Slack and PagerDuty:
\`\`\`javascript
const { SlackClient } = require('${CLAUDE_PLUGIN_ROOT}/lib/integrations/slack')
await SlackClient.notify({
  channel: '#deployments',
  message: 'Deployment started',
  metadata: deploymentPlan
})
\`\`\`
```
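
The agent's Execution and Rollback phases can be sketched as code: order services by dependency, deploy them one at a time, and unwind on the first failure. This sketch uses a depth-first topological sort, which is a choice made here rather than something the agent prescribes. The `ops` callbacks and service names are hypothetical.

```javascript
// Depth-first topological sort: dependencies come before their dependents
function deploymentOrder(dependencies) {
  const order = []
  const state = new Map()
  const visit = (service) => {
    if (state.get(service) === 'done') return
    if (state.get(service) === 'visiting') throw new Error(`Dependency cycle at ${service}`)
    state.set(service, 'visiting')
    for (const dep of dependencies[service] ?? []) visit(dep)
    state.set(service, 'done')
    order.push(service)
  }
  for (const service of Object.keys(dependencies)) visit(service)
  return order
}

// `ops` is a hypothetical object with deploy, isHealthy, and rollback callbacks
async function orchestrate(dependencies, ops) {
  const touched = []
  for (const service of deploymentOrder(dependencies)) {
    touched.push(service)
    let healthy = false
    try {
      await ops.deploy(service)
      healthy = await ops.isHealthy(service)
    } catch (err) {
      // A thrown error counts as a failed stage
      console.error(`${service}: ${err.message}`)
    }
    if (!healthy) {
      // Roll back in reverse order so dependents are restored first
      const rolledBack = [...touched].reverse()
      for (const name of rolledBack) await ops.rollback(name)
      return { ok: false, failed: service, rolledBack }
    }
  }
  return { ok: true, deployed: touched }
}

// Hypothetical services; "api" fails its health check
const services = { frontend: ['api'], api: ['database'], database: [] }
const ops = {
  deploy: async () => {},
  isHealthy: async (service) => service !== 'api',
  rollback: async () => {}
}
orchestrate(services, ops).then((result) => console.log(result))
// { ok: false, failed: 'api', rolledBack: [ 'api', 'database' ] }
```

Because `api` fails, `frontend` is never deployed and needs no rollback.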

### skills/kubernetes-ops/SKILL.md

```markdown
---
name: Kubernetes Operations
description: This skill should be used when deploying to Kubernetes, managing K8s resources, troubleshooting cluster issues, configuring ingress/services, scaling deployments, or working with Kubernetes manifests. Provides comprehensive Kubernetes operational knowledge and best practices.
version: 2.0.0
---

# Kubernetes Operations

Comprehensive operational knowledge for managing Kubernetes clusters and workloads.

## Overview

Manage Kubernetes infrastructure effectively through:
- Deployment strategies and patterns
- Resource configuration and optimization
- Troubleshooting and debugging
- Security best practices
- Performance tuning

## Core Concepts

### Resource Management

**Deployments**: Use for stateless applications
- Rolling updates for zero-downtime deployments
- Rollback capabilities for failed deployments
- Replica management for scaling

**StatefulSets**: Use for stateful applications
- Stable network identities
- Persistent storage
- Ordered deployment and scaling

**DaemonSets**: Use for node-level services
- Log collectors
- Monitoring agents
- Network plugins

### Configuration

**ConfigMaps**: Store non-sensitive configuration
- Environment-specific settings
- Application configuration files
- Feature flags

**Secrets**: Store sensitive data
- API keys and tokens
- Database credentials
- TLS certificates

Secret values are base64-encoded, not encrypted, by default, so use external secret management (Vault, AWS Secrets Manager) in production.

### Networking

**Services**: Expose applications internally
- ClusterIP for internal communication
- NodePort for external access (non-production)
- LoadBalancer for external access (production)

**Ingress**: HTTP/HTTPS routing
- Path-based routing
- Host-based routing
- TLS termination
- Load balancing

## Deployment Strategies

### Rolling Update

The default strategy replaces pods gradually. These values allow one extra pod at a time and keep every replica available:
\`\`\`yaml
strategy:
  type: RollingUpdate
  rollingUpdate:
    maxSurge: 1
    maxUnavailable: 0
\`\`\`

**When to use**: Standard deployments, minor updates

### Recreate

Stop all pods, then create new ones:
\`\`\`yaml
strategy:
  type: Recreate
\`\`\`

**When to use**: Stateful apps that can't run two versions at once and can tolerate downtime

### Blue-Green

Run two complete environments and switch traffic between them:
1. Deploy the new version (green)
2. Test the green environment
3. Switch traffic to green
4. Keep the old version (blue) for quick rollback

**When to use**: Critical services that need instant rollback

### Canary

Roll out gradually, starting with a subset of users:
1. Deploy the canary version (10% of traffic)
2. Monitor metrics and errors
3. Increase traffic gradually
4. Complete the rollout or roll back

**When to use**: High-risk changes that need gradual validation

## Resource Configuration

### Resource Requests and Limits

Always set both for production workloads:
\`\`\`yaml
resources:
  requests:
    memory: "256Mi"
    cpu: "250m"
  limits:
    memory: "512Mi"
    cpu: "500m"
\`\`\`

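- **Requests**: Resources the scheduler reserves for the container
- **Limits**: Maximum usage; CPU is throttled at the limit, and exceeding the memory limit can get the container OOM-killed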

### Health Checks

Essential for reliability:
\`\`\`yaml
livenessProbe:
  httpGet:
    path: /health
    port: 8080
  initialDelaySeconds: 30
  periodSeconds: 10

readinessProbe:
  httpGet:
    path: /ready
    port: 8080
  initialDelaySeconds: 5
  periodSeconds: 5
\`\`\`

- **Liveness**: Restarts containers that fail the probe
- **Readiness**: Removes unready pods from Service endpoints

## Troubleshooting

### Common Issues

1. **Pods not starting**
   - Check: `kubectl describe pod <name>`
   - Look for: Image pull errors, resource constraints
   - Fix: Verify image name, increase resources

2. **Service not reachable**
   - Check: `kubectl get svc`, `kubectl get endpoints`
   - Look for: No endpoints, wrong selector
   - Fix: Verify pod labels match service selector

3. **High memory usage**
   - Check: `kubectl top pods`
   - Look for: Pods near memory limit
   - Fix: Increase limits, optimize application

4. **Frequent restarts**
   - Check: `kubectl get pods`, `kubectl logs <name>`
   - Look for: Liveness probe failures, OOMKilled
   - Fix: Adjust health checks, increase memory

### Debugging Commands

Get pod details:
\`\`\`bash
kubectl describe pod <name>
kubectl logs <name>
kubectl logs <name> --previous  # logs from crashed container
\`\`\`

Execute commands in pod:
\`\`\`bash
kubectl exec -it <name> -- /bin/sh
kubectl exec <name> -- env
\`\`\`

Check resource usage:
\`\`\`bash
kubectl top nodes
kubectl top pods
\`\`\`

## Security Best Practices

### Pod Security

- Run as non-root user
- Use read-only root filesystem
- Drop unnecessary capabilities
- Use security contexts

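Example container-level security context (`readOnlyRootFilesystem` and `capabilities` are not valid at the pod level):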
\`\`\`yaml
securityContext:
  runAsNonRoot: true
  runAsUser: 1000
  readOnlyRootFilesystem: true
  capabilities:
    drop:
      - ALL
\`\`\`

### Network Policies

Restrict pod communication. This policy allows ingress to `app: api` pods from `app: frontend` pods in the same namespace:
\`\`\`yaml
apiVersion: networking.k8s.io/v1
kind: NetworkPolicy
metadata:
  name: api-allow
spec:
  podSelector:
    matchLabels:
      app: api
  ingress:
    - from:
      - podSelector:
          matchLabels:
            app: frontend
\`\`\`

### Secrets Management

- Never commit secrets to git
- Use external secret managers
- Rotate secrets regularly
- Limit secret access with RBAC

## Performance Optimization

### Resource Tuning

1. **Start conservative**: Set low limits initially
2. **Monitor usage**: Track actual resource consumption
3. **Adjust gradually**: Increase based on metrics
4. **Set appropriate requests**: Match typical usage
5. **Set safe limits**: 2x requests for headroom

### Horizontal Pod Autoscaling

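Scale automatically based on metrics. CPU utilization is measured as a percentage of the requested CPU, so the target pods need CPU requests: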
\`\`\`yaml
apiVersion: autoscaling/v2
kind: HorizontalPodAutoscaler
metadata:
  name: api-hpa
spec:
  scaleTargetRef:
    apiVersion: apps/v1
    kind: Deployment
    name: api
  minReplicas: 2
  maxReplicas: 10
  metrics:
    - type: Resource
      resource:
        name: cpu
        target:
          type: Utilization
          averageUtilization: 70
\`\`\`

## MCP Server Integration

This skill uses the `kubernetes` MCP server for cluster operations. The calls below are illustrative:

**List pods**:
\`\`\`javascript
const pods = await tools.k8s_list_pods({ namespace: 'default' })
\`\`\`

**Get pod logs**:
\`\`\`javascript
const logs = await tools.k8s_get_logs({ pod: 'api-xyz', container: 'app' })
\`\`\`

**Apply manifests**:
\`\`\`javascript
const result = await tools.k8s_apply_manifest({ file: 'deployment.yaml' })
\`\`\`

## Detailed References

For in-depth information:
- **Deployment patterns**: `references/deployment-patterns.md`
- **Troubleshooting guide**: `references/troubleshooting.md`
- **Security hardening**: `references/security.md`

## Example Manifests

For copy-paste examples:
- **Basic deployment**: `examples/basic-deployment.yaml`
- **StatefulSet**: `examples/stateful-set.yaml`
- **Ingress config**: `examples/ingress-config.yaml`

## Validation Scripts

For manifest validation:
\`\`\`bash
bash "${CLAUDE_PLUGIN_ROOT}/skills/kubernetes-ops/scripts/validate-manifest.sh" deployment.yaml
\`\`\`
```
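
The numbers in the skill's autoscaler and rolling-update manifests are easier to reason about with the arithmetic spelled out. A simplified sketch using the manifest values (70% CPU target, 2 to 10 replicas, `maxSurge: 1`, `maxUnavailable: 0`). It assumes a 10% tolerance band and ignores stabilization windows, scaling policies, and unready pods; both function names are hypothetical.

```javascript
// Simplified HPA rule: desired = ceil(current * utilization / target), then clamp
function desiredReplicas(current, utilization, { target = 70, min = 2, max = 10 } = {}) {
  const tolerance = 0.1 // assumption: skip scaling when within 10% of the target
  if (Math.abs(utilization / target - 1) <= tolerance) return current
  const desired = Math.ceil((current * utilization) / target)
  return Math.min(max, Math.max(min, desired))
}

// Pod-count bounds during a rolling update (absolute counts, not percentages)
function rolloutBounds(replicas, { maxSurge = 1, maxUnavailable = 0 } = {}) {
  return { maxPods: replicas + maxSurge, minAvailable: replicas - maxUnavailable }
}

console.log(desiredReplicas(4, 90)) // 6, since ceil(4 * 90 / 70) = ceil(5.14...)
console.log(desiredReplicas(4, 75)) // 4, within tolerance
console.log(desiredReplicas(8, 140)) // 10, capped from 16
console.log(rolloutBounds(4)) // { maxPods: 5, minAvailable: 4 }
```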

### hooks/hooks.json

```json
{
  "PreToolUse": [
    {
      "matcher": "Write|Edit",
      "hooks": [
        {
          "type": "command",
          "command": "bash ${CLAUDE_PLUGIN_ROOT}/hooks/scripts/security/scan-secrets.sh",
          "timeout": 30
        }
      ]
    },
    {
      "matcher": "Bash",
      "hooks": [
        {
          "type": "prompt",
          "prompt": "Evaluate if this bash command is safe for production environment. Check for destructive operations, missing safeguards, and potential security issues. Commands should be idempotent and reversible.",
          "timeout": 20
        }
      ]
    }
  ],
  "PostToolUse": [
    {
      "matcher": "Bash",
      "hooks": [
        {
          "type": "command",
          "command": "bash ${CLAUDE_PLUGIN_ROOT}/hooks/scripts/workflow/update-status.sh",
          "timeout": 15
        }
      ]
    }
  ],
  "Stop": [
    {
      "matcher": ".*",
      "hooks": [
        {
          "type": "command",
          "command": "bash ${CLAUDE_PLUGIN_ROOT}/hooks/scripts/quality/check-config.sh",
          "timeout": 45
        },
        {
          "type": "command",
          "command": "bash ${CLAUDE_PLUGIN_ROOT}/hooks/scripts/workflow/notify-team.sh",
          "timeout": 30
        }
      ]
    }
  ],
  "SessionStart": [
    {
      "matcher": ".*",
      "hooks": [
        {
          "type": "command",
          "command": "bash ${CLAUDE_PLUGIN_ROOT}/hooks/scripts/security/validate-permissions.sh",
          "timeout": 20
        }
      ]
    }
  ]
}
```
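
The contents of `scan-secrets.sh` are not shown, so the sketch below illustrates in JavaScript what such a `PreToolUse` check might do. It assumes the hook receives the event as JSON on stdin, that `Write` supplies `tool_input.content` and `Edit` supplies `tool_input.new_string`, and that exit code 2 blocks the tool call. The patterns and the `--hook` flag are hypothetical and far from exhaustive.

```javascript
const fs = require('node:fs')

// Hypothetical, incomplete pattern list; a real scanner would cover far more
const SECRET_PATTERNS = {
  'AWS access key ID': /AKIA[0-9A-Z]{16}/,
  'private key': /-----BEGIN [A-Z ]*PRIVATE KEY-----/
}

// Returns the names of the patterns found in the text about to be written
function findSecrets(event) {
  const input = event.tool_input ?? {}
  // Assumption: Write uses `content`, Edit uses `new_string`
  const text = input.content ?? input.new_string ?? ''
  return Object.keys(SECRET_PATTERNS).filter((name) => SECRET_PATTERNS[name].test(text))
}

if (process.argv.includes('--hook')) {
  // Hook mode (hypothetical flag): read the event from stdin (file descriptor 0)
  const found = findSecrets(JSON.parse(fs.readFileSync(0, 'utf8')))
  if (found.length > 0) {
    console.error(`Blocked: possible ${found.join(', ')}`)
    process.exitCode = 2 // assumption: exit code 2 blocks the tool call
  }
} else {
  // Demo mode: scan a sample event containing a fake key
  const sample = { tool_name: 'Write', tool_input: { content: 'id=AKIA' + 'X'.repeat(16) } }
  console.log(findSecrets(sample)) // [ 'AWS access key ID' ]
}
```

The message reports only the pattern name, so the secret itself is not echoed back into the session.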

## Key Features

### Multi-Level Organization

- **Commands**: Organized by function (CI, monitoring, admin)
- **Agents**: Separated by role (orchestration vs. specialized)
- **Skills**: Rich resources (references, examples, scripts)

### MCP Integration

Three custom MCP servers:
- **Kubernetes**: Cluster operations
- **Terraform**: Infrastructure provisioning
- **GitHub Actions**: CI/CD automation
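
Each server advertises its tools and answers calls to them over JSON-RPC. A minimal sketch of that dispatch for the `k8s_list_pods` tool, covering only `tools/list` and `tools/call`. It omits the initialization handshake and transport, which a production server would likely delegate to an MCP SDK; the schema and pod data are placeholders.

```javascript
// Placeholder data standing in for a real Kubernetes API call
const PODS = { default: ['api-xyz'] }

const toolRegistry = {
  k8s_list_pods: {
    description: 'List pods in a namespace',
    // Assumption: the tool takes a single optional namespace argument
    inputSchema: { type: 'object', properties: { namespace: { type: 'string' } } },
    run: ({ namespace = 'default' }) => PODS[namespace] ?? []
  }
}

// Hypothetical handler: maps one JSON-RPC request to one response
function handleRequest({ id, method, params = {} }) {
  const reply = (body) => ({ jsonrpc: '2.0', id, ...body })
  if (method === 'tools/list') {
    const tools = Object.entries(toolRegistry).map(([name, { description, inputSchema }]) =>
      ({ name, description, inputSchema }))
    return reply({ result: { tools } })
  }
  if (method === 'tools/call') {
    const tool = toolRegistry[params.name]
    if (!tool) return reply({ error: { code: -32602, message: `Unknown tool: ${params.name}` } })
    const text = JSON.stringify(tool.run(params.arguments ?? {}))
    return reply({ result: { content: [{ type: 'text', text }] } })
  }
  return reply({ error: { code: -32601, message: 'Method not found' } })
}

const response = handleRequest({
  id: 1,
  method: 'tools/call',
  params: { name: 'k8s_list_pods', arguments: { namespace: 'default' } }
})
console.log(response.result.content[0].text) // ["api-xyz"]
```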

### Shared Libraries

Reusable code in `lib/`:
- **Core**: Common utilities (logging, config, auth)
- **Integrations**: External services (Slack, PagerDuty, Datadog)
- **Utils**: Helper functions (retry, validation)
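
As an example of what belongs in `lib/utils/`, here is one possible shape for `retry.js`. The file's contents are not shown in this example, so the use of exponential backoff, the signature, and the defaults are all assumptions.

```javascript
// Hypothetical lib/utils/retry.js: retry an async call with exponential backoff
async function retry(fn, { attempts = 3, baseDelayMs = 200 } = {}) {
  for (let attempt = 1; ; attempt++) {
    try {
      return await fn(attempt)
    } catch (err) {
      // Out of attempts: surface the last error to the caller
      if (attempt >= attempts) throw err
      // The delay doubles after each failure: base, 2x base, 4x base, ...
      const delay = baseDelayMs * 2 ** (attempt - 1)
      await new Promise((resolve) => setTimeout(resolve, delay))
    }
  }
}

module.exports = { retry }

// Demo: a call that fails twice and then succeeds
const flaky = async (attempt) => {
  if (attempt < 3) throw new Error('temporary failure')
  return `succeeded on attempt ${attempt}`
}
retry(flaky, { baseDelayMs: 1 }).then(console.log) // succeeded on attempt 3
```

Retries are only safe for idempotent calls, such as reading metrics; retrying a deployment trigger could start duplicate runs.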

### Configuration Management

Environment-specific configs in `config/`:
- **Environments**: Per-environment settings
- **Templates**: Reusable deployment templates
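
One way these two directories could work together is to load an environment file and substitute its values into a template. A minimal sketch, assuming a `{{key}}` placeholder syntax and sample settings that this plugin does not define; both function names are hypothetical.

```javascript
const fs = require('node:fs')
const path = require('node:path')

// Matches the files in config/environments/
const ENVIRONMENTS = ['production', 'staging', 'development']

// Hypothetical loader; the allowlist rejects typos and path traversal
function loadEnvironment(pluginRoot, name) {
  if (!ENVIRONMENTS.includes(name)) throw new Error(`Unknown environment: ${name}`)
  const file = path.join(pluginRoot, 'config', 'environments', `${name}.json`)
  return JSON.parse(fs.readFileSync(file, 'utf8'))
}

// Assumption: templates mark substitution points as {{key}}
function renderTemplate(template, settings) {
  return template.replace(/\{\{(\w+)\}\}/g, (_match, key) => {
    if (settings[key] === undefined) throw new Error(`Missing setting: ${key}`)
    return String(settings[key])
  })
}

// Sample settings standing in for the result of loadEnvironment(root, 'staging')
const staging = { namespace: 'staging', replicas: 2 }
const rendered = renderTemplate('namespace: {{namespace}}\nreplicas: {{replicas}}', staging)
console.log(rendered)
// namespace: staging
// replicas: 2
```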

### Security Automation

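Hooks run security and configuration checks at several points:
- Secret scanning before writes and edits (`PreToolUse`)
- Prompt-based safety review before Bash commands (`PreToolUse`)
- Permission validation on session start (`SessionStart`)
- Configuration checks when Claude finishes responding (`Stop`)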
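
Which check runs before a tool call depends on the `matcher` values in `hooks/hooks.json`. The sketch below models that selection for matchers like these, which are evaluated as an exact string or a list of exact strings separated by `|` or `,`; `hooksFor` and the short labels are hypothetical.

```javascript
// Condensed from the PreToolUse entries; labels stand in for the hook objects
const preToolUse = [
  { matcher: 'Write|Edit', hooks: ['scan-secrets.sh'] },
  { matcher: 'Bash', hooks: ['safety prompt'] }
]

// Hypothetical selector for exact-string matchers
function hooksFor(groups, toolName) {
  return groups
    .filter(({ matcher }) => matcher.split(/[|,]/).map((name) => name.trim()).includes(toolName))
    .flatMap(({ hooks }) => hooks)
}

console.log(hooksFor(preToolUse, 'Edit')) // [ 'scan-secrets.sh' ]
console.log(hooksFor(preToolUse, 'Bash')) // [ 'safety prompt' ]
console.log(hooksFor(preToolUse, 'Read')) // []
```

Files written through a Bash command do not match `Write|Edit`, so they skip the secret scan and rely on the Bash prompt hook instead.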

### Monitoring Integration

Built-in monitoring through the clients in `lib/integrations/`:
- Datadog for metrics
- PagerDuty for alerts
- Slack for notifications
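
These three roles can be chained: read a metric, notify on a warning, and page on a severe value. A minimal sketch with stub clients; the thresholds, the `errorRate` field, the `'5m'` range, and the `pagerduty.trigger` method are assumptions rather than the plugin's actual interfaces.

```javascript
// Hypothetical escalation check; `warn` and `page` are assumed error-rate thresholds
async function checkErrorRate(service, clients, { warn = 0.01, page = 0.05 } = {}) {
  const { errorRate } = await clients.datadog.getMetrics(service, '5m')
  if (errorRate < warn) return 'ok'

  // At or above the warning threshold: tell the team
  const message = `${service} error rate is ${(errorRate * 100).toFixed(1)}%`
  await clients.slack.notify({ channel: '#deployments', message })
  if (errorRate < page) return 'notified'

  // At or above the paging threshold: also alert the on-call engineer
  await clients.pagerduty.trigger({ summary: message })
  return 'paged'
}

// Stub clients that report a fixed error rate and record what was sent
function stubClients(errorRate) {
  const sent = []
  return {
    sent,
    datadog: { getMetrics: async () => ({ errorRate }) },
    slack: { notify: async () => sent.push('slack') },
    pagerduty: { trigger: async () => sent.push('pagerduty') }
  }
}

const demo = stubClients(0.08)
checkErrorRate('api', demo).then((outcome) => console.log(outcome, demo.sent))
// paged [ 'slack', 'pagerduty' ]
```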

## Use Cases

1. **Multi-environment deployments**: Orchestrated rollouts across dev/staging/prod
2. **Infrastructure as code**: Terraform automation with state management
3. **CI/CD automation**: Build, test, deploy pipelines
4. **Monitoring and observability**: Integrated metrics and alerting
5. **Security enforcement**: Automated security scanning and validation
6. **Team collaboration**: Slack notifications and status updates

## When to Use This Pattern

- Large-scale enterprise deployments
- Multiple environment management
- Complex CI/CD workflows
- Integrated monitoring requirements
- Security-critical infrastructure
- Team collaboration needs

## Scaling Considerations

- **Performance**: Each MCP server runs as its own process, so operations can proceed in parallel
- **Organization**: Multi-level directories keep components easy to find as their number grows
- **Maintainability**: Shared libraries reduce duplication
- **Flexibility**: Environment configs enable customization
- **Security**: Layered security hooks and validation
