# Minimal Plugin Example

A bare-bones plugin with a single command.

## Directory Structure

```
hello-world/
├── .claude-plugin/
│   └── plugin.json
└── commands/
    └── hello.md
```

## File Contents

### .claude-plugin/plugin.json

```json
{
  "name": "hello-world"
}
```

### commands/hello.md

```markdown
---
name: hello
description: Prints a friendly greeting message
---

# Hello Command

Print a friendly greeting to the user.

## Implementation

Output the following message to the user:

> Hello! This is a simple command from the hello-world plugin.
>
> Use this as a starting point for building more complex plugins.

Include the current timestamp in the greeting to show the command executed successfully.
```
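
The two files above can be created by hand or with a short script. Here is a minimal sketch, assuming Python 3 is available. The `scaffold` helper and the `HELLO_MD` constant are hypothetical names used for illustration, and the command body is a shortened copy of `commands/hello.md`.

```python
import json
from pathlib import Path

# Hypothetical constant: a shortened copy of commands/hello.md.
HELLO_MD = """\
---
name: hello
description: Prints a friendly greeting message
---

Print a friendly greeting to the user.
"""


def scaffold(parent: Path) -> Path:
    """Hypothetical helper: create hello-world/ under parent and return its path."""
    root = parent / "hello-world"

    # The manifest lives in .claude-plugin/; commands/ sits at the plugin root.
    (root / ".claude-plugin").mkdir(parents=True, exist_ok=True)
    (root / "commands").mkdir(exist_ok=True)

    # Write the manifest with its single field, then the command file.
    manifest = json.dumps({"name": "hello-world"}, indent=2) + "\n"
    (root / ".claude-plugin" / "plugin.json").write_text(manifest, encoding="utf-8")
    (root / "commands" / "hello.md").write_text(HELLO_MD, encoding="utf-8")
    return root
```

Calling `scaffold(Path("."))` creates `hello-world/` in the current directory and overwrites the two files if they already exist.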

## Usage

After installing the plugin, start Claude Code and run the command:

```
$ claude
> /hello
Hello! This is a simple command from the hello-world plugin.

Use this as a starting point for building more complex plugins.

Executed at: 2025-01-15 14:30:22 UTC
```

## Key Points

1. **Minimal manifest**: `plugin.json` contains only the required `name` field
2. **Single command**: One Markdown file in the `commands/` directory
3. **Auto-discovery**: Claude Code finds the command in `commands/` automatically, so the manifest does not need to list it
4. **No dependencies**: No scripts, hooks, or external resources
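
The first three points can be sketched as a quick layout check that reads the manifest and lists the Markdown files in `commands/`. This is an approximation for sanity-checking a plugin directory, not Claude Code's actual loader. The `inspect_plugin` helper is hypothetical, and it assumes each command is named after its file.

```python
import json
import tempfile
from pathlib import Path


def inspect_plugin(root: Path):
    """Hypothetical check: return the plugin name and its command names."""
    manifest_path = root / ".claude-plugin" / "plugin.json"
    manifest = json.loads(manifest_path.read_text(encoding="utf-8"))

    # `name` is the only field the minimal manifest must provide.
    if not manifest.get("name"):
        raise ValueError("plugin.json is missing the required 'name' field")

    # Assumption: each top-level .md file in commands/ is one command,
    # named after the file without its extension.
    commands = sorted(path.stem for path in (root / "commands").glob("*.md"))
    return manifest["name"], commands


# Build a throwaway copy of the layout and inspect it.
with tempfile.TemporaryDirectory() as tmp:
    demo = Path(tmp)
    (demo / ".claude-plugin").mkdir()
    (demo / "commands").mkdir()
    (demo / ".claude-plugin" / "plugin.json").write_text(
        '{"name": "hello-world"}', encoding="utf-8"
    )
    (demo / "commands" / "hello.md").write_text("# Hello Command\n", encoding="utf-8")
    result = inspect_plugin(demo)
    print(result)  # ('hello-world', ['hello'])
```

The manifest in this sketch never mentions `hello`; the command turns up purely because of where its file is placed.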

## When to Use This Pattern

- Quick prototypes
- Single-purpose utilities
- Learning plugin development
- Internal team tools with one specific function

## Extending This Plugin

To add more functionality:

1. **Add commands**: Create more `.md` files in `commands/`
2. **Add metadata**: Add `version`, `description`, and `author` fields to `plugin.json`
3. **Add agents**: Create an `agents/` directory containing agent definitions
4. **Add hooks**: Create `hooks/hooks.json` to handle events
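
As a rough sketch of the first two steps, the snippet below adds a second command and fills in the manifest metadata. The `extend_plugin` helper, the `goodbye` command, and all metadata values are hypothetical placeholders. It also assumes `author` is written as an object with a `name` key.

```python
import json
from pathlib import Path


def extend_plugin(root: Path) -> dict:
    """Hypothetical helper: add a command and metadata to an existing plugin."""
    # Step 1: a new file in commands/ ("goodbye" is a placeholder command).
    (root / "commands" / "goodbye.md").write_text(
        "---\n"
        "name: goodbye\n"
        "description: Prints a farewell message\n"
        "---\n\n"
        "Print a short farewell to the user.\n",
        encoding="utf-8",
    )

    # Step 2: add metadata only where the manifest does not already set it.
    manifest_path = root / ".claude-plugin" / "plugin.json"
    manifest = json.loads(manifest_path.read_text(encoding="utf-8"))
    manifest.setdefault("version", "0.1.0")  # placeholder value
    manifest.setdefault("description", "Greeting commands")  # placeholder value
    # Assumption: author is an object with a "name" key.
    manifest.setdefault("author", {"name": "Your Name"})
    manifest_path.write_text(json.dumps(manifest, indent=2) + "\n", encoding="utf-8")
    return manifest
```

Calling `extend_plugin(Path("hello-world"))` on the example plugin leaves `name` untouched. Because it uses `setdefault`, running it again does not overwrite metadata you have since edited.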
