# Standard Plugin Example

A code-quality plugin that combines commands, agents, skills, and hooks in the standard directory layout.

## Directory Structure

```
code-quality/
├── .claude-plugin/
│   └── plugin.json
├── commands/
│   ├── lint.md
│   ├── test.md
│   └── review.md
├── agents/
│   ├── code-reviewer.md
│   └── test-generator.md
├── skills/
│   ├── code-standards/
│   │   ├── SKILL.md
│   │   └── references/
│   │       └── style-guide.md
│   └── testing-patterns/
│       ├── SKILL.md
│       └── examples/
│           ├── unit-test.js
│           └── integration-test.js
├── hooks/
│   ├── hooks.json
│   └── scripts/
│       └── validate-commit.sh
└── scripts/
    ├── run-linter.sh
    └── generate-report.py
```
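The layout encodes the component names: each Markdown file in `commands/` or `agents/` is one component, and each `skills/` subdirectory with a `SKILL.md` is one skill. A minimal sketch of that convention, where `discover` is a hypothetical helper for checking your own layout, not Claude Code's loader:

```python
import tempfile
from pathlib import Path


def discover(root: Path) -> dict[str, list[str]]:
    """Hypothetical helper: list components by directory convention."""
    return {
        # One command or agent per Markdown file, named after the file stem
        "commands": sorted(p.stem for p in (root / "commands").glob("*.md")),
        "agents": sorted(p.stem for p in (root / "agents").glob("*.md")),
        # A directory counts as a skill only if it contains SKILL.md
        "skills": sorted(p.parent.name for p in (root / "skills").glob("*/SKILL.md")),
    }


with tempfile.TemporaryDirectory() as tmp:
    root = Path(tmp)
    for rel in (
        "commands/lint.md",
        "commands/test.md",
        "agents/code-reviewer.md",
        "skills/code-standards/SKILL.md",
        "skills/code-standards/references/style-guide.md",
    ):
        path = root / rel
        path.parent.mkdir(parents=True, exist_ok=True)
        path.touch()
    found = discover(root)

print(found)
```

Files under `references/` do not appear in the result because they belong to a skill rather than defining one.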

## File Contents

### .claude-plugin/plugin.json

```json
{
  "name": "code-quality",
  "version": "1.0.0",
  "description": "Comprehensive code quality tools including linting, testing, and review automation",
  "author": {
    "name": "Quality Team",
    "email": "quality@example.com"
  },
  "homepage": "https://docs.example.com/plugins/code-quality",
  "repository": "https://github.com/example/code-quality-plugin",
  "license": "MIT",
  "keywords": ["code-quality", "linting", "testing", "code-review", "automation"]
}
```
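A quick pre-release check can catch manifest typos. This is a minimal sketch: `check_manifest` is hypothetical, and it checks the kebab-case name rule, the `MAJOR.MINOR.PATCH` version rule (with an optional pre-release suffix such as `-beta.2`), and the recommended fields shown in the manifest above.

```python
import json
import re

# Manifest rules: kebab-case name, semantic version, recommended fields
KEBAB_CASE = re.compile(r"[a-z0-9]+(-[a-z0-9]+)*")
VERSION = re.compile(r"\d+\.\d+\.\d+(-[0-9A-Za-z.-]+)?")
RECOMMENDED = ("version", "description", "author", "homepage",
               "repository", "license", "keywords")


def check_manifest(text: str) -> list[str]:
    """Hypothetical helper: return a list of problems found in plugin.json."""
    manifest = json.loads(text)
    problems = []
    if not KEBAB_CASE.fullmatch(manifest.get("name", "")):
        problems.append("name must be kebab-case")
    if "version" in manifest and not VERSION.fullmatch(manifest["version"]):
        problems.append("version must be MAJOR.MINOR.PATCH")
    problems += [f"missing {key}" for key in RECOMMENDED if key not in manifest]
    return problems


problems = check_manifest('{"name": "Code Quality", "version": "1.0"}')
print(problems)
```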

### commands/lint.md

```markdown
---
name: lint
description: Run linting checks on the codebase
---

# Lint Command

Run comprehensive linting checks on the project codebase.

## Process

1. Detect project type and installed linters
2. Run appropriate linters (ESLint, Pylint, RuboCop, etc.)
3. Collect and format results
4. Report issues with file locations and severity

## Implementation

Execute the linting script:

\`\`\`bash
bash ${CLAUDE_PLUGIN_ROOT}/scripts/run-linter.sh
\`\`\`

Parse the output and present issues organized by:
- Critical issues (must fix)
- Warnings (should fix)
- Style suggestions (optional)

For each issue, show:
- File path and line number
- Issue description
- Suggested fix (if available)
```
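The grouping step can be sketched for ESLint's `--format json` output, where `severity` is 2 for errors and 1 for warnings. The `group_issues` helper, the sample report, and the rule that auto-fixable warnings count as style suggestions are assumptions for illustration.

```python
import json


def group_issues(report: str) -> dict[str, list[str]]:
    """Hypothetical helper: sort ESLint JSON messages into the three buckets."""
    groups: dict[str, list[str]] = {"critical": [], "warning": [], "style": []}
    for result in json.loads(report):
        for msg in result["messages"]:
            if msg["severity"] == 2:
                bucket = "critical"
            elif "fix" in msg:  # assumption: auto-fixable warnings are style issues
                bucket = "style"
            else:
                bucket = "warning"
            location = f"{result['filePath']}:{msg.get('line', 0)}"
            groups[bucket].append(f"{location} - {msg['message']}")
    return groups


# Illustrative input, trimmed to the fields used above
sample = json.dumps([{
    "filePath": "src/index.js",
    "messages": [
        {"severity": 2, "line": 9, "message": "Undefined variable"},
        {"severity": 1, "line": 1, "message": "Use const instead of let", "fix": {}},
    ],
}])
groups = group_issues(sample)
print(groups)
```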

### commands/test.md

```markdown
---
name: test
description: Run test suite with coverage reporting
---

# Test Command

Execute the project test suite and generate coverage reports.

## Process

1. Identify test framework (Jest, pytest, RSpec, etc.)
2. Run all tests
3. Generate coverage report
4. Identify untested code

## Output

Present results in structured format:
- Test summary (passed/failed/skipped)
- Coverage percentage by file
- Critical untested areas
- Failed test details

## Integration

After test completion, offer to:
- Fix failing tests
- Generate tests for untested code (using test-generator agent)
- Update documentation based on test changes
```
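Steps 1 and 4 of the test command can be sketched as two small functions. Both helpers, the marker-file table, and the 50% threshold are assumptions; real projects may configure a framework elsewhere, such as in `package.json` or `pyproject.toml`.

```python
from typing import Optional

# Assumption: a config file in the project root identifies the framework
MARKERS = {"jest.config.js": "jest", "pytest.ini": "pytest", ".rspec": "rspec"}


def detect_framework(filenames: set[str]) -> Optional[str]:
    """Hypothetical helper: return the first framework whose marker is present."""
    return next((fw for marker, fw in MARKERS.items() if marker in filenames), None)


def low_coverage(coverage: dict[str, float], threshold: float = 50.0) -> list[str]:
    """Hypothetical helper: files below the threshold, least covered first."""
    below = [path for path, pct in coverage.items() if pct < threshold]
    return sorted(below, key=coverage.__getitem__)


framework = detect_framework({"package.json", "jest.config.js"})
gaps = low_coverage({
    "src/api/webhooks.js": 23.0,
    "src/utils/cache.js": 0.0,
    "src/index.js": 95.0,
})
print(framework)  # jest
print(gaps)       # ['src/utils/cache.js', 'src/api/webhooks.js']
```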

### agents/code-reviewer.md

```markdown
---
description: Expert code reviewer specializing in identifying bugs, security issues, and improvement opportunities
capabilities:
  - Analyze code for potential bugs and logic errors
  - Identify security vulnerabilities
  - Suggest performance improvements
  - Ensure code follows project standards
  - Review test coverage adequacy
---

# Code Reviewer Agent

Specialized agent for comprehensive code review.

## Expertise

- **Bug detection**: Logic errors, edge cases, error handling
- **Security analysis**: Injection vulnerabilities, authentication issues, data exposure
- **Performance**: Algorithm efficiency, resource usage, optimization opportunities
- **Standards compliance**: Style guide adherence, naming conventions, documentation
- **Test coverage**: Adequacy of test cases, missing scenarios

## Review Process

1. **Initial scan**: Quick pass for obvious issues
2. **Deep analysis**: Line-by-line review of changed code
3. **Context evaluation**: Check impact on related code
4. **Best practices**: Compare against project and language standards
5. **Recommendations**: Prioritized list of improvements

## Integration with Skills

Automatically loads `code-standards` skill for project-specific guidelines.

## Output Format

For each file reviewed:
- Overall assessment
- Critical issues (must fix before merge)
- Important issues (should fix)
- Suggestions (nice to have)
- Positive feedback (what was done well)
```
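The line-by-line pass needs to know which lines changed. A minimal sketch, assuming `git diff` output with the default `a/` and `b/` prefixes; `added_lines` and the sample diff are hypothetical.

```python
import re

HUNK = re.compile(r"@@ -\d+(?:,\d+)? \+(\d+)(?:,\d+)? @@")


def added_lines(diff: str) -> dict[str, list[int]]:
    """Hypothetical helper: map each file to its added line numbers."""
    result: dict[str, list[int]] = {}
    path, line_no, in_hunk = None, 0, False
    for line in diff.splitlines():
        if line.startswith("diff --git"):
            path, in_hunk = None, False  # a new file header begins
        elif not in_hunk and line.startswith("+++ b/"):
            path = line[len("+++ b/"):]
            result[path] = []
        elif match := HUNK.match(line):
            line_no, in_hunk = int(match.group(1)), True
        elif in_hunk and path and line.startswith("+"):
            result[path].append(line_no)
            line_no += 1
        elif in_hunk and line.startswith(" "):
            line_no += 1  # context advances the new file; removed lines do not
    return result


sample = """diff --git a/src/api/users.js b/src/api/users.js
--- a/src/api/users.js
+++ b/src/api/users.js
@@ -44,3 +44,4 @@
 const id = req.params.id
-const rows = []
+const sql = 'SELECT * FROM users WHERE id = ' + id
+const rows = await db.query(sql)
 return rows
"""
changed = added_lines(sample)
print(changed)  # {'src/api/users.js': [45, 46]}
```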

### agents/test-generator.md

```markdown
---
name: test-generator
description: Generates comprehensive test suites from code analysis
capabilities:
  - Analyze code structure and logic flow
  - Generate unit tests for functions and methods
  - Create integration tests for modules
  - Design edge case and error condition tests
  - Suggest test fixtures and mocks
---

# Test Generator Agent

Specialized agent for generating comprehensive test suites.

## Expertise

- **Unit testing**: Individual function/method tests
- **Integration testing**: Module interaction tests
- **Edge cases**: Boundary conditions, error paths
- **Test organization**: Proper test structure and naming
- **Mocking**: Appropriate use of mocks and stubs

## Generation Process

1. **Code analysis**: Understand function purpose and logic
2. **Path identification**: Map all execution paths
3. **Input design**: Create test inputs covering all paths
4. **Assertion design**: Define expected outputs
5. **Test generation**: Write tests in project's framework

## Integration with Skills

Automatically loads `testing-patterns` skill for project-specific test conventions.

## Test Quality

Generated tests include:
- Happy path scenarios
- Edge cases and boundary conditions
- Error handling verification
- Mock data for external dependencies
- Clear test descriptions
```
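A suite that meets the quality checklist might look like the sketch below. The function under test, `average_order`, and its `db.get_orders` dependency are hypothetical, and `unittest` stands in for whatever framework the project uses.

```python
import unittest
from unittest.mock import Mock


def average_order(db, user_id: int) -> float:
    """Hypothetical function under test."""
    if user_id <= 0:
        raise ValueError("user_id must be positive")
    totals = db.get_orders(user_id)  # hypothetical external dependency
    return sum(totals) / len(totals) if totals else 0.0


class AverageOrderTest(unittest.TestCase):
    def setUp(self) -> None:
        self.db = Mock()  # replaces the real database

    def test_returns_mean_of_order_totals(self) -> None:  # happy path
        self.db.get_orders.return_value = [10.0, 20.0]
        self.assertEqual(average_order(self.db, 1), 15.0)

    def test_returns_zero_without_orders(self) -> None:  # boundary
        self.db.get_orders.return_value = []
        self.assertEqual(average_order(self.db, 1), 0.0)

    def test_rejects_invalid_id_before_querying(self) -> None:  # error path
        with self.assertRaises(ValueError):
            average_order(self.db, 0)
        self.db.get_orders.assert_not_called()

    def test_propagates_database_errors(self) -> None:  # dependency failure
        self.db.get_orders.side_effect = ConnectionError
        with self.assertRaises(ConnectionError):
            average_order(self.db, 1)


suite = unittest.defaultTestLoader.loadTestsFromTestCase(AverageOrderTest)
result = unittest.TextTestRunner().run(suite)
```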

### skills/code-standards/SKILL.md

```markdown
---
name: Code Standards
description: This skill should be used when reviewing code, enforcing style guidelines, checking naming conventions, or ensuring code quality standards. Provides project-specific coding standards and best practices.
version: 1.0.0
---

# Code Standards

Comprehensive coding standards and best practices for maintaining code quality.

## Overview

Enforce consistent code quality through standardized conventions for:
- Code style and formatting
- Naming conventions
- Documentation requirements
- Error handling patterns
- Security practices

## Style Guidelines

### Formatting

- **Indentation**: 2 spaces (JavaScript/TypeScript), 4 spaces (Python)
- **Line length**: Maximum 100 characters
- **Braces**: Same line for opening brace (K&R style)
- **Whitespace**: Space after commas, around operators

### Naming Conventions

- **Variables**: camelCase for JavaScript, snake_case for Python
- **Functions**: camelCase, descriptive verb-noun pairs
- **Classes**: PascalCase
- **Constants**: UPPER_SNAKE_CASE
- **Files**: kebab-case for modules

## Documentation Requirements

### Function Documentation

Every function must include:
- Purpose description
- Parameter descriptions with types
- Return value description with type
- Example usage (for public functions)

### Module Documentation

Every module must include:
- Module purpose
- Public API overview
- Usage examples
- Dependencies

## Error Handling

### Required Practices

- Never swallow errors silently
- Always log errors with context
- Use specific error types
- Provide actionable error messages
- Clean up resources in finally blocks

### Example Pattern

\`\`\`javascript
async function processData(data) {
  try {
    const result = await transform(data)
    return result
  } catch (error) {
    logger.error('Data processing failed', {
      data: sanitize(data),
      error: error.message,
      stack: error.stack
    })
    throw new DataProcessingError('Failed to process data', { cause: error })
  }
}
\`\`\`

## Security Practices

- Validate all external input
- Sanitize data before output
- Use parameterized queries
- Never log sensitive information
- Keep dependencies updated

## Detailed Guidelines

For comprehensive style guides by language, see:
- `references/style-guide.md`
```
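The same error-handling practices carry over to Python, where `raise ... from` plays the role of `cause` and `finally` handles cleanup. A minimal sketch, assuming a hypothetical `process_data` that parses JSON from a stream:

```python
import io
import json
import logging
from typing import Any, TextIO

logger = logging.getLogger(__name__)


class DataProcessingError(Exception):
    """Specific error type for processing failures."""


def process_data(stream: TextIO) -> Any:
    """Hypothetical example: parse JSON from stream and always close it."""
    try:
        return json.load(stream)
    except json.JSONDecodeError as error:
        # Log the position only, so the payload never reaches the logs
        logger.error("Data processing failed at line %d, column %d",
                     error.lineno, error.colno)
        raise DataProcessingError("Input is not valid JSON; check the source file") from error
    finally:
        stream.close()  # runs on success and on failure


stream = io.StringIO('{"id": 1}')
print(process_data(stream))  # {'id': 1}
```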

### skills/code-standards/references/style-guide.md

```markdown
# Comprehensive Style Guide

Detailed style guidelines for all supported languages.

## JavaScript/TypeScript

### Variable Declarations

Use `const` by default, `let` when reassignment needed, never `var`:

\`\`\`javascript
// Good
const MAX_RETRIES = 3
let currentTry = 0

// Bad
var MAX_RETRIES = 3
\`\`\`

### Function Declarations

Use function expressions for consistency:

\`\`\`javascript
// Good
const calculateTotal = (items) => {
  return items.reduce((sum, item) => sum + item.price, 0)
}

// Bad (inconsistent style)
function calculateTotal(items) {
  return items.reduce((sum, item) => sum + item.price, 0)
}
\`\`\`

### Async/Await

Prefer async/await over promise chains:

\`\`\`javascript
// Good
async function fetchUserData(userId) {
  const user = await db.getUser(userId)
  const orders = await db.getOrders(user.id)
  return { user, orders }
}

// Bad
function fetchUserData(userId) {
  return db.getUser(userId)
    .then(user => db.getOrders(user.id)
      .then(orders => ({ user, orders })))
}
\`\`\`

## Python

### Import Organization

Order imports: standard library, third-party, local:

\`\`\`python
# Good
import os
import sys

import numpy as np
import pandas as pd

from app.models import User
from app.utils import helper

# Bad - mixed order
from app.models import User
import numpy as np
import os
\`\`\`

### Type Hints

Use type hints for all function signatures:

\`\`\`python
# Good
def calculate_average(numbers: list[float]) -> float:
    return sum(numbers) / len(numbers)

# Bad
def calculate_average(numbers):
    return sum(numbers) / len(numbers)
\`\`\`

## Additional Languages

See language-specific guides for:
- Go: `references/go-style.md`
- Rust: `references/rust-style.md`
- Ruby: `references/ruby-style.md`
```
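Rules like the type-hint requirement can be checked mechanically as well as by review. A minimal sketch using the standard `ast` module; `missing_hints` is hypothetical, and exempting `self` and `cls` is an assumption.

```python
import ast


def missing_hints(source: str) -> list[str]:
    """Hypothetical helper: names of functions with incomplete type hints."""
    names = []
    for node in ast.walk(ast.parse(source)):
        if not isinstance(node, (ast.FunctionDef, ast.AsyncFunctionDef)):
            continue
        args = node.args
        params = [*args.posonlyargs, *args.args, *args.kwonlyargs]
        params += [p for p in (args.vararg, args.kwarg) if p is not None]
        # Assumption: self and cls do not need annotations
        untyped = [p for p in params
                   if p.annotation is None and p.arg not in ("self", "cls")]
        if untyped or node.returns is None:
            names.append(node.name)
    return names


source = """
def good(numbers: list[float]) -> float: ...
def bad(numbers): ...
"""
print(missing_hints(source))  # ['bad']
```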

### hooks/hooks.json

```json
{
  "PreToolUse": [
    {
      "matcher": "Write|Edit",
      "hooks": [
        {
          "type": "prompt",
          "prompt": "Before modifying code, verify it meets our coding standards from the code-standards skill. Check formatting, naming conventions, and documentation. If standards aren't met, suggest improvements.",
          "timeout": 30
        }
      ]
    }
  ],
  "Stop": [
    {
      "matcher": ".*",
      "hooks": [
        {
          "type": "command",
          "command": "bash ${CLAUDE_PLUGIN_ROOT}/hooks/scripts/validate-commit.sh",
          "timeout": 45
        }
      ]
    }
  ]
}
```
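The `matcher` selects which tool calls trigger a `PreToolUse` group. This sketch only approximates that selection: `hooks_for` is hypothetical, and it handles only matchers that list tool names separated by `|`, which are case-sensitive.

```python
def hooks_for(groups: list[dict], tool_name: str) -> list[str]:
    """Hypothetical helper: hook types whose matcher accepts tool_name."""
    return [
        hook["type"]
        for group in groups
        # A matcher such as "Write|Edit" lists multiple tool names
        if tool_name in group["matcher"].split("|")
        for hook in group["hooks"]
    ]


pre_tool_use = [{"matcher": "Write|Edit", "hooks": [{"type": "prompt"}]}]
print(hooks_for(pre_tool_use, "Edit"))  # ['prompt']
print(hooks_for(pre_tool_use, "Bash"))  # []
```

Files changed through the `Bash` tool never match `Write|Edit`.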

### hooks/scripts/validate-commit.sh

```bash
#!/bin/bash
# Validate code quality before task completion

set -e

# Check if there are any uncommitted changes
if [[ -z $(git status -s) ]]; then
  echo '{"systemMessage": "No changes to validate. Task complete."}'
  exit 0
fi

# Run linter on changed files
CHANGED_FILES=$(git diff --name-only --cached | grep -E '\.(js|ts|py)$' || true)

if [[ -z "$CHANGED_FILES" ]]; then
  echo '{"systemMessage": "No code files changed. Validation passed."}'
  exit 0
fi

# Run appropriate linters
ISSUES=0

for file in $CHANGED_FILES; do
  case "$file" in
    *.js|*.ts)
      if ! npx eslint "$file" --quiet; then
        ISSUES=$((ISSUES + 1))
      fi
      ;;
    *.py)
      if ! python -m pylint "$file" --errors-only; then
        ISSUES=$((ISSUES + 1))
      fi
      ;;
  esac
done

if [[ $ISSUES -gt 0 ]]; then
  echo "{\"systemMessage\": \"Found $ISSUES code quality issues. Please fix before completing.\"}"
  exit 1
fi

echo '{"systemMessage": "Code quality checks passed. Ready to commit."}'
exit 0
```
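Command hooks signal their outcome through the exit code: 0 is success, 2 is a blocking error reported via stderr, and any other code is a non-blocking error. A small harness helps confirm which path a script takes before shipping it. In this sketch, `run_hook`, its labels, and the stand-in command are hypothetical.

```python
import json
import subprocess
import sys


def run_hook(argv: list[str], payload: dict) -> tuple[str, str]:
    """Hypothetical harness: run a hook command and classify its exit code."""
    proc = subprocess.run(
        argv,
        input=json.dumps(payload),  # hooks read their event JSON from stdin
        capture_output=True,
        text=True,
        timeout=45,  # same limit as the Stop hook in hooks.json
    )
    if proc.returncode == 0:
        return "ok", proc.stdout.strip()
    if proc.returncode == 2:
        return "blocked", proc.stderr.strip()
    return "non-blocking error", proc.stderr.strip()


# Stand-in command that imitates a failing hook
stand_in = [sys.executable, "-c",
            "import sys; print('lint failed', file=sys.stderr); sys.exit(2)"]
outcome = run_hook(stand_in, {"stop_hook_active": False})
print(outcome)  # ('blocked', 'lint failed')
```

To exercise the real script, pass `["bash", "hooks/scripts/validate-commit.sh"]` as `argv` from a repository with uncommitted changes.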

## Usage Examples

### Running Commands

```
$ claude
> /lint
Running linter checks...

Critical Issues (2):
  src/api/users.js:45 - SQL injection vulnerability
  src/utils/helpers.js:12 - Unhandled promise rejection

Warnings (5):
  src/components/Button.tsx:23 - Missing PropTypes
  ...

Style Suggestions (8):
  src/index.js:1 - Use const instead of let
  ...

> /test
Running test suite...

Test Results:
  ✓ 245 passed
  ✗ 3 failed
  ○ 2 skipped

Coverage: 87.3%

Untested Files:
  src/utils/cache.js - 0% coverage
  src/api/webhooks.js - 23% coverage

Failed Tests:
  1. User API › GET /users › should handle pagination
     Expected 200, received 500
  ...
```

### Using Agents

```
> Review the changes in src/api/users.js

[code-reviewer agent selected automatically]

Code Review: src/api/users.js

Critical Issues:
  1. Line 45: SQL injection vulnerability
     - Using string concatenation for SQL query
     - Replace with parameterized query
     - Priority: CRITICAL

  2. Line 67: Missing error handling
     - Database query without try/catch
     - Could crash server on DB error
     - Priority: HIGH

Suggestions:
  1. Line 23: Consider caching user data
     - Frequent DB queries for same users
     - Add Redis caching layer
     - Priority: MEDIUM
```
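The first finding asks for a parameterized query in place of string concatenation. A minimal sketch of the difference, using Python's `sqlite3` and a hypothetical `users` table instead of the JavaScript code under review:

```python
import sqlite3

# Hypothetical table for illustration
db = sqlite3.connect(":memory:")
db.execute("CREATE TABLE users (id INTEGER, name TEXT)")
db.executemany("INSERT INTO users VALUES (?, ?)", [(1, "ada"), (2, "bob")])

malicious = "x' OR '1'='1"

# Bad: the input becomes part of the SQL text and rewrites the WHERE clause
leaked = db.execute(
    "SELECT id FROM users WHERE name = '" + malicious + "' ORDER BY id"
).fetchall()

# Good: the input is bound as a value and compared literally
safe = db.execute(
    "SELECT id FROM users WHERE name = ? ORDER BY id", (malicious,)
).fetchall()

print(leaked)  # [(1,), (2,)]
print(safe)    # []
```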

## Key Points

1. **Complete manifest**: All recommended metadata fields
2. **Multiple components**: Commands, agents, skills, hooks
3. **Rich skills**: References and examples for detailed information
4. **Automation**: Hooks enforce standards automatically
5. **Integration**: Components work together cohesively

## When to Use This Pattern

- Production plugins for distribution
- Team collaboration tools
- Plugins that enforce consistent standards
- Complex workflows with multiple entry points
