# Component Organization Patterns

Advanced patterns for organizing plugin components effectively.

## Component Lifecycle

### Discovery Phase

When Claude Code starts:

1. **Scan enabled plugins**: Read `.claude-plugin/plugin.json` for each plugin
2. **Discover components**: Look in the default directories and any custom paths from the manifest
3. **Parse definitions**: Read YAML frontmatter and configuration files
4. **Register components**: Make them available to Claude Code
5. **Initialize**: Start MCP servers and register hooks

**Timing**: Components are registered during Claude Code initialization, not continuously, so changes to component files may not take effect until the next start.
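
To preview what the discovery phase should find, the scan can be approximated from the shell. This is a minimal sketch, not Claude Code's actual loader: `list_components` is a hypothetical helper, and it assumes only the default directories are in use (custom manifest paths are ignored).

```bash
#!/bin/bash
# Hypothetical helper: approximates discovery for default paths only.
list_components() {
  local root="$1" file

  # A directory without a manifest is not treated as a plugin here.
  if [ ! -f "$root/.claude-plugin/plugin.json" ]; then
    echo "no manifest under $root" >&2
    return 1
  fi

  # Commands and agents: one Markdown file each.
  for file in "$root"/commands/*.md; do
    if [ -f "$file" ]; then echo "command $(basename "$file" .md)"; fi
  done
  for file in "$root"/agents/*.md; do
    if [ -f "$file" ]; then echo "agent $(basename "$file" .md)"; fi
  done

  # Skills: one directory each, identified by its SKILL.md.
  for file in "$root"/skills/*/SKILL.md; do
    if [ -f "$file" ]; then echo "skill $(basename "$(dirname "$file")")"; fi
  done

  # Hooks: a single configuration file.
  if [ -f "$root/hooks/hooks.json" ]; then echo "hooks hooks/hooks.json"; fi
}
```

Source the file and run `list_components .` from the plugin root.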

### Activation Phase

When components are used:

- **Commands**: User types slash command → Claude Code looks up → Executes
- **Agents**: Task arrives → Claude Code evaluates capabilities → Selects agent
- **Skills**: Task context matches description → Claude Code loads skill
- **Hooks**: Event occurs → Claude Code calls matching hooks
- **MCP Servers**: Tool call matches server capability → Forwards to server
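
The two most mechanical cases, command lookup and hook matching, can be sketched as follows. Both functions are hypothetical and simplify the real behavior: a command's name is taken from its file name, and a hook matcher either matches everything, is a list of exact strings, or is an unanchored regular expression.

```bash
#!/bin/bash
# Hypothetical: map "/build" to each build.md in the given directories.
# Plugin namespacing is ignored.
resolve_command() {
  local name="${1#/}" dir status=1
  shift
  for dir in "$@"; do
    if [ -f "$dir/$name.md" ]; then
      echo "$dir/$name.md"
      status=0
    fi
  done
  return "$status"
}

# Hypothetical: succeed when the matcher matches the tool name.
# Bash regular expressions stand in for the JavaScript ones Claude Code uses.
hook_matches() {
  local matcher="$1" tool="$2" item items
  local exact='^[A-Za-z0-9_ ,|-]+$'
  # "*" or an empty matcher matches everything.
  if [ -z "$matcher" ] || [ "$matcher" = "*" ]; then
    return 0
  fi
  # Only letters, digits, _, -, spaces, commas and |: exact strings.
  if [[ "$matcher" =~ $exact ]]; then
    IFS='|,' read -ra items <<< "$matcher"
    for item in "${items[@]}"; do
      read -r item <<< "$item"  # trim surrounding whitespace
      [ "$item" = "$tool" ] && return 0
    done
    return 1
  fi
  # Any other character: unanchored regular expression.
  [[ "$tool" =~ $matcher ]]
}
```

For example, `hook_matches 'Write|Edit' Write` succeeds, while `hook_matches 'Write|Edit' Bash` fails.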

## Command Organization Patterns

### Flat Structure

Single directory with all commands:

```
commands/
├── build.md
├── test.md
├── deploy.md
├── review.md
└── docs.md
```

**When to use**:
- 5-15 commands total
- All commands at the same abstraction level
- No clear categorization

**Advantages**:
- Simple, easy to navigate
- No configuration needed
- Fast discovery
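
Adding a command to a flat layout means creating one Markdown file. A minimal sketch, assuming a `description` frontmatter field and a plain one-line description that needs no YAML quoting; `new_command` is a hypothetical helper.

```bash
#!/bin/bash
# Hypothetical helper: scaffold <dir>/<name>.md without overwriting.
new_command() {
  local dir="$1" name="$2" description="$3"
  local file="$dir/$name.md"

  if [ -e "$file" ]; then
    echo "$file already exists" >&2
    return 1
  fi

  mkdir -p "$dir"
  # Assumption: the description is safe as an unquoted YAML scalar.
  cat > "$file" <<EOF
---
description: $description
---

Describe what /$name should do here.
EOF
}
```

Example: `new_command commands build "Build the project"`.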

### Categorized Structure

Multiple directories for different command types:

```
commands/              # Core commands
├── build.md
└── test.md

admin-commands/        # Administrative
├── configure.md
└── manage.md

workflow-commands/     # Workflow automation
├── review.md
└── deploy.md
```

**Manifest configuration**:
```json
{
  "commands": [
    "./commands",
    "./admin-commands",
    "./workflow-commands"
  ]
}
```

**When to use**:
- 15+ commands
- Clear functional categories
- Different permission levels

**Advantages**:
- Organized by purpose
- Easier to maintain
- Can restrict access by directory
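
Splitting commands across directories makes it possible to reuse a file name by accident. A small check can catch this, assuming command names come from file names; `find_duplicate_commands` is a hypothetical helper.

```bash
#!/bin/bash
# Hypothetical helper: print names that appear in more than one directory.
find_duplicate_commands() {
  local dir file
  for dir in "$@"; do
    for file in "$dir"/*.md; do
      if [ -f "$file" ]; then basename "$file" .md; fi
    done
  done | sort | uniq -d  # uniq -d keeps only repeated lines
}
```

Example: `find_duplicate_commands commands admin-commands workflow-commands`. Empty output means no collisions.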

### Hierarchical Structure

Nested organization for complex plugins:

```
commands/
├── ci/
│   ├── build.md
│   ├── test.md
│   └── lint.md
├── deployment/
│   ├── staging.md
│   └── production.md
└── management/
    ├── config.md
    └── status.md
```

**Note**: Claude Code doesn't discover nested commands automatically. List each subdirectory as a custom path:

```json
{
  "commands": [
    "./commands/ci",
    "./commands/deployment",
    "./commands/management"
  ]
}
```
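
The path list has to track the directory tree, so generating it avoids a forgotten entry. A sketch with a hypothetical `commands_array` helper, assuming one level of nesting and directory names without quotes or backslashes (no JSON escaping is done).

```bash
#!/bin/bash
# Hypothetical helper: print a JSON array of commands/ subdirectories.
# Assumption: names need no JSON escaping.
commands_array() {
  local root="$1" dir sep=""
  printf '['
  for dir in "$root"/commands/*/; do
    [ -d "$dir" ] || continue  # skip the literal glob when nothing matches
    printf '%s"./commands/%s"' "$sep" "$(basename "$dir")"
    sep=", "
  done
  printf ']\n'
}
```

Run `commands_array .` and paste the result as the value of `commands` in the manifest.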

**When to use**:
- 20+ commands
- Multi-level categorization
- Complex workflows

**Advantages**:
- Maximum organization
- Clear boundaries
- Scalable structure

## Agent Organization Patterns

### Role-Based Organization

Organize agents by their primary role:

```
agents/
├── code-reviewer.md        # Reviews code
├── test-generator.md       # Generates tests
├── documentation-writer.md # Writes docs
└── refactorer.md           # Refactors code
```

**When to use**:
- Agents have distinct, non-overlapping roles
- Users invoke agents manually
- Clear agent responsibilities

### Capability-Based Organization

Organize by specific capabilities:

```
agents/
├── python-expert.md        # Python-specific
├── typescript-expert.md    # TypeScript-specific
├── api-specialist.md       # API design
└── database-specialist.md  # Database work
```

**When to use**:
- Technology-specific agents
- Domain expertise focus
- Automatic agent selection

### Workflow-Based Organization

Organize by workflow stage:

```
agents/
├── planning-agent.md       # Planning phase
├── implementation-agent.md # Coding phase
├── testing-agent.md        # Testing phase
└── deployment-agent.md     # Deployment phase
```

**When to use**:
- Sequential workflows
- Stage-specific expertise
- Pipeline automation
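
Whichever layout you choose, reading the agent descriptions side by side helps reveal overlapping roles. A minimal sketch, assuming each agent has a single-line `description` frontmatter field; `frontmatter_field` and `list_agents` are hypothetical helpers, not a full YAML parser.

```bash
#!/bin/bash
# Hypothetical helper: print a single-line frontmatter value.
# Assumption: "key: value" on one line; multi-line YAML is not handled.
frontmatter_field() {
  awk -v key="$2" '
    NR == 1 && $0 != "---" { exit }   # file has no frontmatter
    NR > 1 && $0 == "---" { exit }    # end of frontmatter
    index($0, key ": ") == 1 { print substr($0, length(key) + 3); exit }
  ' "$1"
}

# Hypothetical helper: one "name: description" line per agent file.
list_agents() {
  local file desc
  for file in "$1"/*.md; do
    [ -f "$file" ] || continue
    desc=$(frontmatter_field "$file" description)
    printf '%s: %s\n' "$(basename "$file" .md)" "${desc:-MISSING}"
  done
}
```

Example: `list_agents agents`.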

## Skill Organization Patterns

### Topic-Based Organization

Each skill covers a specific topic:

```
skills/
├── api-design/
│   └── SKILL.md
├── error-handling/
│   └── SKILL.md
├── testing-strategies/
│   └── SKILL.md
└── performance-optimization/
    └── SKILL.md
```

**When to use**:
- Knowledge-based skills
- Educational or reference content
- Broad applicability

### Tool-Based Organization

Skills for specific tools or technologies:

```
skills/
├── docker/
│   ├── SKILL.md
│   └── references/
│       └── dockerfile-best-practices.md
├── kubernetes/
│   ├── SKILL.md
│   └── examples/
│       └── deployment.yaml
└── terraform/
    ├── SKILL.md
    └── scripts/
        └── validate-config.sh
```

**When to use**:
- Tool-specific expertise
- Complex tool configurations
- Tool best practices

### Workflow-Based Organization

Skills for complete workflows:

```
skills/
├── code-review-workflow/
│   ├── SKILL.md
│   └── references/
│       ├── checklist.md
│       └── standards.md
├── deployment-workflow/
│   ├── SKILL.md
│   └── scripts/
│       ├── pre-deploy.sh
│       └── post-deploy.sh
└── testing-workflow/
    ├── SKILL.md
    └── examples/
        └── test-structure.md
```

**When to use**:
- Multi-step processes
- Company-specific workflows
- Process automation
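
The topic, tool, and workflow layouts share one rule: each skill is a directory containing `SKILL.md`. A quick check for directories that break it might look like this (`skills_without_entry` is a hypothetical helper).

```bash
#!/bin/bash
# Hypothetical helper: print skill directories that lack a SKILL.md.
skills_without_entry() {
  local dir
  for dir in "$1"/*/; do
    [ -d "$dir" ] || continue
    # The glob keeps the trailing slash, so no separator is added.
    [ -f "${dir}SKILL.md" ] || basename "$dir"
  done
}
```

Example: `skills_without_entry skills`.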

### Skill with Rich Resources

Comprehensive skill with all resource types:

```
skills/
└── api-testing/
    ├── SKILL.md              # Core skill (1500 words)
    ├── references/
    │   ├── rest-api-guide.md
    │   ├── graphql-guide.md
    │   └── authentication.md
    ├── examples/
    │   ├── basic-test.js
    │   ├── authenticated-test.js
    │   └── integration-test.js
    ├── scripts/
    │   ├── run-tests.sh
    │   └── generate-report.py
    └── assets/
        └── test-template.json
```

**Resource usage**:
- **SKILL.md**: Overview and when to use resources
- **references/**: Detailed guides (loaded as needed)
- **examples/**: Copy-paste code samples
- **scripts/**: Executable test runners
- **assets/**: Templates and configurations
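
Because `SKILL.md` is what says when to use each resource, a file it never mentions is easy to overlook. A sketch that lists such files, assuming `SKILL.md` refers to resources by relative path (e.g. `references/rest-api-guide.md`); `unreferenced_resources` is a hypothetical helper.

```bash
#!/bin/bash
# Hypothetical helper: print resource files not mentioned in SKILL.md.
# Assumption: resources are cited by their path relative to the skill.
unreferenced_resources() {
  local skill="$1" file rel
  for file in "$skill"/{references,examples,scripts,assets}/*; do
    [ -f "$file" ] || continue
    rel="${file#"$skill"/}"  # strip the skill directory prefix
    grep -qF -- "$rel" "$skill/SKILL.md" || echo "$rel"
  done
}
```

Example: `unreferenced_resources skills/api-testing`.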

## Hook Organization Patterns

### Monolithic Configuration

Single `hooks.json` with all hooks:

```
hooks/
├── hooks.json     # All hook definitions
└── scripts/
    ├── validate-write.sh
    ├── validate-bash.sh
    └── load-context.sh
```

**hooks.json**:
```json
{
  "PreToolUse": [...],
  "PostToolUse": [...],
  "Stop": [...],
  "SessionStart": [...]
}
```
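
One way to wire up the three scripts in this layout is sketched here. `write_hooks_json` is a hypothetical helper, and the matcher values are illustrative.

```bash
#!/bin/bash
# Hypothetical helper: write a sample hooks.json into the given directory.
write_hooks_json() {
  mkdir -p "$1"
  # Quoting 'EOF' keeps ${CLAUDE_PLUGIN_ROOT} literal in the output file.
  cat > "$1/hooks.json" <<'EOF'
{
  "PreToolUse": [
    {
      "matcher": "Write|Edit",
      "hooks": [
        { "type": "command", "command": "${CLAUDE_PLUGIN_ROOT}/hooks/scripts/validate-write.sh" }
      ]
    },
    {
      "matcher": "Bash",
      "hooks": [
        { "type": "command", "command": "${CLAUDE_PLUGIN_ROOT}/hooks/scripts/validate-bash.sh" }
      ]
    }
  ],
  "SessionStart": [
    {
      "hooks": [
        { "type": "command", "command": "${CLAUDE_PLUGIN_ROOT}/hooks/scripts/load-context.sh" }
      ]
    }
  ]
}
EOF
}
```

Leaving `${CLAUDE_PLUGIN_ROOT}` unexpanded keeps the paths independent of where the plugin is installed.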

**When to use**:
- 5-10 hooks total
- Simple hook logic
- Centralized configuration

### Event-Based Organization

Separate files per event type:

```
hooks/
├── hooks.json              # Combines all
├── pre-tool-use.json       # PreToolUse hooks
├── post-tool-use.json      # PostToolUse hooks
├── stop.json               # Stop hooks
└── scripts/
    ├── validate/
    │   ├── write.sh
    │   └── bash.sh
    └── context/
        └── load.sh
```

**hooks.json** (combines):
```json
{
  "PreToolUse": ${file:./pre-tool-use.json},
  "PostToolUse": ${file:./post-tool-use.json},
  "Stop": ${file:./stop.json}
}
```

**Note**: Use build script to combine files, Claude Code doesn't support file references.
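
A minimal sketch of such a build script, assuming each per-event file holds a valid JSON array. `build_hooks` is a hypothetical name.

```bash
#!/bin/bash
# Hypothetical build step: merge per-event files into <dir>/hooks.json.
# Assumption: each input is a JSON array.
build_hooks() {
  local dir="$1" pair event file sep=""
  {
    printf '{'
    # Each pair is "EventName:file-stem".
    for pair in PreToolUse:pre-tool-use PostToolUse:post-tool-use Stop:stop; do
      event="${pair%%:*}"
      file="$dir/${pair#*:}.json"
      [ -f "$file" ] || continue  # events without a file are omitted
      printf '%s"%s": %s' "$sep" "$event" "$(cat "$file")"
      sep=", "
    done
    printf '}\n'
  } > "$dir/hooks.json"
}
```

Run `build_hooks hooks` after editing any event file. The inputs are pasted in unchecked, so validate the result, for example with `jq empty hooks/hooks.json`.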

**When to use**:
- 10+ hooks
- Different teams managing different events
- Complex hook configurations

### Purpose-Based Organization

Group by functional purpose:

```
hooks/
├── hooks.json
└── scripts/
    ├── security/
    │   ├── validate-paths.sh
    │   ├── check-credentials.sh
    │   └── scan-malware.sh
    ├── quality/
    │   ├── lint-code.sh
    │   ├── check-tests.sh
    │   └── verify-docs.sh
    └── workflow/
        ├── notify-team.sh
        └── update-status.sh
```

**When to use**:
- Many hook scripts
- Clear functional boundaries
- Team specialization
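
With scripts grouped by purpose, one hook entry can run a whole category. A sketch, assuming hook input arrives on stdin and the first failing script should stop the run; `run_category` is a hypothetical helper.

```bash
#!/bin/bash
# Hypothetical helper: run each *.sh in a category, in glob order.
# Assumption: hook input arrives on stdin.
run_category() {
  local dir="$1" input script
  input=$(cat)  # stdin can be read only once, so save it for every script
  for script in "$dir"/*.sh; do
    [ -f "$script" ] || continue
    # A bare "return" propagates the failing script's exit status.
    bash "$script" <<< "$input" || return
  done
}
```

Example: `run_category "${CLAUDE_PLUGIN_ROOT}/hooks/scripts/security"`. A team can then add a check by dropping in a file, without editing `hooks.json`.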

## Script Organization Patterns

### Flat Scripts

All scripts in a single directory:

```
scripts/
├── build.sh
├── test.py
├── deploy.sh
├── validate.js
└── report.py
```

**When to use**:
- 5-10 scripts
- All scripts are closely related
- Simple plugin

### Categorized Scripts

Group by purpose:

```
scripts/
├── build/
│   ├── compile.sh
│   └── package.sh
├── test/
│   ├── run-unit.sh
│   └── run-integration.sh
├── deploy/
│   ├── staging.sh
│   └── production.sh
└── utils/
    ├── log.sh
    └── notify.sh
```

**When to use**:
- 10+ scripts
- Clear categories
- Reusable utilities
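
As an illustration of a reusable utility, `utils/log.sh` could contain something like the following. The function names `log` and `die` and the message format are assumptions.

```bash
#!/bin/bash
# Hypothetical contents of scripts/utils/log.sh.

# Print "[LEVEL] message" to stderr so stdout stays free for real output.
log() {
  printf '[%s] %s\n' "$1" "${*:2}" >&2
}

# Log an error and exit the calling script with status 1.
die() {
  log ERROR "$@"
  exit 1
}
```

A script such as `deploy/staging.sh` can load it relative to its own location with `source "$(dirname "${BASH_SOURCE[0]}")/../utils/log.sh"`, which works regardless of the current directory.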

### Language-Based Organization

Group by programming language:

```
scripts/
├── bash/
│   ├── build.sh
│   └── deploy.sh
├── python/
│   ├── analyze.py
│   └── report.py
└── javascript/
    ├── bundle.js
    └── optimize.js
```

**When to use**:
- Multi-language scripts
- Different runtime requirements
- Language-specific dependencies
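
Since the directory names the language, a single entry point can pick the runtime. A sketch with hypothetical helpers `interpreter_for` and `run_script`, assuming the interpreters are `bash`, `python3`, and `node`.

```bash
#!/bin/bash
# Hypothetical: choose an interpreter from the script's parent directory.
# Assumption: python3 and node are the intended runtimes.
interpreter_for() {
  case "$(basename "$(dirname "$1")")" in
    bash) echo bash ;;
    python) echo python3 ;;
    javascript) echo node ;;
    *) echo "unknown language directory for $1" >&2; return 1 ;;
  esac
}

# Hypothetical: run a script, failing early if its runtime is missing.
run_script() {
  local script="$1" interpreter
  shift
  interpreter=$(interpreter_for "$script") || return 1
  if ! command -v "$interpreter" > /dev/null; then
    echo "$interpreter is not installed" >&2
    return 1
  fi
  "$interpreter" "$script" "$@"
}
```

Example: `run_script scripts/python/analyze.py`.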

## Cross-Component Patterns

### Shared Resources

Components sharing common resources:

```
plugin/
├── commands/
│   ├── test.md         # Uses lib/test-utils.sh
│   └── deploy.md       # Uses lib/deploy-utils.sh
├── agents/
│   └── tester.md       # References lib/test-utils.sh
├── hooks/
│   └── scripts/
│       └── pre-test.sh # Sources lib/test-utils.sh
└── lib/
    ├── test-utils.sh
    └── deploy-utils.sh
```

**Usage in components**:
```bash
#!/bin/bash
# Load shared helpers relative to the plugin's install location
source "${CLAUDE_PLUGIN_ROOT}/lib/test-utils.sh"
run_tests  # Provided by lib/test-utils.sh
```
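
For the library side, here is one possible `lib/test-utils.sh`. The body of `run_tests` is hypothetical: it assumes tests are shell scripts in a `tests/` directory that exit non-zero on failure.

```bash
#!/bin/bash
# Hypothetical lib/test-utils.sh: defines functions only, so sourcing
# it has no side effects.

# Run every *.sh in a directory (assumed default: tests/).
run_tests() {
  local dir="${1:-tests}" file failed=0
  for file in "$dir"/*.sh; do
    [ -f "$file" ] || continue
    if bash "$file" > /dev/null; then
      echo "PASS $(basename "$file")"
    else
      echo "FAIL $(basename "$file")"
      failed=$((failed + 1))
    fi
  done
  # The function succeeds only if no test failed.
  [ "$failed" -eq 0 ]
}
```

Using `local` variables and avoiding `exit` keeps the library from disturbing the scripts that source it.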

**Benefits**:
- Code reuse
- Consistent behavior
- Easier maintenance

### Layered Architecture

Separate concerns into layers:

```
plugin/
├── commands/          # User interface layer
├── agents/            # Orchestration layer
├── skills/            # Knowledge layer
└── lib/
    ├── core/          # Core business logic
    ├── integrations/  # External services
    └── utils/         # Helper functions
```

**When to use**:
- Large plugins (100+ files)
- Multiple developers
- Clear separation of concerns
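
Layers stay separate only if dependencies point one way. A rough text-based check, assuming two rules of our own choosing (`lib/` never references the component directories, and `lib/utils/` never references its sibling layers); `layer_violations` is a hypothetical helper and may flag matches in comments.

```bash
#!/bin/bash
# Hypothetical helper: print files that reference a higher layer.
# The two rules below are assumptions, not Claude Code requirements.
layer_violations() {
  local root="$1"
  {
    # grep exits 1 on no match, which is the healthy case here.
    grep -rlE '/(commands|agents|skills)/' "$root/lib" || true
    grep -rlE 'lib/(core|integrations)/' "$root/lib/utils" || true
  } | sort -u
}
```

Example: `layer_violations .`.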

### Plugin Within Plugin

One manifest registering components from several self-contained modules:

```
plugin/
├── .claude-plugin/
│   └── plugin.json
├── core/              # Core functionality
│   ├── commands/
│   └── agents/
└── extensions/        # Optional extensions
    ├── extension-a/
    │   ├── commands/
    │   └── agents/
    └── extension-b/
        ├── commands/
        └── agents/
```

**Manifest**:
```json
{
  "commands": [
    "./core/commands",
    "./extensions/extension-a/commands",
    "./extensions/extension-b/commands"
  ]
}
```

**When to use**:
- Modular functionality
- Optional features
- Plugin families
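
Removing or renaming an extension can leave a stale path in the manifest. A sketch that reports such paths, assuming every string starting with `./` is a path relative to the plugin root; `missing_paths` is a hypothetical helper that uses text matching rather than a JSON parser.

```bash
#!/bin/bash
# Hypothetical helper: print manifest paths that do not exist on disk.
# Assumption: any "./..." string in plugin.json is a root-relative path.
missing_paths() {
  local root="$1" path
  grep -o '"\./[^"]*"' "$root/.claude-plugin/plugin.json" | tr -d '"' |
    while IFS= read -r path; do
      [ -e "$root/$path" ] || echo "$path"
    done
}
```

Example: `missing_paths .`.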

## Best Practices

### Naming

1. **Consistent naming**: Match file names to component purpose
2. **Descriptive names**: Indicate what the component does
3. **Avoid abbreviations**: Use full words for clarity
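
Consistency is the part of naming a script can check. A sketch assuming the kebab-case style used for component names in this guide (e.g. `code-reviewer.md`); `badly_named` is a hypothetical helper.

```bash
#!/bin/bash
# Hypothetical helper: print .md files whose names are not kebab-case.
# Assumption: lowercase words or digits joined by single hyphens.
badly_named() {
  local pattern='^[[:lower:][:digit:]]+(-[[:lower:][:digit:]]+)*$'
  local dir file name
  for dir in "$@"; do
    for file in "$dir"/*.md; do
      [ -f "$file" ] || continue
      name=$(basename "$file" .md)
      [[ "$name" =~ $pattern ]] || echo "$file"
    done
  done
}
```

Example: `badly_named commands agents`.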

### Organization

1. **Start simple**: Use a flat structure and reorganize when needed
2. **Group related items**: Keep related components together
3. **Separate concerns**: Don't mix unrelated functionality

### Scalability

1. **Plan for growth**: Choose a structure that scales
2. **Refactor early**: Reorganize before it becomes painful
3. **Document structure**: Explain the organization in the README

### Maintainability

1. **Consistent patterns**: Use the same structure throughout
2. **Minimize nesting**: Keep directory depth manageable
3. **Use conventions**: Follow community standards

### Performance

1. **Avoid deep nesting**: Deep directory trees can slow discovery
2. **Minimize custom paths**: Use the default directories when possible
3. **Keep configurations small**: Large configuration files can slow loading
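
To keep an eye on nesting, list files that sit deeper than a chosen limit. `deep_files` is a hypothetical helper, and the default limit of 4 is an arbitrary assumption rather than a Claude Code threshold.

```bash
#!/bin/bash
# Hypothetical helper: print files nested deeper than a limit.
# Depth counts path segments: ./commands/ci/build.md has depth 3.
deep_files() {
  local root="$1" max="${2:-4}"  # default of 4 is an arbitrary choice
  # The subshell keeps the cd from affecting the caller.
  (cd "$root" && find . -mindepth "$((max + 1))" -type f ! -path './.git/*' | sort)
}
```

Example: `deep_files . 4`.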
