# Plugin Manifest Reference

Complete reference for `plugin.json` configuration.

## File Location

**Required path**: `.claude-plugin/plugin.json`

The manifest MUST be in the `.claude-plugin/` directory at the plugin root. Claude Code will not recognize plugins without this file in the correct location.
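
As a minimal sketch of this lookup, assuming Node.js, the snippet builds the required path from a plugin root and fails if the file is absent. `readManifest` is a hypothetical helper for local tooling, not Claude Code's loader.

```javascript
const fs = require("node:fs");
const path = require("node:path");

// Hypothetical helper: read and parse the manifest from its required location.
function readManifest(pluginRoot) {
  const manifestPath = path.join(pluginRoot, ".claude-plugin", "plugin.json");
  if (!fs.existsSync(manifestPath)) {
    // A plugin.json placed directly in pluginRoot is not found here.
    throw new Error(`No manifest found at ${manifestPath}`);
  }
  return JSON.parse(fs.readFileSync(manifestPath, "utf8"));
}
```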

## Complete Field Reference

### Core Fields

#### name (required)

**Type**: String
**Format**: kebab-case
**Example**: `"test-automation-suite"`

The unique identifier for the plugin. Used for:
- Plugin identification in Claude Code
- Conflict detection with other plugins
- Command namespacing (optional)

**Requirements**:
- Must be unique across all installed plugins
- Use only lowercase letters, numbers, and hyphens
- No spaces, underscores, consecutive hyphens, or other special characters
- Start with a letter
- End with a letter or number

**Validation**:
```javascript
/^[a-z][a-z0-9]*(-[a-z0-9]+)*$/
```

**Examples**:
- ✅ Good: `api-tester`, `code-review`, `git-workflow-automation`
- ❌ Bad: `API Tester`, `code_review`, `-git-workflow`, `test-`
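
The pattern can be checked against these examples with a short sketch; `isValidPluginName` is a hypothetical helper name. It covers format only, since uniqueness depends on which other plugins are installed.

```javascript
// Same pattern as the validation regex for the name field.
const NAME_PATTERN = /^[a-z][a-z0-9]*(-[a-z0-9]+)*$/;

// Hypothetical helper: true only for strings in the required kebab-case form.
function isValidPluginName(name) {
  return typeof name === "string" && NAME_PATTERN.test(name);
}

console.log(isValidPluginName("api-tester"));  // true
console.log(isValidPluginName("code_review")); // false (underscore)
console.log(isValidPluginName("test-"));       // false (trailing hyphen)
console.log(isValidPluginName("api--tester")); // false (each hyphen must be followed by a letter or digit)
```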

#### version

**Type**: String
**Format**: Semantic versioning (MAJOR.MINOR.PATCH)
**Example**: `"2.1.0"`
**Default**: `"0.1.0"` if not specified

Semantic versioning guidelines:
- **MAJOR**: Incompatible API changes, breaking changes
- **MINOR**: New functionality, backward-compatible
- **PATCH**: Bug fixes, backward-compatible

**Pre-release versions**:
- `"1.0.0-alpha.1"` - Alpha release
- `"1.0.0-beta.2"` - Beta release
- `"1.0.0-rc.1"` - Release candidate

**Examples**:
- `"0.1.0"` - Initial development
- `"1.0.0"` - First stable release
- `"1.2.3"` - Patch update to 1.2
- `"2.0.0"` - Major version with breaking changes
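
A minimal sketch of splitting a version into its parts, assuming a simplified pattern that accepts pre-release tags but not build metadata (`+...`). `parseVersion` is a hypothetical helper; it falls back to the `"0.1.0"` default when no version is given.

```javascript
// Simplified SemVer pattern (assumption): MAJOR.MINOR.PATCH plus an optional pre-release tag.
const VERSION_PATTERN =
  /^(0|[1-9]\d*)\.(0|[1-9]\d*)\.(0|[1-9]\d*)(?:-([0-9A-Za-z-]+(?:\.[0-9A-Za-z-]+)*))?$/;

// Hypothetical helper: returns the version parts, or null if the string does not match.
function parseVersion(version = "0.1.0") {
  const match = VERSION_PATTERN.exec(version);
  if (!match) return null;
  return {
    major: Number(match[1]),
    minor: Number(match[2]),
    patch: Number(match[3]),
    prerelease: match[4] ?? null,
  };
}

console.log(parseVersion("1.0.0-rc.1").prerelease); // rc.1
console.log(parseVersion("1.0"));                   // null (PATCH is missing)
```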

#### description

**Type**: String
**Length**: 50-200 characters recommended
**Example**: `"Automates code review workflows with style checks and automated feedback"`

Brief explanation of plugin purpose and functionality.

**Best practices**:
- Focus on what the plugin does, not how
- Use active voice
- Mention key features or benefits
- Keep under 200 characters for marketplace display

**Examples**:
- ✅ "Generates comprehensive test suites from code analysis and coverage reports"
- ✅ "Integrates with Jira for automatic issue tracking and sprint management"
- ❌ "A plugin that helps you do testing stuff"
- ❌ "This is a very long description that goes on and on about every single feature..."
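
The recommended length is easy to check automatically. This sketch uses a hypothetical `checkDescriptionLength` helper and treats the 50-200 range as a warning rather than a hard rule.

```javascript
// Hypothetical helper: returns a warning string, or null when the length is in range.
function checkDescriptionLength(description, min = 50, max = 200) {
  // Spreading counts Unicode code points instead of UTF-16 code units.
  const length = [...description].length;
  if (length < min) return `too short: ${length} characters (aim for ${min}-${max})`;
  if (length > max) return `too long: ${length} characters (aim for ${min}-${max})`;
  return null;
}

console.log(checkDescriptionLength("A plugin that helps you do testing stuff"));
```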

### Metadata Fields

#### author

**Type**: Object or String
**Fields** (object form): `name` (required), `email` (optional), `url` (optional)

```json
{
  "author": {
    "name": "Jane Developer",
    "email": "jane@example.com",
    "url": "https://janedeveloper.com"
  }
}
```

**Alternative format** (string only):
```json
{
  "author": "Jane Developer <jane@example.com> (https://janedeveloper.com)"
}
```
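
The string form carries the same three fields as the object form. A sketch of converting one to the other, assuming the `Name <email> (url)` layout with optional email and URL; `normalizeAuthor` is a hypothetical helper, not part of Claude Code.

```javascript
// Hypothetical helper: convert "Name <email> (url)" into { name, email, url }.
function normalizeAuthor(author) {
  if (typeof author !== "string") return author; // Already in object form.

  // Assumption: the name contains no "<" or "(" characters.
  const match = /^([^<(]+?)\s*(?:<([^>]+)>)?\s*(?:\(([^)]+)\))?$/.exec(author.trim());
  if (!match) throw new Error(`Unrecognized author string: ${author}`);

  const [, name, email, url] = match;
  const result = { name };
  if (email) result.email = email; // Omit optional fields that are absent.
  if (url) result.url = url;
  return result;
}

console.log(normalizeAuthor("Jane Developer <jane@example.com> (https://janedeveloper.com)"));
```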

**Use cases**:
- Credit and attribution
- Contact for support or questions
- Marketplace display
- Community recognition

#### homepage

**Type**: String (URL)
**Example**: `"https://docs.example.com/plugins/my-plugin"`

Link to plugin documentation or landing page.

**Should point to**:
- Plugin documentation site
- Project homepage
- Detailed usage guide
- Installation instructions

**Not for**:
- Source code (use `repository` field)
- Issue tracker (include in documentation)
- Personal websites (use `author.url`)

#### repository

**Type**: String (URL) or Object
**Example**: `"https://github.com/user/plugin-name"`

Source code repository location.

**String format**:
```json
{
  "repository": "https://github.com/user/plugin-name"
}
```

**Object format** (detailed):
```json
{
  "repository": {
    "type": "git",
    "url": "https://github.com/user/plugin-name.git",
    "directory": "packages/plugin-name"
  }
}
```
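
Tooling that reads this field has to accept both formats. A minimal sketch with a hypothetical `normalizeRepository` helper, assuming a bare URL string refers to a Git repository:

```javascript
// Hypothetical helper: always return the object format.
function normalizeRepository(repository) {
  if (typeof repository === "string") {
    // Assumption: string URLs point to Git repositories.
    return { type: "git", url: repository };
  }
  return repository; // Object format keeps type, url, and directory as written.
}

console.log(normalizeRepository("https://github.com/user/plugin-name").url);
```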

**Use cases**:
- Source code access
- Issue reporting
- Community contributions
- Transparency and trust

#### license

**Type**: String
**Format**: SPDX identifier or license expression
**Example**: `"MIT"`

Software license identifier.

**Common licenses**:
- `"MIT"` - Permissive, popular choice
- `"Apache-2.0"` - Permissive with patent grant
- `"GPL-3.0"` - Copyleft
- `"BSD-3-Clause"` - Permissive
- `"ISC"` - Permissive, similar to MIT
- `"UNLICENSED"` - Proprietary, not open source

**Full list**: https://spdx.org/licenses/

**Multiple licenses**:
```json
{
  "license": "(MIT OR Apache-2.0)"
}
```

#### keywords

**Type**: Array of strings
**Example**: `["testing", "automation", "ci-cd", "quality-assurance"]`

Tags for plugin discovery and categorization.

**Best practices**:
- Use 5-10 keywords
- Include functionality categories
- Add technology names
- Use common search terms
- Avoid repeating the plugin name

**Categories to consider**:
- Functionality: `testing`, `debugging`, `documentation`, `deployment`
- Technologies: `typescript`, `python`, `docker`, `aws`
- Workflows: `ci-cd`, `code-review`, `git-workflow`
- Domains: `web-development`, `data-science`, `devops`
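
Two of the keyword practices (count and name repetition) can be linted mechanically. A sketch using a hypothetical `lintKeywords` helper, assuming "repeating the name" means an exact match:

```javascript
// Hypothetical helper: returns a list of warnings about the keywords field.
function lintKeywords(manifest) {
  const keywords = manifest.keywords ?? [];
  const warnings = [];
  if (keywords.length < 5 || keywords.length > 10) {
    warnings.push(`expected 5-10 keywords, found ${keywords.length}`);
  }
  // Assumption: only an exact match with the plugin name counts as repetition.
  if (keywords.includes(manifest.name)) {
    warnings.push(`keyword "${manifest.name}" repeats the plugin name`);
  }
  return warnings;
}

console.log(lintKeywords({ name: "api-tester", keywords: ["api-tester", "testing"] }));
```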

### Component Path Fields

#### commands

**Type**: String or Array of strings
**Default**: `["./commands"]`
**Example**: `"./cli-commands"`

Additional directories or files containing command definitions.

**Single path**:
```json
{
  "commands": "./custom-commands"
}
```

**Multiple paths**:
```json
{
  "commands": [
    "./commands",
    "./admin-commands",
    "./experimental-commands"
  ]
}
```

**Behavior**: Custom paths supplement the default `commands/` directory rather than replacing it, so listing `./commands` explicitly is optional.
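
A minimal sketch of that behavior, with a hypothetical `componentPaths` helper that also applies to the `agents` field.

```javascript
// Hypothetical helper: build the list of locations to scan for one component type.
function componentPaths(field, defaultPath) {
  // Accept a missing field, a single string, or an array of strings.
  const custom = field === undefined ? [] : [].concat(field);
  // The default comes first.
  return [defaultPath, ...custom];
}

console.log(componentPaths("./custom-commands", "./commands"));
// [ './commands', './custom-commands' ]
```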

**Use cases**:
- Organizing commands by category
- Separating stable from experimental commands
- Loading commands from shared directories inside the plugin root (paths cannot use `../`)

#### agents

**Type**: String or Array of strings
**Default**: `["./agents"]`
**Example**: `"./specialized-agents"`

Additional directories or files containing agent definitions.

**Format**: Same as `commands` field

**Use cases**:
- Grouping agents by specialization
- Separating general-purpose from task-specific agents
- Loading agents from plugin dependencies

#### hooks

**Type**: String (path to JSON file) or Object (inline configuration)
**Default**: `"./hooks/hooks.json"`

Hook configuration location or inline definition.

**File path**:
```json
{
  "hooks": "./config/hooks.json"
}
```

**Inline configuration**:
```json
{
  "hooks": {
    "PreToolUse": [
      {
        "matcher": "Write",
        "hooks": [
          {
            "type": "command",
            "command": "bash ${CLAUDE_PLUGIN_ROOT}/scripts/validate.sh",
            "timeout": 30
          }
        ]
      }
    ]
  }
}
```

**Use cases**:
- Simple plugins: Inline configuration (< 50 lines)
- Complex plugins: External JSON file
- Multiple hook sets: Separate files for different contexts
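
Both `hooks` and `mcpServers` accept either a path or an inline object. A sketch of telling the two apart, assuming Node.js; `resolveConfigField` is a hypothetical helper that interprets only the manifest value and does not check the configuration schema or load the default file.

```javascript
const fs = require("node:fs");
const path = require("node:path");

// Hypothetical helper: return the configuration a manifest field refers to.
function resolveConfigField(pluginRoot, value) {
  if (value === undefined) return null; // Field omitted from the manifest.
  if (typeof value === "string") {
    // A path is resolved against the plugin root and parsed as JSON.
    return JSON.parse(fs.readFileSync(path.join(pluginRoot, value), "utf8"));
  }
  return value; // Inline configuration is used as written.
}
```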

#### mcpServers

**Type**: String (path to JSON file) or Object (inline configuration)
**Default**: `"./.mcp.json"`

MCP server configuration location or inline definition.

**File path**:
```json
{
  "mcpServers": "./.mcp.json"
}
```

**Inline configuration**:
```json
{
  "mcpServers": {
    "github": {
      "command": "node",
      "args": ["${CLAUDE_PLUGIN_ROOT}/servers/github-mcp.js"],
      "env": {
        "GITHUB_TOKEN": "${GITHUB_TOKEN}"
      }
    }
  }
}
```
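
The `${...}` placeholders keep machine-specific paths and secrets out of the manifest. Claude Code substitutes `${CLAUDE_PLUGIN_ROOT}` in a server's `command`, `args`, and `env`, and in `.mcp.json` it expands environment variables written as `${VAR}` or `${VAR:-default}`. The sketch illustrates this kind of substitution; `expandVars` and the sample values belong to this example only.

```javascript
// Hypothetical helper: replace ${NAME} and ${NAME:-default} placeholders in a server's command, args, and env values.
function expandVars(value, vars) {
  if (typeof value === "string") {
    // ${NAME:-default} uses the default when NAME is unset.
    return value.replace(
      /\$\{([A-Z0-9_]+)(?::-([^}]*))?\}/g,
      (match, name, fallback) => vars[name] ?? fallback ?? match
    );
  }
  if (Array.isArray(value)) return value.map((item) => expandVars(item, vars));
  if (value !== null && typeof value === "object") {
    return Object.fromEntries(
      Object.entries(value).map(([key, item]) => [key, expandVars(item, vars)])
    );
  }
  return value; // Numbers, booleans, and null pass through unchanged.
}

const server = { command: "node", args: ["${CLAUDE_PLUGIN_ROOT}/servers/github-mcp.js"] };
// "/plugins/demo" is a hypothetical install location.
const expanded = expandVars(server, { CLAUDE_PLUGIN_ROOT: "/plugins/demo" });
console.log(expanded.args[0]); // /plugins/demo/servers/github-mcp.js
```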

**Use cases**:
- Simple plugins: Single inline server (< 20 lines)
- Complex plugins: External `.mcp.json` file
- Multiple servers: Always use external file

## Path Resolution

### Relative Path Rules

All paths in component fields must follow these rules:

1. **Must be relative**: No absolute paths
2. **Must start with `./`**: Indicates relative to plugin root
3. **Cannot use `../`**: No parent directory navigation
4. **Forward slashes only**: Even on Windows

**Examples**:
- ✅ `"./commands"`
- ✅ `"./src/commands"`
- ✅ `"./configs/hooks.json"`
- ❌ `"/Users/name/plugin/commands"`
- ❌ `"commands"` (missing `./`)
- ❌ `"../shared/commands"`
- ❌ `".\\commands"` (backslash)
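
The four rules translate directly into checks. A minimal sketch with a hypothetical `pathErrors` helper; treating a drive letter such as `C:` as absolute is an assumption added for Windows paths.

```javascript
// Hypothetical helper: list every path rule that a component path violates.
function pathErrors(componentPath) {
  const errors = [];
  // Rule 1 (drive-letter check is an assumption).
  if (componentPath.startsWith("/") || /^[A-Za-z]:/.test(componentPath)) {
    errors.push("must be relative");
  }
  if (!componentPath.startsWith("./")) errors.push("must start with ./"); // Rule 2
  // Rule 3: check each segment so "./a/../../b" is also caught.
  if (componentPath.split("/").includes("..")) errors.push("cannot use ../");
  if (componentPath.includes("\\")) errors.push("forward slashes only"); // Rule 4
  return errors;
}

console.log(pathErrors("./src/commands")); // []
console.log(pathErrors("commands"));       // [ 'must start with ./' ]
```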

### Resolution Order

When Claude Code loads components:

1. **Default directories**: Scans standard locations first
   - `./commands/`
   - `./agents/`
   - `./skills/`
   - `./hooks/hooks.json`
   - `./.mcp.json`

2. **Custom paths**: Scans paths specified in manifest
   - Paths from `commands` field
   - Paths from `agents` field
   - Files from `hooks` and `mcpServers` fields

3. **Merge behavior**: Components from all locations load
   - Components from custom paths do not overwrite those from default locations
   - Every discovered component is registered
   - Two components with the same name cause an error
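
The merge step can be sketched as follows, assuming discovery has already produced a list of component names per location, with defaults listed first. `mergeComponents`, its input shape, and the sample names are hypothetical.

```javascript
// Hypothetical helper: register components in scan order and reject name conflicts.
function mergeComponents(sources) {
  const registry = new Map(); // component name -> location it was found in
  for (const { location, names } of sources) {
    for (const name of names) {
      if (registry.has(name)) {
        // A duplicate name is an error; the earlier entry is never overwritten.
        throw new Error(`"${name}" is defined in both ${registry.get(name)} and ${location}`);
      }
      registry.set(name, location);
    }
  }
  return registry;
}

// Hypothetical command names: default directory first, then a custom path.
const registry = mergeComponents([
  { location: "./commands", names: ["review", "lint"] },
  { location: "./admin-commands", names: ["reset"] },
]);
console.log([...registry.keys()]); // [ 'review', 'lint', 'reset' ]
```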

## Validation

### Manifest Validation

Claude Code validates the manifest on plugin load:

**Syntax validation**:
- Valid JSON (no comments, trailing commas, or other syntax errors)
- Correct field types

**Field validation**:
- `name` field present and valid format
- `version` follows semantic versioning (if present)
- Paths are relative with `./` prefix
- URLs are valid (if present)

**Component validation**:
- Referenced paths exist
- Hook and MCP configurations are valid
- No circular dependencies
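
A local pre-check can catch many syntax and field problems before loading the plugin. This sketch is an approximation under stated assumptions: `validateManifest` is hypothetical, the version pattern is simplified, only `homepage` is checked as a URL, and component validation is left out.

```javascript
const NAME = /^[a-z][a-z0-9]*(-[a-z0-9]+)*$/;
const VERSION = /^\d+\.\d+\.\d+(-[0-9A-Za-z.-]+)?$/; // Simplified SemVer (assumption).

// The URL constructor throws on strings that are not absolute URLs.
function isUrl(value) {
  try {
    new URL(value);
    return true;
  } catch {
    return false;
  }
}

// Hypothetical helper: returns a list of problems; an empty list means none were found.
function validateManifest(text) {
  let manifest;
  try {
    manifest = JSON.parse(text); // Syntax validation.
  } catch (err) {
    return [`invalid JSON: ${err.message}`];
  }
  if (manifest === null || typeof manifest !== "object" || Array.isArray(manifest)) {
    return ["manifest must be a JSON object"];
  }

  const errors = [];
  if (typeof manifest.name !== "string" || !NAME.test(manifest.name)) {
    errors.push("name is missing or not kebab-case");
  }
  if ("version" in manifest && !(typeof manifest.version === "string" && VERSION.test(manifest.version))) {
    errors.push("version must be MAJOR.MINOR.PATCH");
  }
  for (const field of ["commands", "agents", "hooks", "mcpServers"]) {
    // Inline objects are skipped; only string paths need the ./ prefix.
    for (const entry of [].concat(manifest[field] ?? [])) {
      if (typeof entry === "string" && !entry.startsWith("./")) {
        errors.push(`${field}: "${entry}" must start with ./`);
      }
    }
  }
  if ("homepage" in manifest && !isUrl(manifest.homepage)) {
    errors.push("homepage is not a valid URL");
  }
  return errors;
}

console.log(validateManifest('{"name": "hello-world"}')); // []
```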

### Common Validation Errors

**Invalid name format** (❌ contains uppercase letters and a space):
```json
{
  "name": "My Plugin"
}
```
✅ Fix: Use kebab-case
```json
{
  "name": "my-plugin"
}
```

**Absolute path** (❌ not relative to the plugin root):
```json
{
  "commands": "/Users/name/commands"
}
```
✅ Fix: Use a relative path
```json
{
  "commands": "./commands"
}
```

**Missing `./` prefix** (❌ relative, but does not start with `./`):
```json
{
  "hooks": "hooks/hooks.json"
}
```
✅ Fix: Add the `./` prefix
```json
{
  "hooks": "./hooks/hooks.json"
}
```

**Invalid version** (❌ not semantic versioning; the PATCH number is missing):
```json
{
  "version": "1.0"
}
```
✅ Fix: Use MAJOR.MINOR.PATCH
```json
{
  "version": "1.0.0"
}
```

## Minimal vs. Complete Examples

### Minimal Plugin

Bare minimum for a working plugin:

```json
{
  "name": "hello-world"
}
```

Relies entirely on default directory discovery.
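
To see what the minimal manifest amounts to, this sketch fills in the defaults listed in the field reference. The `DEFAULTS` and `effective` names are hypothetical, and the spread is only accurate for omitted fields, because custom paths supplement the defaults instead of replacing them.

```javascript
// Default values as listed in the field reference (constant name is hypothetical).
const DEFAULTS = {
  version: "0.1.0",
  commands: ["./commands"],
  agents: ["./agents"],
  hooks: "./hooks/hooks.json",
  mcpServers: "./.mcp.json",
};

const minimal = { name: "hello-world" };

// Fields present in the manifest win; every omitted field takes its default.
const effective = { ...DEFAULTS, ...minimal };
console.log(effective.version); // 0.1.0
```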

### Recommended Plugin

Good metadata for distribution:

```json
{
  "name": "code-review-assistant",
  "version": "1.0.0",
  "description": "Automates code review with style checks and suggestions",
  "author": {
    "name": "Jane Developer",
    "email": "jane@example.com"
  },
  "homepage": "https://docs.example.com/code-review",
  "repository": "https://github.com/janedev/code-review-assistant",
  "license": "MIT",
  "keywords": ["code-review", "automation", "quality", "ci-cd"]
}
```

### Complete Plugin

Full configuration with all features:

```json
{
  "name": "enterprise-devops",
  "version": "2.3.1",
  "description": "Comprehensive DevOps automation for enterprise CI/CD pipelines",
  "author": {
    "name": "DevOps Team",
    "email": "devops@company.com",
    "url": "https://company.com/devops"
  },
  "homepage": "https://docs.company.com/plugins/devops",
  "repository": {
    "type": "git",
    "url": "https://github.com/company/devops-plugin.git"
  },
  "license": "Apache-2.0",
  "keywords": [
    "devops",
    "ci-cd",
    "automation",
    "kubernetes",
    "docker",
    "deployment"
  ],
  "commands": [
    "./commands",
    "./admin-commands"
  ],
  "agents": "./specialized-agents",
  "hooks": "./config/hooks.json",
  "mcpServers": "./.mcp.json"
}
```

## Best Practices

### Metadata

1. **Always include version**: Track changes and updates
2. **Write clear descriptions**: Help users understand plugin purpose
3. **Provide contact information**: Enable user support
4. **Link to documentation**: Reduce support burden
5. **Choose appropriate license**: Match project goals

### Paths

1. **Use defaults when possible**: Minimize configuration
2. **Organize logically**: Group related components
3. **Document custom paths**: Explain why the plugin uses a non-standard layout
4. **Test path resolution**: Verify on multiple systems

### Maintenance

1. **Bump version on changes**: Follow semantic versioning
2. **Update keywords**: Reflect new functionality
3. **Keep description current**: Match actual capabilities
4. **Maintain changelog**: Track version history
5. **Update repository links**: Keep URLs current
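
When bumping a version, the numbers to the right of the one you increment reset to zero. A minimal sketch with a hypothetical `bumpVersion` helper, assuming a plain MAJOR.MINOR.PATCH input with no pre-release tag:

```javascript
// Hypothetical helper: level is "major", "minor", or "patch".
function bumpVersion(version, level) {
  // Assumption: no pre-release tag or build metadata.
  const match = /^(\d+)\.(\d+)\.(\d+)$/.exec(version);
  if (!match) throw new Error(`Unsupported version: ${version}`);
  const [major, minor, patch] = match.slice(1).map(Number);

  switch (level) {
    case "major": return `${major + 1}.0.0`;               // Breaking change.
    case "minor": return `${major}.${minor + 1}.0`;        // New, compatible functionality.
    case "patch": return `${major}.${minor}.${patch + 1}`; // Compatible bug fix.
    default: throw new Error(`Unknown level: ${level}`);
  }
}

console.log(bumpVersion("2.3.1", "minor")); // 2.4.0
```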

### Distribution

1. **Complete metadata before publishing**: All fields filled
2. **Test on clean install**: Verify plugin works without dev environment
3. **Validate manifest**: Use validation tools
4. **Include README**: Document installation and usage
5. **Specify license file**: Include LICENSE file in plugin root
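
The metadata, README, and license items can be scripted as a pre-publish check. A sketch assuming Node.js; `prePublishCheck` is hypothetical, and the `README.md` file name and the choice of required fields (taken from the recommended plugin example) are assumptions.

```javascript
const fs = require("node:fs");
const path = require("node:path");

// Assumption: the fields used in the recommended plugin example.
const METADATA_FIELDS = [
  "name", "version", "description", "author",
  "homepage", "repository", "license", "keywords",
];
const REQUIRED_FILES = ["README.md", "LICENSE"]; // README.md is an assumed file name.

// Hypothetical helper: list the metadata fields and files that are still missing.
function prePublishCheck(pluginRoot) {
  const manifestPath = path.join(pluginRoot, ".claude-plugin", "plugin.json");
  const manifest = JSON.parse(fs.readFileSync(manifestPath, "utf8"));
  const missingFields = METADATA_FIELDS.filter((field) => !(field in manifest));
  const missingFiles = REQUIRED_FILES.filter(
    (file) => !fs.existsSync(path.join(pluginRoot, file))
  );
  return { missingFields, missingFiles };
}
```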
