---
name: skill-development
description: This skill should be used when the user wants to "create a skill", "add a skill to plugin", "write a new skill", "improve skill description", "organize skill content", or needs guidance on skill structure, progressive disclosure, or skill development best practices for Claude Code plugins.
version: 0.1.0
---

# Skill Development for Claude Code Plugins

This skill provides guidance for creating effective skills for Claude Code plugins.

## About Skills

Skills are modular, self-contained packages that extend Claude's capabilities by providing
specialized knowledge, workflows, and tools. Think of them as "onboarding guides" for specific
domains or tasks: they turn Claude from a general-purpose agent into a specialized agent
equipped with procedural knowledge that no model can fully possess.

### What Skills Provide

1. Specialized workflows - Multi-step procedures for specific domains
2. Tool integrations - Instructions for working with specific file formats or APIs
3. Domain expertise - Company-specific knowledge, schemas, business logic
4. Bundled resources - Scripts, references, and assets for complex and repetitive tasks

### Anatomy of a Skill

Every skill consists of a required SKILL.md file and optional bundled resources:

```
skill-name/
├── SKILL.md (required)
│   ├── YAML frontmatter metadata (required)
│   │   ├── name: (required)
│   │   └── description: (required)
│   └── Markdown instructions (required)
└── Bundled Resources (optional)
    ├── scripts/          - Executable code (Python/Bash/etc.)
    ├── references/       - Documentation intended to be loaded into context as needed
    └── assets/           - Files used in output (templates, icons, fonts, etc.)
```

#### SKILL.md (required)

**Metadata Quality:** The `name` and `description` in the YAML frontmatter determine when Claude will use the skill. Be specific about what the skill does and when to use it. Write in the third person (e.g., "This skill should be used when..." instead of "Use this skill when...").

#### Bundled Resources (optional)

##### Scripts (`scripts/`)

Executable code (Python/Bash/etc.) for tasks that require deterministic reliability or are repeatedly rewritten.

- **When to include**: When the same code is being rewritten repeatedly or deterministic reliability is needed
- **Example**: `scripts/rotate_pdf.py` for PDF rotation tasks
- **Benefits**: Token efficient, deterministic, may be executed without loading into context
- **Note**: Scripts may still need to be read by Claude for patching or environment-specific adjustments

##### References (`references/`)

Documentation and reference material intended to be loaded as needed into context to inform Claude's process and thinking.

- **When to include**: For documentation that Claude should reference while working
- **Examples**: `references/finance.md` for financial schemas, `references/mnda.md` for a company NDA template, `references/policies.md` for company policies, `references/api_docs.md` for API specifications
- **Use cases**: Database schemas, API documentation, domain knowledge, company policies, detailed workflow guides
- **Benefits**: Keeps SKILL.md lean, loaded only when Claude determines it's needed
- **Best practice**: If files are large (>10k words), include grep search patterns in SKILL.md
- **Avoid duplication**: Information should live in either SKILL.md or reference files, not both. Keep only essential procedural instructions and workflow guidance in SKILL.md; move detailed reference material, schemas, and examples to reference files unless they are truly core to the skill. This keeps SKILL.md lean and the information discoverable without filling the context window.
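
The large-file guideline can be applied mechanically. The following is a minimal sketch, assuming reference files are Markdown with `## ` headings; the `large_references` helper and the sample `schema.md` contents are hypothetical. It flags files over a word limit and shows the kind of grep pattern worth recording in SKILL.md.

```bash
# Hypothetical helper: print reference files whose word count exceeds a limit
large_references() {
  limit=${2:-10000}  # default mirrors the ">10k words" guideline
  for f in "$1"/references/*.md; do
    [ -f "$f" ] || continue
    words=$(wc -w < "$f" | tr -d ' ')
    if [ "$words" -gt "$limit" ]; then
      echo "$f $words"
    fi
  done
}

# Hypothetical sample skill with one small reference file
skill=$(mktemp -d)
mkdir "$skill/references"
printf '%s\n' '## Users' 'id email created_at' '## Orders' 'id user_id total' \
  > "$skill/references/schema.md"

# Use a low limit so the small sample file is reported
large_references "$skill" 5

# A search pattern SKILL.md could list: print one heading plus the line after it
grep -A 1 '^## Orders' "$skill/references/schema.md"
```

A listed pattern lets Claude read one section of a large file instead of loading all of it.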

##### Assets (`assets/`)

Files not intended to be loaded into context, but rather used within the output Claude produces.

- **When to include**: When the skill needs files that will be used in the final output
- **Examples**: `assets/logo.png` for brand assets, `assets/slides.pptx` for PowerPoint templates, `assets/frontend-template/` for HTML/React boilerplate, `assets/font.ttf` for typography
- **Use cases**: Templates, images, icons, boilerplate code, fonts, sample documents that get copied or modified
- **Benefits**: Separates output resources from documentation, enables Claude to use files without loading them into context

### Progressive Disclosure Design Principle

Skills use a three-level loading system to manage context efficiently:

1. **Metadata (name + description)** - Always in context (~100 words)
2. **SKILL.md body** - When skill triggers (<5k words)
3. **Bundled resources** - As needed by Claude (unlimited\*)

\*Unlimited because scripts can be executed without being read into the context window.
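
To see how a skill's content splits across the three levels, count each one separately. This is a rough sketch, assuming `name` and `description` each fit on a single frontmatter line; `skill_levels` and the sample skill are hypothetical.

```bash
# Hypothetical helper: report metadata words, body words, and bundled file count
skill_levels() {
  # Assumption: the first two "---" lines delimit the frontmatter
  awk '
    /^---$/ && delims < 2 { delims++; next }
    delims == 1 && /^(name|description):/ { meta += NF - 1 }  # skip the key itself
    delims == 2 { body += NF }
    END { printf "metadata=%d body=%d", meta, body }
  ' "$1/SKILL.md"
  # Every file other than SKILL.md counts as a bundled resource
  files=$(find "$1" -type f ! -name SKILL.md | wc -l | tr -d ' ')
  echo " resources=$files"
}

# Hypothetical sample skill
skill=$(mktemp -d)
mkdir "$skill/scripts"
touch "$skill/scripts/rotate_pdf.py"
printf '%s\n' '---' 'name: demo' 'description: Rotates PDF files.' '---' 'Run the script.' \
  > "$skill/SKILL.md"

skill_levels "$skill"  # metadata=4 body=3 resources=1
```

Compare the first two numbers against the ~100-word and <5k-word budgets.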

## Skill Creation Process

To create a skill, follow these steps in order, skipping a step only when there is a clear reason it does not apply.

### Step 1: Understanding the Skill with Concrete Examples

Skip this step only when the skill's usage patterns are already clearly understood. It remains valuable even when working with an existing skill.

To create an effective skill, first gather concrete examples of how it will be used. These can come directly from the user or be generated and then validated with user feedback.

For example, when building an image-editor skill, relevant questions include:

- "What functionality should the image-editor skill support? Editing, rotating, anything else?"
- "Can you give some examples of how this skill would be used?"
- "I can imagine users asking for things like 'Remove the red-eye from this image' or 'Rotate this image'. Are there other ways you imagine this skill being used?"
- "What would a user say that should trigger this skill?"

To avoid overwhelming users, ask only a few questions per message. Start with the most important ones and follow up as needed.

Conclude this step when there is a clear sense of the functionality the skill should support.

### Step 2: Planning the Reusable Skill Contents

To turn concrete examples into an effective skill, analyze each example by:

1. Considering how to carry out the example from scratch
2. Identifying what scripts, references, and assets would be helpful when executing these workflows repeatedly

Example: When building a `pdf-editor` skill to handle queries like "Help me rotate this PDF," the analysis shows:

1. Rotating a PDF requires rewriting the same code each time
2. A `scripts/rotate_pdf.py` script would be helpful to store in the skill

Example: When designing a `frontend-webapp-builder` skill for queries like "Build me a todo app" or "Build me a dashboard to track my steps," the analysis shows:

1. Writing a frontend webapp requires the same boilerplate HTML/React each time
2. An `assets/hello-world/` template containing the boilerplate HTML/React project files would be helpful to store in the skill

Example: When building a `big-query` skill to handle queries like "How many users have logged in today?" the analysis shows:

1. Querying BigQuery requires rediscovering the table schemas and relationships each time
2. A `references/schema.md` file documenting the table schemas would be helpful to store in the skill

**For Claude Code plugins:** When building a hooks skill, the analysis shows:

1. Developers repeatedly need to validate hooks.json and test hook scripts
2. `scripts/validate-hook-schema.sh` and `scripts/test-hook.sh` utilities would be helpful
3. A `references/patterns.md` file would hold detailed hook patterns without bloating SKILL.md

To establish the skill's contents, analyze each concrete example to create a list of the reusable resources to include: scripts, references, and assets.

### Step 3: Create Skill Structure

For Claude Code plugins, create the skill directory structure:

```bash
mkdir -p plugin-name/skills/skill-name/{references,examples,scripts}
touch plugin-name/skills/skill-name/SKILL.md
```

**Note:** The generic skill-creator scaffolds skills with `init_skill.py`. Plugin skills are instead created by hand, directly in the plugin's `skills/` directory, with a simpler structure.

### Step 4: Edit the Skill

When editing a new or existing skill, remember that it is written for another instance of Claude to use. Focus on information that is beneficial and non-obvious to Claude. Consider what procedural knowledge, domain-specific details, or reusable assets would help another Claude instance execute these tasks more effectively.

#### Start with Reusable Skill Contents

Begin implementation with the reusable resources identified above: `scripts/`, `references/`, and `assets/` files. This step may require user input. For example, when implementing a `brand-guidelines` skill, the user may need to provide brand assets or templates to store in `assets/`, or documentation to store in `references/`.

Keep only the directories the skill actually needs (references/, examples/, scripts/), and delete any unneeded example files and directories.
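
One way to clean up unused directories is sketched here; `prune_unused_dirs` and the sample files are hypothetical. It relies on `rmdir` refusing to remove non-empty directories, so directories with content are left alone.

```bash
# Hypothetical helper: remove resource directories that are still empty
prune_unused_dirs() {
  for d in references examples scripts assets; do
    # rmdir fails on missing or non-empty directories; ignore those failures
    rmdir "$1/$d" 2>/dev/null || true
  done
}

# Hypothetical sample skill where only references/ has content
skill=$(mktemp -d)/skill-name
mkdir -p "$skill/references" "$skill/examples" "$skill/scripts"
touch "$skill/SKILL.md"
echo "# Patterns" > "$skill/references/patterns.md"

prune_unused_dirs "$skill"
ls "$skill"
```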

#### Update SKILL.md

**Writing Style:** Write the entire skill using **imperative/infinitive form** (verb-first instructions), not second person. Use objective, instructional language (e.g., "To accomplish X, do Y" rather than "You should do X" or "If you need to do X"). This maintains consistency and clarity for AI consumption.

**Description (Frontmatter):** Use third-person format with specific trigger phrases:

```yaml
---
name: Skill Name
description: This skill should be used when the user asks to "specific phrase 1", "specific phrase 2", "specific phrase 3". Include exact phrases users would say that should trigger this skill. Be concrete and specific.
version: 0.1.0
---
```

**Good description examples:**
```yaml
description: This skill should be used when the user asks to "create a hook", "add a PreToolUse hook", "validate tool use", "implement prompt-based hooks", or mentions hook events (PreToolUse, PostToolUse, Stop).
```

**Bad description examples:**
```yaml
description: Use this skill when working with hooks.  # Wrong person, vague
description: Load when user needs hook help.  # Not third person
description: Provides hook guidance.  # No trigger phrases
```
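
The two rules that separate the good examples from the bad ones can be approximated with a quick check. This is a minimal sketch, assuming trigger phrases are wrapped in double quotes; `check_description` is a hypothetical name, and it cannot judge whether the phrases are realistic.

```bash
# Hypothetical helper: check the opening phrase and count quoted trigger phrases
check_description() {
  case $1 in
    "This skill should be used when"*) ;;
    *) echo "missing third-person opener"; return 1 ;;
  esac
  # Assumption: each trigger phrase is enclosed in one pair of double quotes
  triggers=$(printf '%s\n' "$1" | awk -F'"' '{ print int((NF - 1) / 2) }')
  if [ "$triggers" -eq 0 ]; then
    echo "no trigger phrases"
    return 1
  fi
  echo "ok ($triggers triggers)"
}

good='This skill should be used when the user asks to "create a hook", "validate tool use".'
check_description "$good"                               # ok (2 triggers)
check_description 'Provides hook guidance.' || true     # missing third-person opener
```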

To complete the SKILL.md body, answer the following questions:

1. What is the purpose of the skill, in a few sentences?
2. When should the skill be used? (Include this in the frontmatter description with specific triggers)
3. In practice, how should Claude use the skill? Reference all reusable skill contents developed above so that Claude knows how to use them.

**Keep SKILL.md lean:** Target 1,500-2,000 words for the body. Move detailed content to references/:
- Detailed patterns → `references/patterns.md`
- Advanced techniques → `references/advanced.md`
- Migration guides → `references/migration.md`
- API references → `references/api-reference.md`
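
To decide which content to move first, rank sections by size. This sketch assumes sections start with `## ` and does not skip headings inside code fences; `section_sizes` and the sample text are hypothetical.

```bash
# Hypothetical helper: print "<words><TAB><heading>" per section, largest first
section_sizes() {
  awk '
    /^## / {
      if (name != "") print words "\t" name  # flush the previous section
      name = substr($0, 4); words = 0; next
    }
    { words += NF }
    END { if (name != "") print words "\t" name }
  ' "$1" | sort -rn
}

# Hypothetical sample body
doc=$(mktemp)
printf '%s\n' '## Overview' 'Short intro.' '## Patterns' 'one two three four five' > "$doc"

section_sizes "$doc"
```

Sections at the top of the output are likely candidates for `references/`.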

**Reference resources in SKILL.md:**
```markdown
## Additional Resources

### Reference Files

For detailed patterns and techniques, consult:
- **`references/patterns.md`** - Common patterns
- **`references/advanced.md`** - Advanced use cases

### Example Files

Working examples in `examples/`:
- **`example-script.sh`** - Working example
```

### Step 5: Validate and Test

**Validation for plugin skills differs from validation for generic skills:**

1. **Check structure**: Skill directory in `plugin-name/skills/skill-name/`
2. **Validate SKILL.md**: Has frontmatter with name and description
3. **Check trigger phrases**: Description includes specific user queries
4. **Verify writing style**: Body uses imperative/infinitive form, not second person
5. **Test progressive disclosure**: SKILL.md is lean (~1,500-2,000 words), detailed content in references/
6. **Check references**: All referenced files exist
7. **Validate examples**: Examples are complete and correct
8. **Test scripts**: Scripts are executable and work correctly
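
Steps 2 and 6, plus the executable-bit part of step 8, can be partly automated. The following is a minimal sketch, assuming referenced paths have a file extension and contain no spaces; `validate_skill` and the sample files are hypothetical, and illustrative paths in prose will be reported as missing.

```bash
# Hypothetical helper: print each problem found and return non-zero if any exist
validate_skill() {
  dir=$1
  rc=0

  # Step 2: required frontmatter fields (text between the first two "---" lines)
  front=$(awk '/^---$/ { n++; next } n == 1' "$dir/SKILL.md")
  for field in name description; do
    if ! printf '%s\n' "$front" | grep -q "^$field: ."; then
      echo "missing field: $field"; rc=1
    fi
  done

  # Step 6: referenced files exist (assumption: no spaces, extension present)
  pattern='(references|examples|scripts|assets)/[A-Za-z0-9_./-]+\.[A-Za-z0-9]+'
  for ref in $(grep -oE "$pattern" "$dir/SKILL.md" | sort -u); do
    if [ ! -e "$dir/$ref" ]; then
      echo "missing file: $ref"; rc=1
    fi
  done

  # Step 8 (partial): scripts carry the executable bit
  for script in "$dir"/scripts/*; do
    if [ -f "$script" ] && [ ! -x "$script" ]; then
      echo "not executable: ${script#"$dir"/}"; rc=1
    fi
  done
  return "$rc"
}

# Hypothetical sample skill with a missing reference and a non-executable script
skill=$(mktemp -d)
mkdir "$skill/scripts" "$skill/references"
touch "$skill/scripts/check.sh"
printf '%s\n' '---' 'name: demo' 'description: Demo.' '---' 'See references/patterns.md.' \
  > "$skill/SKILL.md"

validate_skill "$skill" || echo "validation failed"
```

The remaining steps require judgment and still need a manual or agent review.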

**Use the skill-reviewer agent:**
```
Ask: "Review my skill and check if it follows best practices"
```

The skill-reviewer agent will check description quality, content organization, and progressive disclosure.

### Step 6: Iterate

After testing the skill, users may request improvements. Often this happens right after using the skill, with fresh context of how the skill performed.

**Iteration workflow:**
1. Use the skill on real tasks
2. Notice struggles or inefficiencies
3. Identify how SKILL.md or bundled resources should be updated
4. Implement changes and test again

**Common improvements:**
- Strengthen trigger phrases in description
- Move long sections from SKILL.md to references/
- Add missing examples or scripts
- Clarify ambiguous instructions
- Add edge case handling

## Plugin-Specific Considerations

### Skill Location in Plugins

Plugin skills live in the plugin's `skills/` directory:

```
my-plugin/
├── .claude-plugin/
│   └── plugin.json
├── commands/
├── agents/
└── skills/
    └── my-skill/
        ├── SKILL.md
        ├── references/
        ├── examples/
        └── scripts/
```

### Auto-Discovery

Claude Code automatically discovers skills:
- Scans the `skills/` directory
- Finds subdirectories containing `SKILL.md`
- Always loads skill metadata (name + description)
- Loads the SKILL.md body when the skill triggers
- Loads references and examples when needed
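
To preview which skills a plugin layout should expose, imitate the scanning steps. This is an approximation based on the list above, not Claude Code's actual loader; `list_skills` and the sample directories are hypothetical.

```bash
# Hypothetical helper: print the frontmatter name of each skills/*/SKILL.md
list_skills() {
  for f in "$1"/skills/*/SKILL.md; do
    [ -f "$f" ] || continue  # skip the unexpanded glob when nothing matches
    awk '/^---$/ { n++; next } n == 1 && sub(/^name: */, "") { print; exit }' "$f"
  done
}

# Hypothetical plugin: "notes" has no SKILL.md, so it is not listed
plugin=$(mktemp -d)
mkdir -p "$plugin/skills/my-skill" "$plugin/skills/notes"
printf '%s\n' '---' 'name: my-skill' 'description: Demo.' '---' \
  > "$plugin/skills/my-skill/SKILL.md"

list_skills "$plugin"  # my-skill
```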

### No Packaging Needed

Plugin skills are distributed as part of the plugin, not as separate ZIP files. Users get skills when they install the plugin.

### Testing in Plugins

Test skills by loading the plugin locally:

```bash
# Test with --plugin-dir
cc --plugin-dir /path/to/plugin

# Ask questions that should trigger the skill
# Verify skill loads correctly
```

## Examples from Plugin-Dev

Study the skills in this plugin as examples of best practices:

**hook-development skill:**
- Excellent trigger phrases: "create a hook", "add a PreToolUse hook", etc.
- Lean SKILL.md (1,651 words)
- 3 references/ files for detailed content
- 3 examples/ of working hooks
- 3 scripts/ utilities

**agent-development skill:**
- Strong triggers: "create an agent", "agent frontmatter", etc.
- Focused SKILL.md (1,438 words)
- References include the AI generation prompt from Claude Code
- Complete agent examples

**plugin-settings skill:**
- Specific triggers: "plugin settings", ".local.md files", "YAML frontmatter"
- References show real implementations (multi-agent-swarm, ralph-loop)
- Working parsing scripts

Each demonstrates progressive disclosure and strong triggering.

## Progressive Disclosure in Practice

### What Goes in SKILL.md

**Include (always loaded when skill triggers):**
- Core concepts and overview
- Essential procedures and workflows
- Quick reference tables
- Pointers to references/examples/scripts
- Most common use cases

**Keep under 3,000 words, ideally 1,500-2,000 words**

### What Goes in references/

**Move to references/ (loaded as needed):**
- Detailed patterns and advanced techniques
- Comprehensive API documentation
- Migration guides
- Edge cases and troubleshooting
- Extensive examples and walkthroughs

**Each reference file can be large (2,000-5,000+ words)**

### What Goes in examples/

**Working code examples:**
- Complete, runnable scripts
- Configuration files
- Template files
- Real-world usage examples

**Users can copy and adapt these directly**

### What Goes in scripts/

**Utility scripts:**
- Validation tools
- Testing helpers
- Parsing utilities
- Automation scripts

**Should be executable and documented**
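
As one possible shape for such a script, the sketch below writes a small validator with a usage header and distinct exit codes, then marks it executable. The `check-file.sh` name and its behavior are hypothetical.

```bash
dir=$(mktemp -d)

# Hypothetical utility script with its usage documented in the header
cat > "$dir/check-file.sh" <<'EOF'
#!/bin/sh
# Usage: check-file.sh FILE
# Exit 0 if FILE exists and is non-empty, 1 if not, 2 on bad usage.
if [ "$#" -ne 1 ]; then
  echo "Usage: check-file.sh FILE" >&2
  exit 2
fi
[ -s "$1" ]
EOF
chmod +x "$dir/check-file.sh"

# Run the script against a non-empty file
echo '{}' > "$dir/hooks.json"
if "$dir/check-file.sh" "$dir/hooks.json"; then
  echo "hooks.json is non-empty"
fi
```

Documented exit codes let Claude interpret the result without reading the script into context.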

## Writing Style Requirements

### Imperative/Infinitive Form

Write using verb-first instructions, not second person:

**Correct (imperative):**
```
To create a hook, define the event type.
Configure the MCP server with authentication.
Validate settings before use.
```

**Incorrect (second person):**
```
You should create a hook by defining the event type.
You need to configure the MCP server.
You must validate settings before use.
```
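
A simple search can catch most second-person phrasing. This is a minimal sketch, assuming code fences start at column one with three backticks; `find_second_person` is a hypothetical name, and quoted counterexamples in prose will also match.

```bash
# Hypothetical helper: print lines outside code fences containing you/your/yours
find_second_person() {
  awk '
    # \140 is the octal escape for a backtick; toggle state on fence lines
    substr($0, 1, 3) == "\140\140\140" { in_code = !in_code; next }
    !in_code && tolower($0) ~ /(^|[^a-z])you(r|rs)?([^a-z]|$)/ { print NR ": " $0 }
  ' "$1"
}

# Sample with one imperative line and one second-person line
doc=$(mktemp)
printf '%s\n' 'Validate settings before use.' 'You must validate settings before use.' > "$doc"

find_second_person "$doc"  # 2: You must validate settings before use.
```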

### Third-Person in Description

The frontmatter description must use third person:

**Correct:**
```yaml
description: This skill should be used when the user asks to "create X", "configure Y"...
```

**Incorrect:**
```yaml
description: Use this skill when you want to create X...
description: Load this skill when user asks...
```

### Objective, Instructional Language

Focus on what to do, not who should do it:

**Correct:**
```
Parse the frontmatter using sed.
Extract fields with grep.
Validate values before use.
```

**Incorrect:**
```
You can parse the frontmatter...
Claude should extract fields...
The user might validate values...
```

## Validation Checklist

Before finalizing a skill:

**Structure:**
- [ ] SKILL.md file exists with valid YAML frontmatter
- [ ] Frontmatter has `name` and `description` fields
- [ ] Markdown body is present and substantial
- [ ] Referenced files actually exist

**Description Quality:**
- [ ] Uses third person ("This skill should be used when...")
- [ ] Includes specific trigger phrases users would say
- [ ] Lists concrete scenarios ("create X", "configure Y")
- [ ] Not vague or generic

**Content Quality:**
- [ ] SKILL.md body uses imperative/infinitive form
- [ ] Body is focused and lean (1,500-2,000 words ideal, <5k max)
- [ ] Detailed content moved to references/
- [ ] Examples are complete and working
- [ ] Scripts are executable and documented

**Progressive Disclosure:**
- [ ] Core concepts in SKILL.md
- [ ] Detailed docs in references/
- [ ] Working code in examples/
- [ ] Utilities in scripts/
- [ ] SKILL.md references these resources

**Testing:**
- [ ] Skill triggers on expected user queries
- [ ] Content is helpful for intended tasks
- [ ] No duplicated information across files
- [ ] References load when needed
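
The "no duplicated information" item can be spot-checked by looking for long lines copied verbatim. This sketch assumes at least one Markdown file exists in `references/`; the `duplicate_lines` name, the 40-character threshold, and the sample text are hypothetical, and paraphrased duplication will not be detected.

```bash
# Hypothetical helper: print reference lines that also appear verbatim in SKILL.md
duplicate_lines() {
  awk '
    # Assumption: lines under 40 characters (headings, blanks) are too short to matter
    FILENAME == ARGV[1] { if (length($0) >= 40) seen[$0] = 1; next }
    ($0 in seen) { print FILENAME ": " $0 }
  ' "$1/SKILL.md" "$1"/references/*.md
}

# Hypothetical sample skill with one copied sentence
skill=$(mktemp -d)
mkdir "$skill/references"
line='Validate the hook schema before installing the plugin.'
printf '%s\n' '## Usage' "$line" > "$skill/SKILL.md"
printf '%s\n' '## Usage' "$line" 'Extra detail.' > "$skill/references/patterns.md"

duplicate_lines "$skill"
```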

## Common Mistakes to Avoid

### Mistake 1: Weak Trigger Description

❌ **Bad:**
```yaml
description: Provides guidance for working with hooks.
```

**Why bad:** Vague, no specific trigger phrases, does not use the "This skill should be used when..." form

✅ **Good:**
```yaml
description: This skill should be used when the user asks to "create a hook", "add a PreToolUse hook", "validate tool use", or mentions hook events. Provides comprehensive hooks API guidance.
```

**Why good:** Third person, specific phrases, concrete scenarios

### Mistake 2: Too Much in SKILL.md

❌ **Bad:**
```
skill-name/
└── SKILL.md  (8,000 words - everything in one file)
```

**Why bad:** Bloats context when skill loads, detailed content always loaded

✅ **Good:**
```
skill-name/
├── SKILL.md  (1,800 words - core essentials)
└── references/
    ├── patterns.md (2,500 words)
    └── advanced.md (3,700 words)
```

**Why good:** Progressive disclosure, detailed content loaded only when needed

### Mistake 3: Second Person Writing

❌ **Bad:**
```markdown
You should start by reading the configuration file.
You need to validate the input.
You can use the grep tool to search.
```

**Why bad:** Second person, not imperative form

✅ **Good:**
```markdown
Start by reading the configuration file.
Validate the input before processing.
Use the grep tool to search for patterns.
```

**Why good:** Imperative form, direct instructions

### Mistake 4: Missing Resource References

❌ **Bad:**
```markdown
# SKILL.md

[Core content]

[No mention of references/ or examples/]
```

**Why bad:** Claude doesn't know references exist

✅ **Good:**
```markdown
# SKILL.md

[Core content]

## Additional Resources

### Reference Files
- **`references/patterns.md`** - Detailed patterns
- **`references/advanced.md`** - Advanced techniques

### Examples
- **`examples/script.sh`** - Working example
```

**Why good:** Claude knows where to find additional information
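
To catch this mistake, list bundled files that SKILL.md never mentions. This is a minimal sketch that matches on file name only, so a similarly named file can hide an omission; `unreferenced_files` and the sample files are hypothetical.

```bash
# Hypothetical helper: print bundled files whose name never appears in SKILL.md
unreferenced_files() {
  (cd "$1" && find . -type f ! -name SKILL.md) | sed 's|^\./||' | sort |
    while IFS= read -r file; do
      # Assumption: mentioning the base name counts as a reference
      grep -qF -- "${file##*/}" "$1/SKILL.md" || echo "$file"
    done
}

# Hypothetical sample skill that mentions only one of two reference files
skill=$(mktemp -d)
mkdir "$skill/references"
touch "$skill/references/patterns.md" "$skill/references/advanced.md"
echo 'See references/patterns.md for detailed patterns.' > "$skill/SKILL.md"

unreferenced_files "$skill"  # references/advanced.md
```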

## Quick Reference

### Minimal Skill

```
skill-name/
└── SKILL.md
```

Good for: Simple knowledge, no complex resources needed

### Standard Skill (Recommended)

```
skill-name/
├── SKILL.md
├── references/
│   └── detailed-guide.md
└── examples/
    └── working-example.sh
```

Good for: Most plugin skills with detailed documentation

### Complete Skill

```
skill-name/
├── SKILL.md
├── references/
│   ├── patterns.md
│   └── advanced.md
├── examples/
│   ├── example1.sh
│   └── example2.json
└── scripts/
    └── validate.sh
```

Good for: Complex domains with validation utilities

## Best Practices Summary

✅ **DO:**
- Use third person in the description ("This skill should be used when...")
- Include specific trigger phrases ("create X", "configure Y")
- Keep SKILL.md lean (1,500-2,000 words)
- Use progressive disclosure (move details to references/)
- Write in imperative/infinitive form
- Reference supporting files clearly
- Provide working examples
- Create utility scripts for common operations
- Study plugin-dev's skills as templates

❌ **DON'T:**
- Write in second person anywhere ("You should...")
- Use vague trigger conditions
- Put everything in SKILL.md (>3,000 words without references/)
- Leave resources unreferenced
- Include broken or incomplete examples
- Skip validation

## Additional Resources

### Study These Skills

Plugin-dev's skills demonstrate best practices:
- `../hook-development/` - Progressive disclosure, utilities
- `../agent-development/` - AI-assisted creation, references
- `../mcp-integration/` - Comprehensive references
- `../plugin-settings/` - Real-world examples
- `../command-development/` - Clear critical concepts
- `../plugin-structure/` - Good organization

### Reference Files

For the complete skill-creator methodology:
- **`references/skill-creator-original.md`** - Full original skill-creator content

## Implementation Workflow

To create a skill for a plugin:

1. **Understand use cases**: Identify concrete examples of skill usage
2. **Plan resources**: Determine which scripts, references, and examples are needed
3. **Create structure**: `mkdir -p skills/skill-name/{references,examples,scripts}`
4. **Write SKILL.md**:
   - Frontmatter with third-person description and trigger phrases
   - Lean body (1,500-2,000 words) in imperative form
   - Reference supporting files
5. **Add resources**: Create references/, examples/, scripts/ as needed
6. **Validate**: Check description, writing style, organization
7. **Test**: Verify skill loads on expected triggers
8. **Iterate**: Improve based on usage

Focus on strong trigger descriptions, progressive disclosure, and imperative writing style so that skills load when needed and provide targeted guidance.
