---
name: skill-creator
description: Guide for creating effective skills. This skill should be used when users want to create a new skill (or update an existing skill) that extends Claude's capabilities with specialized knowledge, workflows, or tool integrations.
license: Complete terms in LICENSE.txt
---

# Skill Creator

This skill provides guidance for creating effective skills.

## About Skills

Skills are modular, self-contained packages that extend Claude's capabilities by providing
specialized knowledge, workflows, and tools. Think of them as "onboarding guides" for specific
domains or tasks: they turn Claude from a general-purpose agent into a specialized agent
equipped with procedural knowledge that no model can fully possess.

### What Skills Provide

1. Specialized workflows - Multi-step procedures for specific domains
2. Tool integrations - Instructions for working with specific file formats or APIs
3. Domain expertise - Company-specific knowledge, schemas, business logic
4. Bundled resources - Scripts, references, and assets for complex and repetitive tasks

### Anatomy of a Skill

Every skill consists of a required SKILL.md file and optional bundled resources:

```
skill-name/
├── SKILL.md (required)
│   ├── YAML frontmatter metadata (required)
│   │   ├── name: (required)
│   │   └── description: (required)
│   └── Markdown instructions (required)
└── Bundled Resources (optional)
    ├── scripts/          - Executable code (Python/Bash/etc.)
    ├── references/       - Documentation intended to be loaded into context as needed
    └── assets/           - Files used in output (templates, icons, fonts, etc.)
```

#### SKILL.md (required)

**Metadata Quality:** The `name` and `description` in the YAML frontmatter determine when Claude will use the skill. Be specific about what the skill does and when to use it. Write in the third person (e.g., "This skill should be used when..." instead of "Use this skill when...").
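
These metadata rules can be partly checked by a script. The following is a minimal sketch, assuming the frontmatter holds only flat, single-line `key: value` pairs. The helper names and the sample `pdf-editor` description are hypothetical.

```python
def parse_frontmatter(text: str) -> dict[str, str]:
    """Hypothetical helper: read flat `key: value` pairs between the '---' lines."""
    lines = text.splitlines()
    if not lines or lines[0].strip() != "---":
        raise ValueError("SKILL.md must start with a '---' line")
    fields = {}
    for line in lines[1:]:
        if line.strip() == "---":
            return fields  # Closing delimiter reached
        # Assumption: no nested or multi-line YAML values
        key, sep, value = line.partition(":")
        if sep:
            fields[key.strip()] = value.strip()
    raise ValueError("frontmatter is missing its closing '---' line")


def metadata_problems(text: str) -> list[str]:
    """Hypothetical helper: report missing fields and non-third-person phrasing."""
    fields = parse_frontmatter(text)
    problems = [
        f"missing field: {key}"
        for key in ("name", "description")
        if not fields.get(key)
    ]
    if "use this skill when" in fields.get("description", "").lower():
        problems.append("description should be written in the third person")
    return problems


# Hypothetical SKILL.md content used only for illustration
SKILL_MD = """---
name: pdf-editor
description: Rotates PDF pages. This skill should be used when users ask to rotate a PDF.
---

# PDF Editor
"""

print(metadata_problems(SKILL_MD))  # []
```

A check like this catches only mechanical mistakes; whether the description is specific enough still requires judgment.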

#### Bundled Resources (optional)

##### Scripts (`scripts/`)

Executable code (Python/Bash/etc.) for tasks that require deterministic reliability or whose code would otherwise be rewritten repeatedly.

- **When to include**: When the same code is being rewritten repeatedly or deterministic reliability is needed
- **Example**: `scripts/rotate_pdf.py` for PDF rotation tasks
- **Benefits**: Token efficient, deterministic, may be executed without loading into context
- **Note**: Scripts may still need to be read by Claude for patching or environment-specific adjustments
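
As an illustration, a script like `scripts/rotate_pdf.py` might look as follows. This is a sketch, assuming the third-party `pypdf` library is installed; the choice of library, the function names, and the argument order are assumptions rather than part of any existing skill.

```python
import sys


def normalize_angle(degrees: int) -> int:
    """Hypothetical helper: map a multiple of 90 into the range 0-270."""
    if degrees % 90 != 0:
        raise ValueError("rotation must be a multiple of 90 degrees")
    return degrees % 360


def rotate_pdf(src: str, dst: str, degrees: int) -> None:
    """Hypothetical helper: rotate every page of `src` clockwise and save to `dst`."""
    # Assumption: pypdf is available; it is imported only when a file is rotated
    from pypdf import PdfReader, PdfWriter

    angle = normalize_angle(degrees)
    reader = PdfReader(src)
    writer = PdfWriter()
    for page in reader.pages:
        writer.add_page(page)
    for page in writer.pages:
        page.rotate(angle)
    with open(dst, "wb") as out:
        writer.write(out)


# Assumed command line: <input.pdf> <output.pdf> <degrees>
if __name__ == "__main__" and len(sys.argv) == 4:
    rotate_pdf(sys.argv[1], sys.argv[2], int(sys.argv[3]))
```

With this in place, SKILL.md only needs to state the invocation (e.g., `python scripts/rotate_pdf.py in.pdf out.pdf 90`), and Claude can run it without reading the source.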

##### References (`references/`)

Documentation and reference material that Claude loads into context as needed to inform its process and reasoning.

- **When to include**: For documentation that Claude should reference while working
- **Examples**: `references/finance.md` for financial schemas, `references/mnda.md` for a company NDA template, `references/policies.md` for company policies, `references/api_docs.md` for API specifications
- **Use cases**: Database schemas, API documentation, domain knowledge, company policies, detailed workflow guides
- **Benefits**: Keeps SKILL.md lean, loaded only when Claude determines it's needed
- **Best practice**: If files are large (>10k words), include grep search patterns in SKILL.md
- **Avoid duplication**: Information should live in either SKILL.md or reference files, not both. Keep only essential procedural instructions and workflow guidance in SKILL.md; move detailed reference material, schemas, and examples to reference files unless they are truly core to the skill. This keeps SKILL.md lean and the information discoverable without filling the context window.
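
The search-pattern advice can be sketched as follows: flag references above the 10k-word threshold, then pull out only the lines a pattern matches. This is a minimal sketch; the function names and the sample API document are hypothetical, and words are assumed to be whitespace-separated.

```python
import re

LARGE_FILE_WORDS = 10_000  # Threshold from the best practice above


def needs_search_patterns(text: str) -> bool:
    """Hypothetical helper: True if a reference file is large enough to need patterns."""
    return len(text.split()) > LARGE_FILE_WORDS


def grep(text: str, pattern: str, after: int = 1) -> list[str]:
    """Hypothetical helper: return matching lines plus `after` lines following each."""
    lines = text.splitlines()
    regex = re.compile(pattern)
    keep = set()
    for i, line in enumerate(lines):
        if regex.search(line):
            keep.update(range(i, min(len(lines), i + after + 1)))
    return [lines[i] for i in sorted(keep)]


# Hypothetical contents of references/api_docs.md
API_DOCS = "# API\n## GET /users\nList users.\n## GET /orders\nList orders."

print(grep(API_DOCS, r"^## GET /orders"))  # ['## GET /orders', 'List orders.']
```

Patterns anchored on headings, such as `^## GET /orders`, tend to stay valid as the body text under each heading changes.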

##### Assets (`assets/`)

Files not intended to be loaded into context, but rather used within the output Claude produces.

- **When to include**: When the skill needs files that will be used in the final output
- **Examples**: `assets/logo.png` for brand assets, `assets/slides.pptx` for PowerPoint templates, `assets/frontend-template/` for HTML/React boilerplate, `assets/font.ttf` for typography
- **Use cases**: Templates, images, icons, boilerplate code, fonts, sample documents that get copied or modified
- **Benefits**: Separates output resources from documentation, enables Claude to use files without loading them into context
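
A minimal sketch of using an asset without loading it into context: the template is copied to the output location and only its file names are reported. The `use_template` helper, the `todo-app` destination, and the template's contents are hypothetical.

```python
import shutil
import tempfile
from pathlib import Path


def use_template(skill_dir: Path, template: str, destination: Path) -> list[str]:
    """Hypothetical helper: copy assets/<template> and list the copied files."""
    # copytree raises an error if `destination` already exists
    shutil.copytree(skill_dir / "assets" / template, destination)
    return sorted(
        path.relative_to(destination).as_posix()
        for path in destination.rglob("*")
        if path.is_file()
    )


# Build a throwaway skill with a one-file template, then copy it
with tempfile.TemporaryDirectory() as tmp:
    skill = Path(tmp) / "skill"
    template_dir = skill / "assets" / "frontend-template"
    template_dir.mkdir(parents=True)
    (template_dir / "index.html").write_text("<h1>Hello</h1>\n", encoding="utf-8")
    copied = use_template(skill, "frontend-template", Path(tmp) / "todo-app")

print(copied)  # ['index.html']
```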

### Progressive Disclosure Design Principle

Skills use a three-level loading system to manage context efficiently:

1. **Metadata (name + description)** - Always in context (~100 words)
2. **SKILL.md body** - When skill triggers (<5k words)
3. **Bundled resources** - As needed by Claude (Unlimited*)

*Unlimited because scripts can be executed without being read into the context window.
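
The size guidelines for the first two levels can be checked with a word count. This is a rough sketch, assuming whitespace-separated words and treating the approximate figures above as soft limits; the function names and sample text are hypothetical.

```python
import re

# Soft limits taken from the three-level list; treating them as cutoffs is an assumption
METADATA_WORDS = 100
BODY_WORDS = 5_000


def level_sizes(skill_md: str) -> dict[str, int]:
    """Hypothetical helper: count words in the frontmatter (keys included) and body."""
    match = re.match(r"---\n(.*?)\n---\n(.*)", skill_md, re.DOTALL)
    if match is None:
        raise ValueError("SKILL.md has no frontmatter block")
    metadata, body = match.groups()
    return {"metadata": len(metadata.split()), "body": len(body.split())}


def budget_warnings(skill_md: str) -> list[str]:
    """Hypothetical helper: warn when level 1 or level 2 exceeds its guideline."""
    sizes = level_sizes(skill_md)
    warnings = []
    if sizes["metadata"] > METADATA_WORDS:
        warnings.append("shorten the metadata: it is always in context")
    if sizes["body"] >= BODY_WORDS:
        warnings.append("move detail from the body into references/")
    return warnings


SAMPLE = (
    "---\nname: pdf-editor\ndescription: Rotates PDF pages.\n---\n"
    "To rotate a PDF, run the script.\n"
)

print(level_sizes(SAMPLE))  # {'metadata': 6, 'body': 7}
```

Level 3 has no check here because bundled resources enter the context only when Claude reads them.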

## Skill Creation Process

To create a skill, follow the steps below in order, skipping a step only when there is a clear reason it does not apply.

### Step 1: Understanding the Skill with Concrete Examples

Skip this step only when the skill's usage patterns are already clearly understood. It remains valuable even when working with an existing skill.

To create an effective skill, first gather concrete examples of how it will be used. These can come directly from the user or be generated and then validated with user feedback.

For example, when building an image-editor skill, relevant questions include:

- "What functionality should the image-editor skill support? Editing, rotating, anything else?"
- "Can you give some examples of how this skill would be used?"
- "I can imagine users asking for things like 'Remove the red-eye from this image' or 'Rotate this image'. Are there other ways you imagine this skill being used?"
- "What would a user say that should trigger this skill?"

To avoid overwhelming users, limit the number of questions in a single message. Start with the most important questions and follow up as needed.

Conclude this step when there is a clear sense of the functionality the skill should support.

### Step 2: Planning the Reusable Skill Contents

To turn concrete examples into an effective skill, analyze each example by:

1. Considering how to carry out the example from scratch
2. Identifying what scripts, references, and assets would be helpful when executing these workflows repeatedly

Example: When building a `pdf-editor` skill to handle queries like "Help me rotate this PDF," the analysis shows:

1. Rotating a PDF requires rewriting the same code each time
2. A `scripts/rotate_pdf.py` script would be helpful to store in the skill

Example: When designing a `frontend-webapp-builder` skill for queries like "Build me a todo app" or "Build me a dashboard to track my steps," the analysis shows:

1. Writing a frontend webapp requires the same boilerplate HTML/React each time
2. An `assets/hello-world/` template containing the boilerplate HTML/React project files would be helpful to store in the skill

Example: When building a `big-query` skill to handle queries like "How many users have logged in today?" the analysis shows:

1. Querying BigQuery requires rediscovering the table schemas and relationships each time
2. A `references/schema.md` file documenting the table schemas would be helpful to store in the skill
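
One way to produce such a schema reference is to record the discovered tables once and render them as Markdown. This is a sketch under assumptions: the `logins` table, its columns, and the `render_schema` helper are hypothetical, and no BigQuery call is made.

```python
def render_schema(tables: dict[str, list[tuple[str, str, str]]]) -> str:
    """Hypothetical helper: render {table: [(column, type, notes)]} as Markdown."""
    sections = ["# Schema"]
    for table, columns in tables.items():
        rows = [f"| {name} | {kind} | {notes} |" for name, kind, notes in columns]
        header = [f"## {table}", "", "| Column | Type | Notes |", "| --- | --- | --- |"]
        sections.append("\n".join(header + rows))
    return "\n\n".join(sections) + "\n"


# Hypothetical table, chosen to match the "How many users have logged in today?" query
TABLES = {
    "logins": [
        ("user_id", "INT64", "Joins to users.id"),
        ("logged_in_at", "TIMESTAMP", "Stored in UTC"),
    ],
}

print(render_schema(TABLES))
```

The notes column is where the non-obvious knowledge (join keys, time zones) belongs, since that is what would otherwise be rediscovered on every query.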

To establish the skill's contents, repeat this analysis for each concrete example and list the reusable resources to include: scripts, references, and assets.

### Step 3: Initializing the Skill

With the contents planned, create the skill.

Skip this step only if the skill already exists and needs iteration or packaging. In that case, continue to the next step.

When creating a new skill from scratch, always run the `init_skill.py` script. It generates a template skill directory containing everything a skill requires, which makes skill creation faster and more reliable.

Usage:

```bash
scripts/init_skill.py <skill-name> --path <output-directory>
```

The script:

- Creates the skill directory at the specified path
- Generates a SKILL.md template with proper frontmatter and TODO placeholders
- Creates example resource directories: `scripts/`, `references/`, and `assets/`
- Adds example files in each directory that can be customized or deleted

After initialization, customize or remove the generated SKILL.md and example files as needed.

### Step 4: Editing the Skill

When editing the (newly generated or existing) skill, remember that it is being created for another instance of Claude to use. Focus on information that is useful and non-obvious to Claude. Consider what procedural knowledge, domain-specific details, or reusable assets would help another Claude instance execute these tasks more effectively.

#### Start with Reusable Skill Contents

Begin implementation with the reusable resources identified above: `scripts/`, `references/`, and `assets/` files. This step may require user input. For example, when implementing a `brand-guidelines` skill, the user may need to provide brand assets or templates to store in `assets/`, or documentation to store in `references/`.

Also delete any example files and directories the skill does not need. The initialization script creates example files in `scripts/`, `references/`, and `assets/` to demonstrate structure, but most skills won't need all of them.

#### Update SKILL.md

**Writing Style:** Write the entire skill using **imperative/infinitive form** (verb-first instructions), not second person. Use objective, instructional language (e.g., "To accomplish X, do Y" rather than "You should do X" or "If you need to do X"). This maintains consistency and clarity for AI consumption.
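
A simple lint can flag second-person phrasing for review. This is a rough sketch: the pronoun list and the `second_person_lines` helper are assumptions, and quoted user queries that legitimately contain "you" will also be flagged.

```python
import re

# Assumed list of second-person pronouns; extend as needed
SECOND_PERSON = re.compile(r"\b(you|your|yours|yourself)\b", re.IGNORECASE)


def second_person_lines(text: str) -> list[tuple[int, str]]:
    """Hypothetical helper: return (line number, line) for lines addressing the reader."""
    return [
        (number, line)
        for number, line in enumerate(text.splitlines(), start=1)
        if SECOND_PERSON.search(line)
    ]


DRAFT = "To rotate a PDF, run scripts/rotate_pdf.py.\nYou should check the output."

print(second_person_lines(DRAFT))  # [(2, 'You should check the output.')]
```

The flagged line would read "Check the output." in imperative form.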

To complete SKILL.md, answer the following questions:

1. What is the purpose of the skill, in a few sentences?
2. When should the skill be used?
3. In practice, how should Claude use the skill? Reference every reusable resource developed above so that Claude knows how to use it.
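
The third question can be spot-checked by looking for bundled resources that SKILL.md never mentions. A minimal sketch, assuming resources are referenced by relative path (e.g., `scripts/rotate_pdf.py`); the helper name and the `merge_pdf.py` file are hypothetical.

```python
import tempfile
from pathlib import Path


def unreferenced_resources(skill_dir: Path) -> list[str]:
    """Hypothetical helper: list top-level resources whose path is absent from SKILL.md."""
    text = (skill_dir / "SKILL.md").read_text(encoding="utf-8")
    missing = []
    for folder in ("scripts", "references", "assets"):
        root = skill_dir / folder
        if not root.is_dir():
            continue  # Bundled resource directories are optional
        # Top level only, so a template directory counts as a single resource
        for entry in sorted(root.iterdir()):
            relative = f"{folder}/{entry.name}"
            if relative not in text:
                missing.append(relative)
    return missing


with tempfile.TemporaryDirectory() as tmp:
    skill = Path(tmp)
    (skill / "scripts").mkdir()
    (skill / "scripts" / "rotate_pdf.py").touch()
    (skill / "scripts" / "merge_pdf.py").touch()  # Hypothetical, never mentioned
    (skill / "SKILL.md").write_text(
        "To rotate a PDF, run scripts/rotate_pdf.py.\n", encoding="utf-8"
    )
    missing = unreferenced_resources(skill)

print(missing)  # ['scripts/merge_pdf.py']
```

Each reported file should either be documented in SKILL.md or deleted.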

### Step 5: Packaging a Skill

Once the skill is ready, package it into a distributable zip file to share with the user. The packaging script validates the skill first to ensure it meets all requirements:

```bash
scripts/package_skill.py <path/to/skill-folder>
```

To choose the output directory, pass it as an optional second argument:

```bash
scripts/package_skill.py <path/to/skill-folder> ./dist
```

The packaging script will:

1. **Validate** the skill automatically, checking:
   - YAML frontmatter format and required fields
   - Skill naming conventions and directory structure
   - Description completeness and quality
   - File organization and resource references

2. **Package** the skill if validation passes, creating a zip file named after the skill (e.g., `my-skill.zip`) that includes all files and maintains the proper directory structure for distribution.

If validation fails, the script reports the errors and exits without creating a package. Fix the errors and run the packaging command again.
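
The validate-then-package flow can be sketched as follows. This is not the source of `package_skill.py` and covers only a subset of its checks; both function names are placeholders.

```python
import re
import tempfile
import zipfile
from pathlib import Path


def validate(skill_dir: Path) -> list[str]:
    """Hypothetical validator: check frontmatter fields."""
    skill_md = skill_dir / "SKILL.md"
    if not skill_md.is_file():
        return ["SKILL.md not found"]
    text = skill_md.read_text(encoding="utf-8")
    match = re.match(r"---\n(.*?)\n---", text, re.DOTALL)
    if match is None:
        return ["missing YAML frontmatter"]
    errors = [
        f"missing field: {field}"
        for field in ("name", "description")
        if not re.search(rf"^{field}:[ \t]*\S", match.group(1), re.MULTILINE)
    ]
    return errors


def package(skill_dir: Path, output_dir: Path) -> Path:
    """Hypothetical packager: write <skill>.zip only if validation passes."""
    errors = validate(skill_dir)
    if errors:
        raise ValueError("; ".join(errors))
    output_dir.mkdir(parents=True, exist_ok=True)
    archive = output_dir / f"{skill_dir.name}.zip"
    with zipfile.ZipFile(archive, "w", zipfile.ZIP_DEFLATED) as zf:
        for path in sorted(skill_dir.rglob("*")):
            if path.is_file():
                # Paths are relative to the parent so the skill folder is the zip root
                zf.write(path, path.relative_to(skill_dir.parent).as_posix())
    return archive


with tempfile.TemporaryDirectory() as tmp:
    skill = Path(tmp) / "my-skill"
    (skill / "scripts").mkdir(parents=True)
    (skill / "scripts" / "run.py").write_text("print('ok')\n", encoding="utf-8")
    (skill / "SKILL.md").write_text(
        "---\nname: my-skill\ndescription: Demo skill.\n---\n", encoding="utf-8"
    )
    with zipfile.ZipFile(package(skill, Path(tmp) / "dist")) as zf:
        names = sorted(zf.namelist())

print(names)  # ['my-skill/SKILL.md', 'my-skill/scripts/run.py']
```

Validating before opening the archive ensures that a failed run leaves no partial zip file behind.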

### Step 6: Iterating on the Skill

After testing the skill, users may request improvements. This often happens right after they use it, while its performance is still fresh in context.

**Iteration workflow:**

1. Use the skill on real tasks
2. Notice struggles or inefficiencies
3. Identify how SKILL.md or bundled resources should be updated
4. Implement changes and test again
